---
title: Cancel a Message Batch
url: https://platform.claude.com/docs/en/api/messages/batches/cancel
---

# Cancel a Message Batch

**POST** `/v1/messages/batches/{message_batch_id}/cancel`

A batch can be canceled at any time before processing ends. Once cancellation is initiated, the batch enters the `canceling` state, during which the system may complete any in-progress, non-interruptible requests before finalizing the cancellation.
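
Because cancellation is not immediate, a client usually has to wait for the batch to leave `canceling`. A minimal sketch, assuming that `GET /v1/messages/batches/{message_batch_id}` (not described on this page) returns the same `MessageBatch` object. The helper names and `POLL_SECONDS` are hypothetical, and `sed` stands in for a real JSON parser.

```bash
# Hypothetical helper: call the API with the headers used in this page's examples.
api() {
  curl -sS --fail \
    -H 'anthropic-version: 2026-10-21' \
    -H "Authorization: Bearer $ANTHROPIC_API_KEY" \
    "$@"
}

# Hypothetical helper: print processing_status from a MessageBatch on stdin.
batch_status() {
  sed -n 's/.*"processing_status": *"\([a-z_]*\)".*/\1/p'
}

# Hypothetical helper: request cancellation, then poll until processing ends.
cancel_and_wait() {
  local url="https://api.anthropic.com/v1/messages/batches/$1"
  local state
  state=$(api -X POST -H 'Content-Length: 0' "$url/cancel" | batch_status)
  while [ "$state" = canceling ] || [ "$state" = in_progress ]; do
    sleep "${POLL_SECONDS:-10}"          # assumed interval, not an API requirement
    state=$(api "$url" | batch_status)   # assumed retrieve endpoint
  done
  echo "$state"
  [ "$state" = ended ]                   # non-zero exit if a request failed
}
```

Call it as `cancel_and_wait "$MESSAGE_BATCH_ID"`. A failed request leaves the status empty, which stops the loop instead of polling forever.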

The number of canceled requests is reported in `request_counts`. To determine which requests were canceled, check the individual results within the batch. Cancellation may not cancel any requests if all remaining requests were non-interruptible.
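
One way to check the individual results is to filter the results file for canceled entries. This sketch assumes each `.jsonl` line carries a `custom_id` and a `result` object whose first key is `type`; that layout is not specified on this page. The helper name and sample lines are hypothetical.

```bash
# Hypothetical helper: read results .jsonl on stdin, print canceled custom_id values.
# Assumes one result per line, shaped like {"custom_id": ..., "result": {"type": ...}}.
canceled_ids() {
  sed -n '/"result": *{ *"type": *"canceled"/ s/.*"custom_id": *"\([^"]*\)".*/\1/p'
}

# Illustrative input, not real API output.
canceled_ids <<'EOF'
{"custom_id":"req-2","result":{"type":"canceled"}}
{"custom_id":"req-1","result":{"type":"succeeded"}}
EOF
# prints: req-2
```

Empty output is a valid outcome: it means no request was canceled.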

Learn more about the Message Batches API in our [user guide](https://platform.claude.com/docs/en/build-with-claude/batch-processing?sdk=http).

## Path parameters

- `message_batch_id: string`

  ID of the Message Batch.

## Headers

- `"anthropic-version": optional string`

  The version of the Claude API you want to use.

  Read more about [versioning and our version history](https://platform.claude.com/docs/en/api/versioning?sdk=http).

- `"anthropic-workspace-id": optional string`

  Optional header to select the Workspace for this request. The value is a Workspace ID (for example, `wrkspc_011CZkZaBF1tNoB5wlCeusgy`).

  Only needed for credentials that can act on more than one Workspace. A credential that belongs to a specific Workspace may omit the header; if the header is sent, its value must match that Workspace.
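
A script that serves both kinds of credential can send `anthropic-workspace-id` only when a Workspace is chosen. A minimal sketch; the function name and the `WORKSPACE_ID` variable are hypothetical, and the other headers follow this page's examples.

```bash
# Hypothetical helper: cancel a batch, adding the Workspace header only if needed.
cancel_batch() {
  local batch_id=$1
  # Reuse the positional parameters as the list of curl arguments.
  set -- -X POST \
    -H 'Content-Length: 0' \
    -H 'anthropic-version: 2026-10-21' \
    -H "Authorization: Bearer $ANTHROPIC_API_KEY"
  # WORKSPACE_ID is an assumed variable name, not one the API defines.
  if [ -n "${WORKSPACE_ID:-}" ]; then
    set -- "$@" -H "anthropic-workspace-id: $WORKSPACE_ID"
  fi
  curl -sS "$@" "https://api.anthropic.com/v1/messages/batches/$batch_id/cancel"
}
```

Leave `WORKSPACE_ID` unset for a single-Workspace credential, which avoids sending a value that could fail to match.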

## Returns

- `MessageBatch object`

  - `type: "message_batch"`

    Object type.

    For Message Batches, this is always `"message_batch"`.

    default: message_batch

  - `id: string`

    Unique object identifier.

    The format and length of IDs may change over time.

  - `archived_at: string or null`

    RFC 3339 datetime string representing the time at which the Message Batch was archived and its results became unavailable.

    format: date-time

  - `cancel_initiated_at: string or null`

    RFC 3339 datetime string representing the time at which cancellation was initiated for the Message Batch. Specified only if cancellation was initiated.

    format: date-time

  - `created_at: string`

    RFC 3339 datetime string representing the time at which the Message Batch was created.

    format: date-time

  - `ended_at: string or null`

    RFC 3339 datetime string representing the time at which processing for the Message Batch ended. Specified only once processing ends.

    Processing ends when every request in a Message Batch has succeeded, errored, been canceled, or expired.

    format: date-time

  - `expires_at: string`

    RFC 3339 datetime string representing the time at which the Message Batch will expire and end processing, which is 24 hours after creation.

    format: date-time

  - `processing_status: "in_progress" or "canceling" or "ended"`

    Processing status of the Message Batch.

    - `"in_progress"`

    - `"canceling"`

    - `"ended"`

  - `request_counts: MessageBatchRequestCounts`

    Tallies requests within the Message Batch, categorized by their status.

    Requests start as `processing` and move to one of the other statuses only once processing of the entire batch ends. The sum of all values always matches the total number of requests in the batch.

    - `canceled: number`

      Number of requests in the Message Batch that have been canceled.

      This is zero until processing of the entire Message Batch has ended.

      default: 0

    - `errored: number`

      Number of requests in the Message Batch that encountered an error.

      This is zero until processing of the entire Message Batch has ended.

      default: 0

    - `expired: number`

      Number of requests in the Message Batch that have expired.

      This is zero until processing of the entire Message Batch has ended.

      default: 0

    - `processing: number`

      Number of requests in the Message Batch that are processing.

      default: 0

    - `succeeded: number`

      Number of requests in the Message Batch that have completed successfully.

      This is zero until processing of the entire Message Batch has ended.

      default: 0

  - `results_url: string or null`

    URL to a `.jsonl` file containing the results of the Message Batch requests. Specified only once processing ends.

    Results in the file are not guaranteed to be in the same order as requests. Use the `custom_id` field to match results to requests.
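
The `request_counts` rules above imply that the total is always the sum of the five fields, while `canceled` is only meaningful once `processing_status` is `"ended"`. A minimal sketch of reading them; the helper names and sample values are hypothetical, and `sed` stands in for a real JSON parser.

```bash
# Hypothetical helper: print the numeric field named $1 from JSON on stdin.
count() {
  sed -n "s/.*\"$1\": *\([0-9][0-9]*\).*/\1/p"
}

# Hypothetical helper: summarize a MessageBatch read from stdin.
report_batch() {
  local json name total=0
  json=$(cat)
  # The five counts always add up to the number of requests in the batch.
  for name in canceled errored expired processing succeeded; do
    total=$((total + $(printf '%s\n' "$json" | count "$name")))
  done
  if printf '%s\n' "$json" | grep -q '"processing_status": *"ended"'; then
    echo "$(printf '%s\n' "$json" | count canceled) of $total requests canceled"
  else
    echo "$total requests still processing"
  fi
}

# Illustrative input, not real API output.
report_batch <<'EOF'
{"processing_status": "ended",
 "request_counts": {"canceled": 10, "errored": 30, "expired": 10, "processing": 0, "succeeded": 50}}
EOF
# prints: 10 of 100 requests canceled
```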

## Errors

Any method can also return the general [HTTP errors](https://platform.claude.com/docs/en/api/errors?sdk=http).

Each code below is the value of `error.details.error_code` in the response body.

- `claude_code_key_creator_not_member` (HTTP status 400)

  The API key belongs to the Claude Code workspace, and the user who created it is no longer a member of the organization or of that workspace.

- `organization_on_hold` (HTTP status 400)

  Anthropic has disabled the organization for trust and safety reasons. An organization disabled for any other reason, such as billing, does not get this code. `appeal_url`, when present, is where the organization can appeal.
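
Both codes share HTTP status 400, so a client has to branch on `error.details.error_code` to tell them apart. A minimal sketch; the helper name, messages, and sample body are hypothetical, and it looks up `appeal_url` by key because its position in the body is an assumption.

```bash
# Hypothetical helper: read an error response body on stdin and describe it.
explain_error() {
  local body code appeal
  body=$(cat)
  code=$(printf '%s\n' "$body" | sed -n 's/.*"error_code": *"\([a-z_]*\)".*/\1/p')
  case "$code" in
    claude_code_key_creator_not_member)
      echo "key creator is no longer a member" ;;
    organization_on_hold)
      # appeal_url is optional; its location in the body is assumed.
      appeal=$(printf '%s\n' "$body" | sed -n 's/.*"appeal_url": *"\([^"]*\)".*/\1/p')
      echo "organization on hold${appeal:+, appeal at $appeal}" ;;
    *)
      echo "general HTTP error" ;;
  esac
}

# Illustrative input, not real API output.
echo '{"error": {"details": {"error_code": "organization_on_hold"}}}' | explain_error
# prints: organization on hold
```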

## Example

```bash
# Requires MESSAGE_BATCH_ID and ANTHROPIC_API_KEY to be set. The request has no body.
curl "https://api.anthropic.com/v1/messages/batches/$MESSAGE_BATCH_ID/cancel" \
    -X POST \
    -H 'Content-Length: 0' \
    -H 'anthropic-version: 2026-10-21' \
    -H "Authorization: Bearer $ANTHROPIC_API_KEY"
```

### Response (200)

```json
{
  "id": "msgbatch_013Zva2CMHLNnXjNJJKqJ2EF",
  "archived_at": "2024-08-20T18:37:24.100435Z",
  "cancel_initiated_at": "2024-08-20T18:37:24.100435Z",
  "created_at": "2024-08-20T18:37:24.100435Z",
  "ended_at": "2024-08-20T18:37:24.100435Z",
  "expires_at": "2024-08-20T18:37:24.100435Z",
  "processing_status": "in_progress",
  "request_counts": {
    "canceled": 10,
    "errored": 30,
    "expired": 10,
    "processing": 100,
    "succeeded": 50
  },
  "results_url": "https://api.anthropic.com/v1/messages/batches/msgbatch_013Zva2CMHLNnXjNJJKqJ2EF/results",
  "type": "message_batch"
}
```

## Example (Claude Platform on AWS)

```bash
# Signs the request with AWS Signature Version 4 using the AWS_* credentials.
curl "https://aws-external-anthropic.$AWS_REGION.api.aws/v1/messages/batches/$MESSAGE_BATCH_ID/cancel" \
    -X POST \
    -H 'anthropic-version: 2026-10-21' \
    --aws-sigv4 "aws:amz:$AWS_REGION:aws-external-anthropic" \
    --user "$AWS_ACCESS_KEY_ID:$AWS_SECRET_ACCESS_KEY" \
    -H "x-amz-security-token: $AWS_SESSION_TOKEN" \
    -H "anthropic-workspace-id: $ANTHROPIC_AWS_WORKSPACE_ID"
```

## Example (Google Cloud, Anthropic managed)

```bash
# Authenticates with an access token from gcloud Application Default Credentials.
curl "https://claude.googleapis.com/v1/projects/$ANTHROPIC_GOOGLE_CLOUD_PROJECT/locations/global/workspaces/$ANTHROPIC_GOOGLE_CLOUD_WORKSPACE_ID/invoke/v1/messages/batches/$MESSAGE_BATCH_ID/cancel" \
    -X POST \
    -H 'Content-Length: 0' \
    -H 'anthropic-version: 2026-10-21' \
    -H "Authorization: Bearer $(gcloud auth application-default print-access-token)"
```