---
title: Count tokens in a Message
url: https://platform.claude.com/docs/en/api/messages/count_tokens
---

# Count tokens in a Message

**POST** `/v1/messages/count_tokens`

Count the number of tokens in a Message.

The Token Count API counts the tokens in a Message, including tools, images, and documents, without creating the Message.

Learn more about token counting in our [user guide](https://platform.claude.com/docs/en/build-with-claude/token-counting?sdk=http).
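
A minimal sketch of a call to this endpoint, assuming a runtime with a global `fetch` (such as Node.js 18 or later). The base URL, the `x-api-key` authentication header, and the `input_tokens` response field are assumptions not stated in this section; `buildCountRequest` and `countTokens` are hypothetical helper names.

```typescript
// Assumption: base URL of the API.
const BASE_URL = "https://api.anthropic.com";

// Simplified body: only string content and the two required parameters.
interface CountTokensBody {
  model: string;
  messages: { role: "user" | "assistant"; content: string }[];
}

// Hypothetical helper: assembles the URL and fetch options without sending anything.
function buildCountRequest(apiKey: string, body: CountTokensBody) {
  return {
    url: `${BASE_URL}/v1/messages/count_tokens`,
    init: {
      method: "POST",
      headers: {
        "content-type": "application/json",
        "x-api-key": apiKey, // Assumption: API key authentication header.
        "anthropic-version": "2026-10-21",
      },
      body: JSON.stringify(body),
    },
  };
}

// Hypothetical helper: sends the request and returns the token count.
async function countTokens(apiKey: string, body: CountTokensBody): Promise<number> {
  const { url, init } = buildCountRequest(apiKey, body);
  const res = await fetch(url, init);
  if (!res.ok) {
    throw new Error(`count_tokens failed with HTTP ${res.status}`);
  }
  // Assumption: the count is returned in an `input_tokens` field.
  const data = (await res.json()) as { input_tokens: number };
  return data.input_tokens;
}
```

Keeping request construction separate from the network call lets you inspect the payload before sending it.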

## Headers

- `"anthropic-version": optional string`

  The version of the Claude API you want to use.

  Read more about [versioning and our version history](https://platform.claude.com/docs/en/api/versioning?sdk=http).

- `"anthropic-user-profile-id": optional string`

  The user profile ID to attribute this request to. Use when acting on behalf of a party other than your organization.

- `"anthropic-workspace-id": optional string`

  Optional header to select the Workspace for this request. The value is a Workspace ID (for example, `wrkspc_011CZkZaBF1tNoB5wlCeusgy`).

  Only needed for credentials that can act on more than one Workspace. A credential that belongs to a specific Workspace may omit it; if sent, it must match that Workspace.
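
Because all three headers above are optional, a client might add each one only when it has a value. The sketch below shows one way to do that; `HeaderOptions`, its field names, and `optionalHeaders` are hypothetical, and authentication headers are left out.

```typescript
// Hypothetical options type: one field per optional header.
interface HeaderOptions {
  version?: string; // -> anthropic-version
  userProfileId?: string; // -> anthropic-user-profile-id
  workspaceId?: string; // -> anthropic-workspace-id
}

// Hypothetical helper: returns only the headers that were given a value.
function optionalHeaders(opts: HeaderOptions): Record<string, string> {
  const result: Record<string, string> = {};
  if (opts.version) result["anthropic-version"] = opts.version;
  if (opts.userProfileId) result["anthropic-user-profile-id"] = opts.userProfileId;
  if (opts.workspaceId) result["anthropic-workspace-id"] = opts.workspaceId;
  return result;
}

// A credential that spans several Workspaces selects one explicitly.
const workspaceHeaders = optionalHeaders({
  workspaceId: "wrkspc_011CZkZaBF1tNoB5wlCeusgy",
});
```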

## Body parameters

- `messages: array of MessageParam`

  Input messages.

  Our models are trained to operate on alternating `user` and `assistant` conversational turns. When creating a new `Message`, you specify the prior turns with the `messages` parameter, and the model generates the next `Message` in the conversation. Consecutive `user` or `assistant` turns in your request are combined into a single turn.

  Each input message must be an object with a `role` and `content`. You can specify a single `user`-role message, or you can include multiple `user` and `assistant` messages.

  If the final message uses the `assistant` role, the response content continues immediately from the content in that message. This technique, called prefill, lets you constrain part of the model's response. On models that don't support prefill, creating a message that ends with a partial `assistant` response returns a 400 error. See [Prefill not supported](https://platform.claude.com/docs/en/api/errors?sdk=http#prefill-not-supported).

  Example with a single `user` message:

  ```json
  [{"role": "user", "content": "Hello, Claude"}]
  ```

  Example with multiple conversational turns:

  ```json
  [
    {"role": "user", "content": "Hello there."},
    {"role": "assistant", "content": "Hi, I'm Claude. How can I help you?"},
    {"role": "user", "content": "Can you explain LLMs in plain English?"},
  ]
  ```

  Example with a partially-filled response from Claude, for models that support prefill:

  ```json
  [
    {"role": "user", "content": "What's the Greek name for Sun? (A) Sol (B) Helios (C) Sun"},
    {"role": "assistant", "content": "The best answer is ("},
  ]
  ```

  The `content` of each input message may be either a single `string` or an array of content blocks, where each block has a specific `type`. Using a `string` for `content` is shorthand for an array of one content block of type `"text"`. The following input messages are equivalent:

  ```json
  {"role": "user", "content": "Hello, Claude"}
  ```

  ```json
  {"role": "user", "content": [{"type": "text", "text": "Hello, Claude"}]}
  ```
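
  Client code that inspects or extends messages can expand the shorthand so it handles a single shape. A minimal sketch, where `ContentBlock` is a simplified stand-in type and `toBlocks` is a hypothetical helper:

  ```typescript
  // Simplified stand-in for any content block.
  type ContentBlock = { type: string; [key: string]: unknown };

  // Hypothetical helper: a string becomes one "text" block; arrays pass through.
  function toBlocks(content: string | ContentBlock[]): ContentBlock[] {
    return typeof content === "string" ? [{ type: "text", text: content }] : content;
  }

  const expanded = toBlocks("Hello, Claude");
  // expanded is [{ type: "text", text: "Hello, Claude" }]
  ```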

  See [input examples](https://platform.claude.com/docs/en/build-with-claude/working-with-messages?sdk=http).

  To include a [system prompt](https://platform.claude.com/docs/en/build-with-claude/prompt-engineering/claude-prompting-best-practices?sdk=http#give-claude-a-role), you can use the top-level `system` parameter.

  A single request can contain at most 100,000 messages.
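
  The message limit and the prefill restriction can both be checked locally before a request is sent. The sketch below assumes you already know whether your model supports prefill and pass that in as `supportsPrefill`; that flag and the `preflight` function are hypothetical, not part of the API.

  ```typescript
  const MAX_MESSAGES = 100000;

  // Hypothetical helper: returns a list of problems (empty if none were found).
  // `supportsPrefill` is supplied by the caller; it is not an API parameter.
  function preflight(messages: { role: string }[], supportsPrefill: boolean): string[] {
    const problems: string[] = [];
    if (messages.length > MAX_MESSAGES) {
      problems.push(`too many messages: ${messages.length}`);
    }
    const last = messages[messages.length - 1];
    if (last && last.role === "assistant" && !supportsPrefill) {
      // Creating a message from this input would return a 400 error.
      problems.push("final assistant turn requires prefill support");
    }
    return problems;
  }
  ```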

  - `UserMessageParam object`

    - `content: MessageContentParam`

      - `string`

      - `array of ContentBlockParam`

        - `TextBlockParam object`

          - `type: "text"`

          - `text: string`

            minLength: 1

          - `cache_control: optional CacheControlEphemeral or null`

            Create a cache control breakpoint at this content block.

            - `type: "ephemeral"`

            - `ttl: optional "5m" or "1h"`

              The time-to-live for the cache control breakpoint.

              This may be one of the following values:

              - `5m`: 5 minutes
              - `1h`: 1 hour

              Defaults to `5m`. See [prompt caching pricing](https://platform.claude.com/docs/en/build-with-claude/prompt-caching?sdk=http) for details.

              - `"5m"`

              - `"1h"`

          - `citations: optional array of TextCitationParam or null`

            - `CitationCharLocationParam object`

              - `type: "char_location"`

              - `cited_text: string`

              - `document_index: number`

                minimum: 0

              - `document_title: string or null`

                minLength: 1, maxLength: 500

              - `end_char_index: number`

              - `start_char_index: number`

                minimum: 0

            - `CitationPageLocationParam object`

              - `type: "page_location"`

              - `cited_text: string`

              - `document_index: number`

                minimum: 0

              - `document_title: string or null`

                minLength: 1, maxLength: 500

              - `end_page_number: number`

              - `start_page_number: number`

                minimum: 1

            - `CitationContentBlockLocationParam object`

              - `type: "content_block_location"`

              - `cited_text: string`

                The full text of the cited block range, concatenated.

                Always equals the contents of `content[start_block_index:end_block_index]` joined together. The text block is the minimal citable unit; this field is never a substring of a single block. Not counted toward output tokens, and not counted toward input tokens when sent back in subsequent turns.

              - `document_index: number`

                minimum: 0

              - `document_title: string or null`

                minLength: 1, maxLength: 500

              - `end_block_index: number`

                Exclusive 0-based end index of the cited block range in the source's `content` array.

                Always greater than `start_block_index`; a single-block citation has `end_block_index = start_block_index + 1`.

              - `start_block_index: number`

                0-based index of the first cited block in the source's `content` array.

                minimum: 0

            - `CitationWebSearchResultLocationParam object`

              - `type: "web_search_result_location"`

              - `cited_text: string`

              - `encrypted_index: string`

              - `title: string or null`

                minLength: 1, maxLength: 512

              - `url: string`

                minLength: 1

            - `CitationSearchResultLocationParam object`

              - `type: "search_result_location"`

              - `cited_text: string`

                The full text of the cited block range, concatenated.

                Always equals the contents of `content[start_block_index:end_block_index]` joined together. The text block is the minimal citable unit; this field is never a substring of a single block. Not counted toward output tokens, and not counted toward input tokens when sent back in subsequent turns.

              - `end_block_index: number`

                Exclusive 0-based end index of the cited block range in the source's `content` array.

                Always greater than `start_block_index`; a single-block citation has `end_block_index = start_block_index + 1`.

              - `search_result_index: number`

                0-based index of the cited search result among all `search_result` content blocks in the request, in the order they appear across messages and tool results.

                Counted separately from `document_index`; server-side web search results are not included in this count.

                minimum: 0

              - `source: string`

              - `start_block_index: number`

                0-based index of the first cited block in the source's `content` array.

                minimum: 0

              - `title: string or null`

        - `ImageBlockParam object`

          - `type: "image"`

          - `source: Base64ImageSource or URLImageSource or FileImageSource`

            - `Base64ImageSource object`

              - `type: "base64"`

              - `data: string`

                format: byte

              - `media_type: "image/jpeg" or "image/png" or "image/gif" or "image/webp"`

                - `"image/jpeg"`

                - `"image/png"`

                - `"image/gif"`

                - `"image/webp"`

            - `URLImageSource object`

              - `type: "url"`

              - `url: string`

            - `FileImageSource object`

              - `type: "file"`

              - `file_id: string`

          - `cache_control: optional CacheControlEphemeral or null`

            Create a cache control breakpoint at this content block.

          - `transformations: optional ImageTransformationsParam or null`

            Configures the transformations the server applies to this image before the model observes it. Each key names a condition that triggers a transformation, and its value selects which transformation is applied. Omitted keys keep their default behavior, and an empty object is equivalent to omitting the field.

            - `oversized_image: optional "downsize" or "error"`

              What the server does when this image exceeds the model's maximum image size. `"downsize"` (the default) scales the image down to fit, silently changing the dimensions the model observes. `"error"` instead rejects the request with a 400 error that names the image's dimensions and the largest dimensions that fit, so you can scale the image yourself; the image is never silently scaled down.

              - `"downsize"`

              - `"error"`

        - `DocumentBlockParam object`

          - `type: "document"`

          - `source: Base64PDFSource or PlainTextSource or ContentBlockSource or 2 more`

            - `Base64PDFSource object`

              - `type: "base64"`

              - `data: string`

                format: byte

              - `media_type: "application/pdf"`

            - `PlainTextSource object`

              - `type: "text"`

              - `data: string`

              - `media_type: "text/plain"`

            - `ContentBlockSource object`

              - `type: "content"`

              - `content: string or array of ContentBlockSourceContent`

                - `string`

                - `ContentBlockSourceContent = array of ContentBlockSourceContent`

                  - `TextBlockParam object`

                  - `ImageBlockParam object`

            - `URLPDFSource object`

              - `type: "url"`

              - `url: string`

            - `FileDocumentSource object`

              - `type: "file"`

              - `file_id: string`

          - `cache_control: optional CacheControlEphemeral or null`

            Create a cache control breakpoint at this content block.

          - `citations: optional CitationsConfigParam or null`

            - `enabled: optional boolean`

          - `context: optional string or null`

            minLength: 1

          - `title: optional string or null`

            minLength: 1, maxLength: 500

        - `SearchResultBlockParam object`

          - `type: "search_result"`

          - `content: array of TextBlockParam`

            - `type: "text"`

            - `text: string`

              minLength: 1

            - `cache_control: optional CacheControlEphemeral or null`

              Create a cache control breakpoint at this content block.

            - `citations: optional array of TextCitationParam or null`

          - `source: string`

          - `title: string`

          - `cache_control: optional CacheControlEphemeral or null`

            Create a cache control breakpoint at this content block.

          - `citations: optional CitationsConfigParam`

        - `ThinkingBlockParam object`

          - `type: "thinking"`

          - `signature: string`

            The `signature` value of this thinking block, exactly as returned by the API in a previous response. Used to verify that the block was generated by Claude.

            Thinking blocks must be passed back unmodified and in their original order; a modified block results in a 400 `invalid_request_error`.

          - `thinking: string`

            The `thinking` text of this block as returned by the API.

        - `RedactedThinkingBlockParam object`

          - `type: "redacted_thinking"`

          - `data: string`

            The `data` value of this redacted thinking block, exactly as returned by the API in a previous response. Opaque and encrypted; pass it back unchanged.

        - `ToolUseBlockParam object`

          - `type: "tool_use"`

          - `id: string`

            pattern: ^[a-zA-Z0-9_-]+$

          - `input: map[unknown]`

          - `name: string`

            minLength: 1, maxLength: 200

          - `cache_control: optional CacheControlEphemeral or null`

            Create a cache control breakpoint at this content block.

          - `caller: optional DirectCaller or ServerToolCaller or ServerToolCaller20260120`

            - `DirectCaller object`

              Tool invocation directly from the model.

              - `type: "direct"`

            - `ServerToolCaller object`

              Tool invocation generated by a server-side tool.

              - `type: "code_execution_20250825"`

              - `tool_id: string`

                pattern: ^srvtoolu_[a-zA-Z0-9_]+$

            - `ServerToolCaller20260120 object`

              - `type: "code_execution_20260120"`

              - `tool_id: string`

                pattern: ^srvtoolu_[a-zA-Z0-9_]+$

          - `toolset_name: optional string or null`

            For a toolset member `tool_use`, the toolset family this member belongs to.

            minLength: 1, maxLength: 64, pattern: ^[a-zA-Z0-9_-]+$

        - `ToolResultBlockParam object`

          - `type: "tool_result"`

          - `tool_use_id: string`

            pattern: ^[a-zA-Z0-9_-]+$

          - `cache_control: optional CacheControlEphemeral or null`

            Create a cache control breakpoint at this content block.

          - `content: optional string or array of TextBlockParam or ImageBlockParam or SearchResultBlockParam or 3 more`

            - `string`

            - `array of TextBlockParam or ImageBlockParam or SearchResultBlockParam or 3 more`

              - `TextBlockParam object`

              - `ImageBlockParam object`

              - `SearchResultBlockParam object`

              - `DocumentBlockParam object`

              - `ToolReferenceBlockParam object`

                Tool reference block that can be included in `tool_result` content.

                - `type: "tool_reference"`

                - `tool_name: string`

                  minLength: 1, maxLength: 256, pattern: ^[a-zA-Z0-9_-]{1,256}$

                - `cache_control: optional CacheControlEphemeral or null`

                  Create a cache control breakpoint at this content block.

              - `BrowserStateBlockParam object`

                The caller's browser state after a browser toolset member call: the full inventory of open tabs, which tab is active, and any side effects (tabs opened, download state changes) the call produced.

                Include at most one per `tool_result`, and only on a non-error result answering a browser toolset member `tool_use`. The server renders the model-visible text from it; the model never sees the raw fields.

                - `type: "browser_state"`

                - `tabs: array of BrowserStateTabEntry`

                  All tabs open in the browser after this call (the full inventory, not a delta). May be empty. Whenever non-empty, exactly one entry carries `active: true`.

                  maxItems: 100

                  - `tab_id: string`

                    The caller-assigned identifier for this tab, unique within the inventory.

                    minLength: 1, maxLength: 4096, pattern: ^[^\x00-\x1f\x7f-\x9f\u2028\u2029]*$

                  - `title: string`

                    The title of the page the tab is showing. May be empty.

                    maxLength: 4096, pattern: ^[^\x00-\x1f\x7f-\x9f\u2028\u2029]*$

                  - `url: string`

                    The URL of the page the tab is showing. May be empty.

                    maxLength: 4096, pattern: ^[^\x00-\x1f\x7f-\x9f\u2028\u2029]*$

                  - `active: optional boolean`

                    Whether this tab is the active tab after this call. Whenever `tabs` is non-empty, exactly one entry is marked `active: true`.

                - `cache_control: optional CacheControlEphemeral or null`

                  Create a cache control breakpoint at this content block.

                - `state_changes: optional array of BrowserStateChange or null`

                  Tabs opened and download state changes during this call. When there is nothing to report, omit the field; never send an empty list.

                  minItems: 1, maxItems: 200

                  - `BrowserStateChangeTabOpened object`

                    A tab that this call opened and that is still open when the call ends. This is the creation delta of the `tabs` inventory, not an event log.

                    Carries only the `tab_id`; the tab's `title` and `url` live on its `tabs` entry, which must include the same `tab_id`. A tab opened during a failed call gets no deferred `tab_opened`; it simply appears in the next result's `tabs` inventory.

                    - `type: "tab_opened"`

                    - `tab_id: string`

                      The `tab_id` of the opened tab, present in `tabs`.

                      minLength: 1, maxLength: 4096, pattern: ^[^\x00-\x1f\x7f-\x9f\u2028\u2029]*$

                  - `BrowserStateChangeDownloadStarted object`

                    A file download that started during this call.

                    - `type: "download_started"`

                    - `download_id: string`

                      The caller-assigned identifier for this download, stable across the state changes reporting it.

                      minLength: 1, maxLength: 4096, pattern: ^[^\x00-\x1f\x7f-\x9f\u2028\u2029]*$

                    - `url: string`

                      The final post-redirect URL the download was served from.

                      maxLength: 4096, pattern: ^[^\x00-\x1f\x7f-\x9f\u2028\u2029]*$

                  - `BrowserStateChangeDownloadCompleted object`

                    A file download that finished during this call, reported with the same `download_id` as its `download_started`. If the download finished during the call that started it, there is no prior `download_started`, because each result carries at most one state change per `download_id`.

                    - `type: "download_completed"`

                    - `download_id: string`

                      The caller-assigned identifier for this download, stable across the state changes reporting it.

                      minLength: 1, maxLength: 4096, pattern: ^[^\x00-\x1f\x7f-\x9f\u2028\u2029]*$

                    - `url: string`

                      The final post-redirect URL the download was served from.

                      maxLength: 4096, pattern: ^[^\x00-\x1f\x7f-\x9f\u2028\u2029]*$

                    - `path: optional string or null`

                      Where the executor saved the file, on the executor's filesystem. Only included when another tool in the same environment can read the file at that path.

                      maxLength: 4096, pattern: ^[^\x00-\x1f\x7f-\x9f\u2028\u2029]*$

                    - `size_bytes: optional number or null`

                      The completed download's size, in bytes.

                      minimum: 0

                  - `BrowserStateChangeDownloadFailed object`

                    A file download that failed or was cancelled during this call.

                    - `type: "download_failed"`

                    - `download_id: string`

                      The caller-assigned identifier for this download, stable across the state changes reporting it.

                      minLength: 1, maxLength: 4096, pattern: ^[^\x00-\x1f\x7f-\x9f\u2028\u2029]*$

                    - `url: string`

                      The final post-redirect URL the download was served from.

                      maxLength: 4096, pattern: ^[^\x00-\x1f\x7f-\x9f\u2028\u2029]*$

                    - `error: optional string or null`

                      The failure or cancellation detail, when known.

                      maxLength: 4096, pattern: ^[^\x00-\x1f\x7f-\x9f\u2028\u2029]*$

          - `is_error: optional boolean`

          - `status: optional "running" or "completed" or "failed"`

            The state of the tool call after this result.

            `running` keeps the call open, so that later `user` messages can send more results for it. `running` works only for a call to a custom tool that the request defines, and only when the model made that call directly, not from code execution. The request must then declare the `wait_20261101` tool.

            `completed` and `failed` end the call, and `failed` means the same as `is_error: true`. `status` and `is_error` cannot be sent together. Without `status`, the call ends as `failed` if `is_error` is true, and as `completed` otherwise.

            - `"running"`

            - `"completed"`

            - `"failed"`

          - `toolset_name: optional string or null`

            For a toolset member `tool_result`, the toolset family of the paired `tool_use`.

            minLength: 1, maxLength: 64, pattern: ^[a-zA-Z0-9_-]+$

        - `ServerToolUseBlockParam object`

          - `type: "server_tool_use"`

          - `id: string`

            pattern: ^srvtoolu_[a-zA-Z0-9_]+$

          - `input: map[unknown]`

          - `name: "web_search" or "web_fetch" or "code_execution" or 4 more`

            - `"web_search"`

            - `"web_fetch"`

            - `"code_execution"`

            - `"bash_code_execution"`

            - `"text_editor_code_execution"`

            - `"tool_search_tool_regex"`

            - `"tool_search_tool_bm25"`

          - `cache_control: optional CacheControlEphemeral or null`

            Create a cache control breakpoint at this content block.

          - `caller: optional DirectCaller or ServerToolCaller or ServerToolCaller20260120`

            - `DirectCaller object`

              Tool invocation directly from the model.

            - `ServerToolCaller object`

              Tool invocation generated by a server-side tool.

            - `ServerToolCaller20260120 object`

        - `WebSearchToolResultBlockParam object`

          - `type: "web_search_tool_result"`

          - `content: WebSearchToolResultBlockParamContent`

            - `WebSearchToolResultBlockItem = array of WebSearchResultBlockParam`

              - `type: "web_search_result"`

              - `encrypted_content: string`

              - `title: string`

              - `url: string`

              - `page_age: optional string or null`

            - `WebSearchToolRequestErrorObject object`

              - `type: "web_search_tool_result_error"`

              - `error_code: WebSearchToolResultErrorCode`

                - `"invalid_tool_input"`

                - `"unavailable"`

                - `"max_uses_exceeded"`

                - `"too_many_requests"`

                - `"query_too_long"`

                - `"request_too_large"`

          - `tool_use_id: string`

            pattern: ^srvtoolu_[a-zA-Z0-9_]+$

          - `cache_control: optional CacheControlEphemeral or null`

            Create a cache control breakpoint at this content block.

          - `caller: optional DirectCaller or ServerToolCaller or ServerToolCaller20260120`

            - `DirectCaller object`

              Tool invocation directly from the model.

            - `ServerToolCaller object`

              Tool invocation generated by a server-side tool.

            - `ServerToolCaller20260120 object`

        - `WebFetchToolResultBlockParam object`

          - `type: "web_fetch_tool_result"`

          - `content: WebFetchToolResultErrorBlockParam or WebFetchBlockParam`

            - `WebFetchToolResultErrorBlockParam object`

              - `type: "web_fetch_tool_result_error"`

              - `error_code: WebFetchToolResultErrorCode`

                - `"invalid_tool_input"`

                - `"url_too_long"`

                - `"url_not_allowed"`

                - `"url_not_in_prior_context"`

                - `"url_not_accessible"`

                - `"unsupported_content_type"`

                - `"too_many_requests"`

                - `"max_uses_exceeded"`

                - `"unavailable"`

                - `"content_too_large"`

            - `WebFetchBlockParam object`

              - `type: "web_fetch_result"`

              - `content: DocumentBlockParam`

              - `url: string`

                The URL of the fetched content.

              - `retrieved_at: optional string or null`

                ISO 8601 timestamp of when the content was retrieved.

          - `tool_use_id: string`

            pattern: ^srvtoolu_[a-zA-Z0-9_]+$

          - `cache_control: optional CacheControlEphemeral or null`

            Create a cache control breakpoint at this content block.

          - `caller: optional DirectCaller or ServerToolCaller or ServerToolCaller20260120`

            - `DirectCaller object`

              Tool invocation directly from the model.

            - `ServerToolCaller object`

              Tool invocation generated by a server-side tool.

            - `ServerToolCaller20260120 object`

        - `CodeExecutionToolResultBlockParam object`

          - `type: "code_execution_tool_result"`

          - `content: CodeExecutionToolResultBlockParamContent`

            - `CodeExecutionToolResultErrorParam object`

              - `type: "code_execution_tool_result_error"`

              - `error_code: CodeExecutionToolResultErrorCode`

                - `"invalid_tool_input"`

                - `"unavailable"`

                - `"too_many_requests"`

                - `"execution_time_exceeded"`

            - `CodeExecutionResultBlockParam object`

              - `type: "code_execution_result"`

              - `content: array of CodeExecutionOutputBlockParam`

                - `type: "code_execution_output"`

                - `file_id: string`

              - `return_code: number`

              - `stderr: string`

              - `stdout: string`

            - `EncryptedCodeExecutionResultBlockParam object`

              The output and exit code of Python code that Claude ran with the code execution tool, with standard output in encrypted form, sent back in a later request.

              - `type: "encrypted_code_execution_result"`

              - `content: array of CodeExecutionOutputBlockParam`

                - `type: "code_execution_output"`

                - `file_id: string`

              - `encrypted_stdout: string`

              - `return_code: number`

              - `stderr: string`

          - `tool_use_id: string`

            pattern: ^srvtoolu_[a-zA-Z0-9_]+$

          - `cache_control: optional CacheControlEphemeral or null`

            Create a cache control breakpoint at this content block.

        - `BashCodeExecutionToolResultBlockParam object`

          - `type: "bash_code_execution_tool_result"`

          - `content: BashCodeExecutionToolResultErrorParam or BashCodeExecutionResultBlockParam`

            - `BashCodeExecutionToolResultErrorParam object`

              - `type: "bash_code_execution_tool_result_error"`

              - `error_code: BashCodeExecutionToolResultErrorCode`

                - `"invalid_tool_input"`

                - `"unavailable"`

                - `"too_many_requests"`

                - `"execution_time_exceeded"`

                - `"output_file_too_large"`

            - `BashCodeExecutionResultBlockParam object`

              - `type: "bash_code_execution_result"`

              - `content: array of BashCodeExecutionOutputBlockParam`

                - `type: "bash_code_execution_output"`

                - `file_id: string`

              - `return_code: number`

              - `stderr: string`

              - `stdout: string`

          - `tool_use_id: string`

            pattern: ^srvtoolu_[a-zA-Z0-9_]+$

          - `cache_control: optional CacheControlEphemeral or null`

            Create a cache control breakpoint at this content block.

        - `TextEditorCodeExecutionToolResultBlockParam object`

          - `type: "text_editor_code_execution_tool_result"`

          - `content: TextEditorCodeExecutionToolResultErrorParam or TextEditorCodeExecutionViewResultBlockParam or TextEditorCodeExecutionCreateResultBlockParam or TextEditorCodeExecutionStrReplaceResultBlockParam`

            - `TextEditorCodeExecutionToolResultErrorParam object`

              - `type: "text_editor_code_execution_tool_result_error"`

              - `error_code: TextEditorCodeExecutionToolResultErrorCode`

                - `"invalid_tool_input"`

                - `"unavailable"`

                - `"too_many_requests"`

                - `"execution_time_exceeded"`

                - `"file_not_found"`

              - `error_message: optional string or null`

            - `TextEditorCodeExecutionViewResultBlockParam object`

              - `type: "text_editor_code_execution_view_result"`

              - `content: string`

              - `file_type: "text" or "image" or "pdf"`

                - `"text"`

                - `"image"`

                - `"pdf"`

              - `num_lines: optional number or null`

              - `start_line: optional number or null`

              - `total_lines: optional number or null`

            - `TextEditorCodeExecutionCreateResultBlockParam object`

              - `type: "text_editor_code_execution_create_result"`

              - `is_file_update: boolean`

            - `TextEditorCodeExecutionStrReplaceResultBlockParam object`

              - `type: "text_editor_code_execution_str_replace_result"`

              - `lines: optional array of string or null`

              - `new_lines: optional number or null`

              - `new_start: optional number or null`

              - `old_lines: optional number or null`

              - `old_start: optional number or null`

          - `tool_use_id: string`

            pattern: ^srvtoolu_[a-zA-Z0-9_]+$

          - `cache_control: optional CacheControlEphemeral or null`

            Create a cache control breakpoint at this content block.

        - `ToolSearchToolResultBlockParam object`

          - `type: "tool_search_tool_result"`

          - `content: ToolSearchToolResultErrorParam or ToolSearchToolSearchResultBlockParam`

            - `ToolSearchToolResultErrorParam object`

              - `type: "tool_search_tool_result_error"`

              - `error_code: ToolSearchToolResultErrorCode`

                - `"invalid_tool_input"`

                - `"unavailable"`

                - `"too_many_requests"`

                - `"execution_time_exceeded"`

              - `error_message: optional string or null`

            - `ToolSearchToolSearchResultBlockParam object`

              - `type: "tool_search_tool_search_result"`

              - `tool_references: array of ToolReferenceBlockParam`

                - `type: "tool_reference"`

                - `tool_name: string`

                  minLength: 1, maxLength: 256, pattern: ^[a-zA-Z0-9_-]{1,256}$

                - `cache_control: optional CacheControlEphemeral or null`

                  Create a cache control breakpoint at this content block.

          - `tool_use_id: string`

            pattern: ^srvtoolu_[a-zA-Z0-9_]+$

          - `cache_control: optional CacheControlEphemeral or null`

            Create a cache control breakpoint at this content block.

        - `ContainerUploadBlockParam object`

          A content block that represents a file to upload to the container.
          Files uploaded via this block are available in the container's input directory.

          - `type: "container_upload"`

          - `file_id: string`

          - `cache_control: optional CacheControlEphemeral or null`

            Create a cache control breakpoint at this content block.

    - `role: "user"`

  - `AssistantMessageParam object`

    - `content: MessageContentParam`

    - `role: "assistant"`

  - `SystemMessageParam object`

    - `content: string or array of TextBlockParam`

      - `string`

      - `Blocks = array of TextBlockParam`

        - `type: "text"`

        - `text: string`

          minLength: 1

        - `cache_control: optional CacheControlEphemeral or null`

          Create a cache control breakpoint at this content block.

        - `citations: optional array of TextCitationParam or null`

    - `role: "system"`
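
  As a minimal sketch of how these blocks can be assembled, the `messages` value below pairs a text block with a `container_upload` block in one `user` turn. The prompt text is illustrative and `file_HYPOTHETICAL` is a hypothetical placeholder for the ID of a file you have already uploaded:

  ```json
  [
    {
      "role": "user",
      "content": [
        { "type": "text", "text": "Summarize the uploaded file." },
        { "type": "container_upload", "file_id": "file_HYPOTHETICAL" }
      ]
    }
  ]
  ```

  A successful `tool_search_tool_result` block might look like the sketch below. The `tool_use_id` is a hypothetical value chosen only to match the `srvtoolu_` pattern, and `get_stock_price` is assumed to be a tool defined in `tools`:

  ```json
  {
    "type": "tool_search_tool_result",
    "tool_use_id": "srvtoolu_HYPOTHETICAL",
    "content": {
      "type": "tool_search_tool_search_result",
      "tool_references": [
        { "type": "tool_reference", "tool_name": "get_stock_price" }
      ]
    }
  }
  ```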

- `model: Model`

  The model that will complete your prompt.

  See [models](https://docs.anthropic.com/en/docs/models-overview) for additional details and options.

  - `"claude-opus-5-6"`

    Powerful intelligence for coding, knowledge work, and long-running agents

  - `"claude-sonnet-5-6"`

    Efficient model for coding and agents

  - `"claude-fable-5-2"`

    Built for the most ambitious work in coding, enterprise workflows, and the sciences

  - `"claude-mythos-5-2"`

    Built for the most demanding cybersecurity and life sciences research, available through verification programs

  - `"claude-haiku-5-5"`

    Fastest model for high-volume, real-time tasks

  - `"claude-sonnet-5-5"`

    Efficient model for coding and agents

  - `"claude-fable-5-1"`

    Frontier intelligence for ambitious tasks across coding, scientific discovery, and enterprise workflows

  - `"claude-opus-5-5"`

    Powerful intelligence for coding, knowledge work, and long-running agents

  - `"claude-mythos-5-1"`

    Our most capable model for cybersecurity and biology research, available through trusted access programs

  - `"claude-sonnet-5"`

    Efficient model for coding and agents

  - `"claude-fable-5"`

    Next generation of intelligence for the hardest knowledge work and coding problems

  - `"claude-mythos-5"`

    Most capable model for cybersecurity and biology research

  - `"claude-opus-5"`

    Powerful intelligence for long-running agents and coding

  - `"claude-opus-4-8"`

    Powerful intelligence for long-running agents and coding

  - `"claude-opus-4-7"`

    Powerful intelligence for long-running agents and coding

  - `"claude-opus-4-6"`

    Powerful intelligence for long-running agents and coding

  - `"claude-sonnet-4-6"`

    Best combination of speed and intelligence

  - `"claude-haiku-4-5"`

  - `"claude-haiku-4-5-20251001"`

  - `"claude-opus-4-5"`

    **Deprecated**: Will reach end-of-life on January 22, 2027. Please migrate to claude-opus-5-5. Visit https://docs.anthropic.com/en/docs/resources/model-deprecations for more information.

    Powerful intelligence for long-running agents and coding

  - `"claude-opus-4-5-20251101"`

    **Deprecated**: Will reach end-of-life on January 22, 2027. Please migrate to claude-opus-5-5. Visit https://docs.anthropic.com/en/docs/resources/model-deprecations for more information.

    Powerful intelligence for long-running agents and coding

  - `string`
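
  A minimal request body needs only `model` and `messages`. In this sketch, the model ID is one arbitrary choice from the list above and the message text is illustrative:

  ```json
  {
    "model": "claude-opus-4-6",
    "messages": [
      { "role": "user", "content": "Hello, Claude" }
    ]
  }
  ```

  Counts can differ between models, so it is generally safest to pass the same `model` you plan to use when creating the Message.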

- `cache_control: optional CacheControlEphemeral or null`

  Top-level cache control automatically applies a `cache_control` marker to the last cacheable block in the request.
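
  For example, a request body using the top-level form might look like this sketch, assuming `CacheControlEphemeral` is written as `{"type": "ephemeral"}`. The model ID and text values are illustrative:

  ```json
  {
    "model": "claude-opus-4-6",
    "cache_control": { "type": "ephemeral" },
    "system": "You are a helpful assistant.",
    "messages": [
      { "role": "user", "content": "Hello, Claude" }
    ]
  }
  ```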

- `output_config: optional OutputConfig`

  Configuration options for the model's output, such as the output format.

  - `effort: optional "low" or "medium" or "high" or 2 more or null`

    How much effort the model should put into its response. Higher effort levels may result in more thorough analysis but take longer.

    Valid values are `low`, `medium`, `high`, `xhigh`, and `max`.

    - `"low"`

    - `"medium"`

    - `"high"`

    - `"xhigh"`

    - `"max"`

  - `format: optional JSONOutputFormat or null`

    A schema that specifies Claude's output format in responses. See [structured outputs](https://platform.claude.com/docs/en/build-with-claude/structured-outputs?sdk=http).

    - `type: "json_schema"`

    - `schema: map[unknown]`

      The JSON schema for the output format.
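
  As a sketch, an `output_config` value that sets both fields might look like this. The `ticker` and `price` properties are hypothetical, and which `effort` levels are accepted may depend on the model:

  ```json
  {
    "effort": "medium",
    "format": {
      "type": "json_schema",
      "schema": {
        "type": "object",
        "properties": {
          "ticker": { "type": "string" },
          "price": { "type": "number" }
        },
        "required": ["ticker", "price"],
        "additionalProperties": false
      }
    }
  }
  ```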

- `speed: optional "standard" or "fast" or null`

  The inference speed mode for this request. `"fast"` enables high output-tokens-per-second inference.

  Some models require the `fast-mode-2026-02-01` beta header when `speed` is `"fast"`. See [fast mode](https://platform.claude.com/docs/en/build-with-claude/fast-mode?sdk=http) for which models.

  - `"standard"`

  - `"fast"`

- `system: optional string or array of TextBlockParam`

  System prompt.

  A system prompt is a way of providing context and instructions to Claude, such as specifying a particular goal or role. See our [guide to system prompts](https://platform.claude.com/docs/en/build-with-claude/prompt-engineering/claude-prompting-best-practices?sdk=http#give-claude-a-role).

  - `string`

  - `array of TextBlockParam`

    - `type: "text"`

    - `text: string`

      minLength: 1

    - `cache_control: optional CacheControlEphemeral or null`

      Create a cache control breakpoint at this content block.

    - `citations: optional array of TextCitationParam or null`
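
  The string form is the simplest. The array form is useful when you want per-block options such as `cache_control`. In this sketch the prompt text is illustrative, and the breakpoint assumes `CacheControlEphemeral` is written as `{"type": "ephemeral"}`:

  ```json
  [
    {
      "type": "text",
      "text": "You are a financial analyst who answers concisely.",
      "cache_control": { "type": "ephemeral" }
    }
  ]
  ```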

- `thinking: optional ThinkingConfigParam`

  Configuration for Claude's thinking.

  With `{"type": "adaptive"}`, Claude decides when and how much to think. With `{"type": "enabled"}` (manual extended thinking), you set a `budget_tokens` of at least 1,024. Thinking tokens count toward your `max_tokens` limit.

  Which `type` values are accepted, and what happens when you omit `thinking`, depend on the model. See [thinking](https://platform.claude.com/docs/en/build-with-claude/thinking?sdk=http#configuring-thinking) for each model's behavior.

  - `ThinkingConfigEnabled object`

    - `type: "enabled"`

    - `budget_tokens: number`

      Determines how many tokens Claude can use for its internal reasoning process. Larger budgets can enable more thorough analysis for complex problems, improving response quality.

      Must be ≥1024 and less than `max_tokens`.

      See [extended thinking](https://platform.claude.com/docs/en/build-with-claude/extended-thinking?sdk=http) for details.

      minimum: 1024

    - `display: optional "summarized" or "omitted" or null`

      Controls how thinking content appears in the response. When set to `summarized`, thinking is returned normally. When set to `omitted`, thinking content is redacted but a signature is returned for multi-turn continuity. The default depends on the model; see [Controlling thinking display](https://platform.claude.com/docs/en/build-with-claude/thinking?sdk=http#controlling-thinking-display).

      - `"summarized"`

      - `"omitted"`

  - `ThinkingConfigDisabled object`

    - `type: "disabled"`

  - `ThinkingConfigBetweenTools object`

    - `type: "between_tools"`

  - `ThinkingConfigAdaptive object`

    - `type: "adaptive"`

    - `display: optional "summarized" or "omitted" or null`

      Controls how thinking content appears in the response. When set to `summarized`, thinking is returned normally. When set to `omitted`, thinking content is redacted but a signature is returned for multi-turn continuity. The default depends on the model; see [Controlling thinking display](https://platform.claude.com/docs/en/build-with-claude/thinking?sdk=http#controlling-thinking-display).

      - `"summarized"`

      - `"omitted"`
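
  Two possible `thinking` values are sketched below, assuming the chosen model accepts the given `type`. The first uses manual extended thinking with an arbitrary budget above the 1,024-token minimum:

  ```json
  { "type": "enabled", "budget_tokens": 2048, "display": "summarized" }
  ```

  The second lets Claude decide when and how much to think, so it takes no `budget_tokens`:

  ```json
  { "type": "adaptive", "display": "omitted" }
  ```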

- `tool_choice: optional ToolChoice`

  How the model should use the provided tools. The model can use a specific tool, use any available tool, decide for itself, or not use tools at all.

  - `ToolChoiceAuto object`

    The model will automatically decide whether to use tools.

    - `type: "auto"`

    - `disable_parallel_tool_use: optional boolean`

      Whether to disable parallel tool use.

      Defaults to `false`. If set to `true`, the model will output at most one tool use.

  - `ToolChoiceAny object`

    The model will use any available tools.

    - `type: "any"`

    - `disable_parallel_tool_use: optional boolean`

      Whether to disable parallel tool use.

      Defaults to `false`. If set to `true`, the model will output exactly one tool use.

  - `ToolChoiceTool object`

    The model will use the tool specified by `tool_choice.name`.

    - `type: "tool"`

    - `name: string`

      The name of the tool to use.

    - `disable_parallel_tool_use: optional boolean`

      Whether to disable parallel tool use.

      Defaults to `false`. If set to `true`, the model will output exactly one tool use.

  - `ToolChoiceNone object`

    The model will not be allowed to use tools.

    - `type: "none"`
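
  For example, a `tool_choice` value that forces exactly one call to a named tool might look like this sketch, assuming a tool named `get_stock_price` is defined in `tools`:

  ```json
  {
    "type": "tool",
    "name": "get_stock_price",
    "disable_parallel_tool_use": true
  }
  ```

  With `"type": "auto"` instead (and no `name`), the same flag means at most one tool use, since the model may choose not to call a tool at all.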

- `tools: optional array of MessageCountTokensTool`

  Definitions of tools that the model may use.

  If you include `tools` in your API request, the model may return `tool_use` content blocks that represent its use of those tools. You can then run those tools with the input the model generated and optionally return the results to the model in `tool_result` content blocks.

  There are two types of tools: **client tools** and **server tools**. The behavior described below applies to client tools. Each [server tool](https://platform.claude.com/docs/en/agents-and-tools/tool-use/server-tools?sdk=http) has its own behavior, so see its individual documentation (e.g., the [web search tool](https://platform.claude.com/docs/en/agents-and-tools/tool-use/web-search-tool?sdk=http)).

  Each tool definition includes:

  * `name`: Name of the tool.
  * `description`: Optional but strongly recommended description of the tool.
  * `input_schema`: [JSON schema](https://json-schema.org/draft/2020-12) for the tool `input` shape that the model will produce in `tool_use` output content blocks.

  For example, if you defined `tools` as:

  ```json
  [
    {
      "name": "get_stock_price",
      "description": "Get the current stock price for a given ticker symbol.",
      "input_schema": {
        "type": "object",
        "properties": {
          "ticker": {
            "type": "string",
            "description": "The stock ticker symbol, e.g. AAPL for Apple Inc."
          }
        },
        "required": ["ticker"]
      }
    }
  ]
  ```

  And then asked the model "What's the S&P 500 at today?", the model might produce `tool_use` content blocks in the response like this:

  ```json
  [
    {
      "type": "tool_use",
      "id": "toolu_01D7FLrfh4GYq7yT1ULFeyMV",
      "name": "get_stock_price",
      "input": { "ticker": "^GSPC" }
    }
  ]
  ```

  You might then run your `get_stock_price` tool with `{"ticker": "^GSPC"}` as input and return the following to the model in a subsequent `user` message:

  ```json
  [
    {
      "type": "tool_result",
      "tool_use_id": "toolu_01D7FLrfh4GYq7yT1ULFeyMV",
      "content": "259.75 USD"
    }
  ]
  ```

  Tools can be used for workflows that include running client-side tools and functions, or more generally whenever you want the model to produce a particular JSON structure of output.

  See our [guide](https://platform.claude.com/docs/en/agents-and-tools/tool-use/overview?sdk=http) for more details.
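
  Putting the three snippets above together, a token-count request for the whole exchange might look like this sketch. The model ID is an arbitrary choice, and the property description is dropped from the schema for brevity:

  ```json
  {
    "model": "claude-opus-4-6",
    "tools": [
      {
        "name": "get_stock_price",
        "description": "Get the current stock price for a given ticker symbol.",
        "input_schema": {
          "type": "object",
          "properties": { "ticker": { "type": "string" } },
          "required": ["ticker"]
        }
      }
    ],
    "messages": [
      { "role": "user", "content": "What's the S&P 500 at today?" },
      {
        "role": "assistant",
        "content": [
          {
            "type": "tool_use",
            "id": "toolu_01D7FLrfh4GYq7yT1ULFeyMV",
            "name": "get_stock_price",
            "input": { "ticker": "^GSPC" }
          }
        ]
      },
      {
        "role": "user",
        "content": [
          {
            "type": "tool_result",
            "tool_use_id": "toolu_01D7FLrfh4GYq7yT1ULFeyMV",
            "content": "259.75 USD"
          }
        ]
      }
    ]
  }
  ```

  The `tool_use_id` in the result matches the `id` of the `tool_use` block it answers.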

  - `Tool object`

    - `type: optional "custom" or null`

    - `input_schema: object`

      [JSON schema](https://json-schema.org/draft/2020-12) for this tool's input.

      This defines the shape of the `input` that your tool accepts and that the model will produce.

      - `type: "object"`

      - `properties: optional map[unknown] or null`

      - `required: optional array of string or null`

    - `name: string`

      Name of the tool.

      The model calls the tool by this name, and it appears in `tool_use` blocks.

      minLength: 1, maxLength: 128, pattern: ^[a-zA-Z0-9_-]{1,128}$

    - `allowed_callers: optional array of "direct" or "code_execution_20250825" or "code_execution_20260120" or "code_execution_20260521"`

      - `"direct"`

      - `"code_execution_20250825"`

      - `"code_execution_20260120"`

      - `"code_execution_20260521"`

    - `cache_control: optional CacheControlEphemeral or null`

      Create a cache control breakpoint at this content block.

    - `defer_loading: optional boolean`

      If `true`, the tool is not included in the initial system prompt. It is loaded only when tool search returns it via a `tool_reference`.

    - `description: optional string`

      Description of what this tool does.

      Tool descriptions should be as detailed as possible. The more information that the model has about what the tool is and how to use it, the better it will perform. You can use natural language descriptions to reinforce important aspects of the tool input JSON schema.

    - `eager_input_streaming: optional boolean or null`

      Enable eager input streaming for this tool. When `true`, tool input parameters are streamed incrementally as they are generated, and types are inferred on the fly instead of buffering the full JSON output. When `false`, streaming is disabled for this tool even if the `fine-grained-tool-streaming` beta is active. When `null` (default), the behavior is determined by the beta headers.

    - `input_examples: optional array of map[unknown]`

    - `strict: optional boolean`

      When `true`, guarantees schema validation on tool names and inputs.
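
    A custom tool definition using some of the optional fields might look like this sketch. It reuses the `get_stock_price` example; the `AAPL` sample input is illustrative, and `"additionalProperties": false` is included on the assumption that strict validation expects a closed schema:

    ```json
    {
      "type": "custom",
      "name": "get_stock_price",
      "description": "Get the current stock price for a given ticker symbol.",
      "input_schema": {
        "type": "object",
        "properties": { "ticker": { "type": "string" } },
        "required": ["ticker"],
        "additionalProperties": false
      },
      "input_examples": [{ "ticker": "AAPL" }],
      "strict": true
    }
    ```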

  - `ToolBash20250124 object`

    - `type: "bash_20250124"`

    - `name: "bash"`

      Name of the tool.

      The model calls the tool by this name, and it appears in `tool_use` blocks.

    - `allowed_callers: optional array of "direct" or "code_execution_20250825" or "code_execution_20260120" or "code_execution_20260521"`

      - `"direct"`

      - `"code_execution_20250825"`

      - `"code_execution_20260120"`

      - `"code_execution_20260521"`

    - `cache_control: optional CacheControlEphemeral or null`

      Create a cache control breakpoint at this content block.

    - `defer_loading: optional boolean`

      If `true`, the tool is not included in the initial system prompt. It is loaded only when tool search returns it via a `tool_reference`.

    - `input_examples: optional array of map[unknown]`

    - `strict: optional boolean`

      When `true`, guarantees schema validation on tool names and inputs.

  - `CodeExecutionTool20250522 object`

    - `type: "code_execution_20250522"`

    - `name: "code_execution"`

      Name of the tool.

      The model calls the tool by this name, and it appears in `tool_use` blocks.

    - `allowed_callers: optional array of "direct" or "code_execution_20250825" or "code_execution_20260120" or "code_execution_20260521"`

      - `"direct"`

      - `"code_execution_20250825"`

      - `"code_execution_20260120"`

      - `"code_execution_20260521"`

    - `cache_control: optional CacheControlEphemeral or null`

      Create a cache control breakpoint at this content block.

    - `defer_loading: optional boolean`

      If `true`, the tool is not included in the initial system prompt. It is loaded only when tool search returns it via a `tool_reference`.

    - `strict: optional boolean`

      When `true`, guarantees schema validation on tool names and inputs.

  - `CodeExecutionTool20250825 object`

    - `type: "code_execution_20250825"`

    - `name: "code_execution"`

      Name of the tool.

      The model calls the tool by this name, and it appears in `tool_use` blocks.

    - `allowed_callers: optional array of "direct" or "code_execution_20250825" or "code_execution_20260120" or "code_execution_20260521"`

      - `"direct"`

      - `"code_execution_20250825"`

      - `"code_execution_20260120"`

      - `"code_execution_20260521"`

    - `cache_control: optional CacheControlEphemeral or null`

      Create a cache control breakpoint at this content block.

    - `defer_loading: optional boolean`

      If `true`, the tool is not included in the initial system prompt. It is loaded only when tool search returns it via a `tool_reference`.

    - `strict: optional boolean`

      When `true`, guarantees schema validation on tool names and inputs.

  - `CodeExecutionTool20260120 object`

    A `tools` entry for the code execution tool, version `code_execution_20260120`. It adds REPL state persistence to version `code_execution_20250825`.

    REPL state persistence applies with programmatic tool calling. With it, the Python interpreter state, such as variable bindings, persists across requests that reuse the container.

    See the [code execution tool guide](https://platform.claude.com/docs/en/agents-and-tools/tool-use/code-execution-tool?sdk=http#tool-versions) to learn what each tool version adds.

    - `type: "code_execution_20260120"`

    - `name: "code_execution"`

      Name of the tool.

      The model calls the tool by this name, and it appears in `tool_use` blocks.

    - `allowed_callers: optional array of "direct" or "code_execution_20250825" or "code_execution_20260120" or "code_execution_20260521"`

      - `"direct"`

      - `"code_execution_20250825"`

      - `"code_execution_20260120"`

      - `"code_execution_20260521"`

    - `cache_control: optional CacheControlEphemeral or null`

      Create a cache control breakpoint at this content block.

    - `defer_loading: optional boolean`

      If `true`, the tool is not included in the initial system prompt. It is loaded only when tool search returns it via a `tool_reference`.

    - `strict: optional boolean`

      When `true`, guarantees schema validation on tool names and inputs.
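
    As a sketch of a `tools` array for programmatic tool calling, the entry below is paired with the `get_stock_price` example tool. This assumes that listing the version string in a custom tool's `allowed_callers` is what lets code in the container call that tool:

    ```json
    [
      { "type": "code_execution_20260120", "name": "code_execution" },
      {
        "name": "get_stock_price",
        "description": "Get the current stock price for a given ticker symbol.",
        "input_schema": {
          "type": "object",
          "properties": { "ticker": { "type": "string" } },
          "required": ["ticker"]
        },
        "allowed_callers": ["code_execution_20260120"]
      }
    ]
    ```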

  - `CodeExecutionTool20260521 object`

    Code execution tool with REPL state persistence.

    - `type: "code_execution_20260521"`

    - `name: "code_execution"`

      Name of the tool.

      The model calls the tool by this name, and it appears in `tool_use` blocks.

    - `allowed_callers: optional array of "direct" or "code_execution_20250825" or "code_execution_20260120" or "code_execution_20260521"`

      - `"direct"`

      - `"code_execution_20250825"`

      - `"code_execution_20260120"`

      - `"code_execution_20260521"`

    - `cache_control: optional CacheControlEphemeral or null`

      Create a cache control breakpoint at this content block.

    - `defer_loading: optional boolean`

      If `true`, the tool is not included in the initial system prompt. It is loaded only when tool search returns it via a `tool_reference`.

    - `strict: optional boolean`

      When `true`, guarantees schema validation on tool names and inputs.

  - `BrowserToolset20260801 object`

    The browser toolset: a single `tools[]` entry (with no `name`) that declares the browser tool family. The model is served the family's tool, and any members disabled via `configs` are removed from its schema.

    - `type: "browser_toolset_20260801"`

    - `cache_control: optional CacheControlEphemeral or null`

      Create a cache control breakpoint at this content block.

    - `configs: optional BrowserToolsetConfigs or null`

      Sparse per-member overrides, keyed by member name. Absent, `null`, and `{}` are equivalent; a member's defaults apply wherever its key is absent.
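
      For example, a toolset entry that withholds two members and leaves every other member at its default might look like this sketch. The choice of members is illustrative:

      ```json
      {
        "type": "browser_toolset_20260801",
        "configs": {
          "javascript_exec": { "enabled": false },
          "file_upload": { "enabled": false }
        }
      }
      ```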

      - `type: optional BrowserTypeConfig or null`

        `type`'s config overrides.

        - `defer_loading: optional boolean or null`

          Defer loading for this member. Must resolve to the same value on every enabled member of the toolset.

        - `enabled: optional boolean or null`

          Whether this member is offered to the model. The default varies by member; see the toolset's documentation. A member whose `enabled` value resolves to `false` is withheld from the served schema.

      - `close_tab: optional BrowserCloseTabConfig or null`

        `close_tab`'s config overrides.

        - `defer_loading: optional boolean or null`

          Defer loading for this member. Must resolve to the same value on every enabled member of the toolset.

        - `enabled: optional boolean or null`

          Whether this member is offered to the model. The default varies by member; see the toolset's documentation. A member whose `enabled` value resolves to `false` is withheld from the served schema.

      - `double_click: optional BrowserDoubleClickConfig or null`

        `double_click`'s config overrides.

        - `defer_loading: optional boolean or null`

          Defer loading for this member. Must resolve to the same value on every enabled member of the toolset.

        - `enabled: optional boolean or null`

          Whether this member is offered to the model. The default varies by member; see the toolset's documentation. A member whose `enabled` value resolves to `false` is withheld from the served schema.

      - `file_upload: optional BrowserFileUploadConfig or null`

        `file_upload`'s config overrides.

        - `defer_loading: optional boolean or null`

          Defer loading for this member. Must resolve to the same value on every enabled member of the toolset.

        - `enabled: optional boolean or null`

          Whether this member is offered to the model. The default varies by member; see the toolset's documentation. A member whose `enabled` value resolves to `false` is withheld from the served schema.

      - `find: optional BrowserFindConfig or null`

        `find`'s config overrides.

        - `defer_loading: optional boolean or null`

          Defer loading for this member. Must resolve to the same value on every enabled member of the toolset.

        - `enabled: optional boolean or null`

          Whether this member is offered to the model. The default varies by member; see the toolset's documentation. A member whose `enabled` value resolves to `false` is withheld from the served schema.

      - `form_input: optional BrowserFormInputConfig or null`

        `form_input`'s config overrides.

        - `defer_loading: optional boolean or null`

          Defer loading for this member. Must resolve to the same value on every enabled member of the toolset.

        - `enabled: optional boolean or null`

          Whether this member is offered to the model. The default varies by member; see the toolset's documentation. A member whose `enabled` value resolves to `false` is withheld from the served schema.

      - `get_page_text: optional BrowserGetPageTextConfig or null`

        `get_page_text`'s config overrides.

        - `defer_loading: optional boolean or null`

          Defer loading for this member. Must resolve to the same value on every enabled member of the toolset.

        - `enabled: optional boolean or null`

          Whether this member is offered to the model. The default varies by member; see the toolset's documentation. A member whose `enabled` value resolves to `false` is withheld from the served schema.

      - `hold_key: optional BrowserHoldKeyConfig or null`

        `hold_key`'s config overrides.

        - `defer_loading: optional boolean or null`

          Defer loading for this member. Must resolve to the same value on every enabled member of the toolset.

        - `enabled: optional boolean or null`

          Whether this member is offered to the model. The default varies by member; see the toolset's documentation. A member whose `enabled` value resolves to `false` is withheld from the served schema.

      - `hover: optional BrowserHoverConfig or null`

        `hover`'s config overrides.

        - `defer_loading: optional boolean or null`

          Defer loading for this member. Must resolve to the same value on every enabled member of the toolset.

        - `enabled: optional boolean or null`

          Whether this member is offered to the model. The default varies by member; see the toolset's documentation. A member whose `enabled` value resolves to `false` is withheld from the served schema.

      - `javascript_exec: optional BrowserJavaScriptExecConfig or null`

        `javascript_exec`'s config overrides.

        - `defer_loading: optional boolean or null`

          Defer loading for this member. Must resolve to the same value on every enabled member of the toolset.

        - `enabled: optional boolean or null`

          Whether this member is offered to the model. The default varies by member; see the toolset's documentation. A member whose `enabled` value resolves to `false` is withheld from the served schema.

      - `key: optional BrowserKeyConfig or null`

        `key`'s config overrides.

        - `defer_loading: optional boolean or null`

          Defer loading for this member. Must resolve to the same value on every enabled member of the toolset.

        - `enabled: optional boolean or null`

          Whether this member is offered to the model. The default varies by member; see the toolset's documentation. A member whose `enabled` value resolves to `false` is withheld from the served schema.

      - `left_click: optional BrowserLeftClickConfig or null`

        `left_click`'s config overrides.

        - `defer_loading: optional boolean or null`

          Defer loading for this member. Must resolve to the same value on every enabled member of the toolset.

        - `enabled: optional boolean or null`

          Whether this member is offered to the model. The default varies by member; see the toolset's documentation. A member whose `enabled` value resolves to `false` is withheld from the served schema.

      - `left_click_drag: optional BrowserLeftClickDragConfig or null`

        `left_click_drag`'s config overrides.

        - `defer_loading: optional boolean or null`

          Defer loading for this member. Must resolve to the same value on every enabled member of the toolset.

        - `enabled: optional boolean or null`

          Whether this member is offered to the model. The default varies by member; see the toolset's documentation. A member whose `enabled` value resolves to `false` is withheld from the served schema.

      - `left_mouse_down: optional BrowserLeftMouseDownConfig or null`

        `left_mouse_down`'s config overrides.

        - `defer_loading: optional boolean or null`

          Defer loading for this member. Must resolve to the same value on every enabled member of the toolset.

        - `enabled: optional boolean or null`

          Whether this member is offered to the model. The default varies by member; see the toolset's documentation. A member whose `enabled` value resolves to `false` is withheld from the served schema.

      - `left_mouse_up: optional BrowserLeftMouseUpConfig or null`

        `left_mouse_up`'s config overrides.

        - `defer_loading: optional boolean or null`

          Defer loading for this member. Must resolve to the same value on every enabled member of the toolset.

        - `enabled: optional boolean or null`

          Whether this member is offered to the model. The default varies by member; see the toolset's documentation. A member whose `enabled` value resolves to `false` is withheld from the served schema.

      - `list_tabs: optional BrowserListTabsConfig or null`

        `list_tabs`'s config overrides.

        - `defer_loading: optional boolean or null`

          Defer loading for this member. Must resolve to the same value on every enabled member of the toolset.

        - `enabled: optional boolean or null`

          Whether this member is offered to the model. The default varies by member; see the toolset's documentation. A member whose `enabled` value resolves to `false` is withheld from the served schema.

      - `middle_click: optional BrowserMiddleClickConfig or null`

        `middle_click`'s config overrides.

        - `defer_loading: optional boolean or null`

          Defer loading for this member. Must resolve to the same value on every enabled member of the toolset.

        - `enabled: optional boolean or null`

          Whether this member is offered to the model. The default varies by member; see the toolset's documentation. A member whose `enabled` value resolves to `false` is withheld from the served schema.

      - `mouse_move: optional BrowserMouseMoveConfig or null`

        `mouse_move`'s config overrides.

        - `defer_loading: optional boolean or null`

          Defer loading for this member. Must resolve to the same value on every enabled member of the toolset.

        - `enabled: optional boolean or null`

          Whether this member is offered to the model. The default varies by member; see the toolset's documentation. A member whose `enabled` value resolves to `false` is withheld from the served schema.

      - `navigate: optional BrowserNavigateConfig or null`

        `navigate`'s config overrides.

        - `defer_loading: optional boolean or null`

          Defer loading for this member. Must resolve to the same value on every enabled member of the toolset.

        - `enabled: optional boolean or null`

          Whether this member is offered to the model. The default varies by member; see the toolset's documentation. A member whose `enabled` value resolves to `false` is withheld from the served schema.

      - `new_tab: optional BrowserNewTabConfig or null`

        `new_tab`'s config overrides.

        - `defer_loading: optional boolean or null`

          Defer loading for this member. Must resolve to the same value on every enabled member of the toolset.

        - `enabled: optional boolean or null`

          Whether this member is offered to the model. The default varies by member; see the toolset's documentation. A member whose `enabled` value resolves to `false` is withheld from the served schema.

      - `read_console: optional BrowserReadConsoleConfig or null`

        `read_console`'s config overrides.

        - `defer_loading: optional boolean or null`

          Defer loading for this member. Must resolve to the same value on every enabled member of the toolset.

        - `enabled: optional boolean or null`

          Whether this member is offered to the model. The default varies by member; see the toolset's documentation. A member whose `enabled` value resolves to `false` is withheld from the served schema.

      - `read_network: optional BrowserReadNetworkConfig or null`

        `read_network`'s config overrides.

        - `defer_loading: optional boolean or null`

          Defer loading for this member. Must resolve to the same value on every enabled member of the toolset.

        - `enabled: optional boolean or null`

          Whether this member is offered to the model. The default varies by member; see the toolset's documentation. A member whose `enabled` value resolves to `false` is withheld from the served schema.

      - `read_page: optional BrowserReadPageConfig or null`

        `read_page`'s config overrides.

        - `defer_loading: optional boolean or null`

          Defer loading for this member. Must resolve to the same value on every enabled member of the toolset.

        - `enabled: optional boolean or null`

          Whether this member is offered to the model. The default varies by member; see the toolset's documentation. A member whose `enabled` value resolves to `false` is withheld from the served schema.

      - `right_click: optional BrowserRightClickConfig or null`

        `right_click`'s config overrides.

        - `defer_loading: optional boolean or null`

          Defer loading for this member. Must resolve to the same value on every enabled member of the toolset.

        - `enabled: optional boolean or null`

          Whether this member is offered to the model. The default varies by member; see the toolset's documentation. A member whose `enabled` value resolves to `false` is withheld from the served schema.

      - `screenshot: optional BrowserScreenshotConfig or null`

        `screenshot`'s config overrides.

        - `defer_loading: optional boolean or null`

          Defer loading for this member. Must resolve to the same value on every enabled member of the toolset.

        - `enabled: optional boolean or null`

          Whether this member is offered to the model. The default is set per member, as described in the toolset's documentation. A member whose `enabled` resolves to `false` is withheld from the served schema.

      - `scroll: optional BrowserScrollConfig or null`

        `scroll`'s config overrides.

        - `defer_loading: optional boolean or null`

          Defer loading for this member. Must resolve to the same value on every enabled member of the toolset.

        - `enabled: optional boolean or null`

          Whether this member is offered to the model. The default is set per member, as described in the toolset's documentation. A member whose `enabled` resolves to `false` is withheld from the served schema.

      - `scroll_to: optional BrowserScrollToConfig or null`

        `scroll_to`'s config overrides.

        - `defer_loading: optional boolean or null`

          Defer loading for this member. Must resolve to the same value on every enabled member of the toolset.

        - `enabled: optional boolean or null`

          Whether this member is offered to the model. The default is set per member, as described in the toolset's documentation. A member whose `enabled` resolves to `false` is withheld from the served schema.

      - `switch_tab: optional BrowserSwitchTabConfig or null`

        `switch_tab`'s config overrides.

        - `defer_loading: optional boolean or null`

          Defer loading for this member. Must resolve to the same value on every enabled member of the toolset.

        - `enabled: optional boolean or null`

          Whether this member is offered to the model. The default is set per member, as described in the toolset's documentation. A member whose `enabled` resolves to `false` is withheld from the served schema.

      - `triple_click: optional BrowserTripleClickConfig or null`

        `triple_click`'s config overrides.

        - `defer_loading: optional boolean or null`

          Defer loading for this member. Must resolve to the same value on every enabled member of the toolset.

        - `enabled: optional boolean or null`

          Whether this member is offered to the model. The default is set per member, as described in the toolset's documentation. A member whose `enabled` resolves to `false` is withheld from the served schema.

      - `wait: optional BrowserWaitConfig or null`

        `wait`'s config overrides.

        - `defer_loading: optional boolean or null`

          Defer loading for this member. Must resolve to the same value on every enabled member of the toolset.

        - `enabled: optional boolean or null`

          Whether this member is offered to the model. The default is set per member, as described in the toolset's documentation. A member whose `enabled` resolves to `false` is withheld from the served schema.

      - `zoom: optional BrowserZoomConfig or null`

        `zoom`'s config overrides.

        - `defer_loading: optional boolean or null`

          Defer loading for this member. Must resolve to the same value on every enabled member of the toolset.

        - `enabled: optional boolean or null`

          Whether this member is offered to the model. The default is set per member, as described in the toolset's documentation. A member whose `enabled` resolves to `false` is withheld from the served schema.
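
      The rule that `defer_loading` must agree across enabled members can be sketched as a client-side check. This is a minimal illustration, not the API's own validation. The `deferLoadingIsConsistent` helper is hypothetical, and it takes each member's resolved values as sample data.

      ```typescript
      // A member's resolved settings.
      type Resolved = { defer_loading: boolean; enabled: boolean };

      // Hypothetical helper: true when all enabled members share one defer_loading value.
      function deferLoadingIsConsistent(members: Record<string, Resolved>): boolean {
        const values: boolean[] = [];
        Object.keys(members).forEach((member) => {
          // Disabled members are skipped; only enabled ones must agree.
          if (members[member].enabled) {
            values.push(members[member].defer_loading);
          }
        });
        return values.every((v) => v === values[0]);
      }

      // zoom is disabled, so of these three only read_page and screenshot need to match.
      const consistent = deferLoadingIsConsistent({
        read_page: { defer_loading: true, enabled: true },
        screenshot: { defer_loading: true, enabled: true },
        zoom: { defer_loading: false, enabled: false },
      }); // true

      // screenshot and zoom resolve to false, so the values differ.
      const inconsistent = deferLoadingIsConsistent({
        read_page: { defer_loading: true, enabled: true },
        screenshot: { defer_loading: false, enabled: true },
        zoom: { defer_loading: false, enabled: true },
      }); // false
      ```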

  - `MemoryTool20250818 object`

    - `type: "memory_20250818"`

    - `name: "memory"`

      Name of the tool.

      This is how the tool will be called by the model and in `tool_use` blocks.

    - `allowed_callers: optional array of "direct" or "code_execution_20250825" or "code_execution_20260120" or "code_execution_20260521"`

      - `"direct"`

      - `"code_execution_20250825"`

      - `"code_execution_20260120"`

      - `"code_execution_20260521"`

    - `cache_control: optional CacheControlEphemeral or null`

      Create a cache control breakpoint at this content block.

    - `defer_loading: optional boolean`

      If true, the tool is not included in the initial system prompt. It is loaded only when tool search returns it via a `tool_reference`.

    - `input_examples: optional array of map[unknown]`

    - `strict: optional boolean`

      When true, guarantees schema validation on tool names and inputs.
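
    A minimal sketch of a request body that counts tokens with the memory tool attached. The model ID and the message text are placeholders, and the `cache_control` entry is optional.

    ```typescript
    // Body for POST /v1/messages/count_tokens.
    const memoryCountBody = {
      model: "YOUR_MODEL_ID", // placeholder, not a real model ID
      messages: [{ role: "user", content: "Remember that I prefer metric units." }], // sample text
      tools: [
        {
          type: "memory_20250818",
          name: "memory", // fixed name for this tool type
          cache_control: { type: "ephemeral" }, // optional cache breakpoint
        },
      ],
    };

    // Serialized JSON to send as the HTTP request body.
    const memoryPayload = JSON.stringify(memoryCountBody);
    ```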

  - `ComputerToolset20260801 object`

    The computer toolset: a single `tools[]` entry (with no `name`)
    that declares the computer tool family. The model is served the
    family's tool, with any members disabled via `configs` removed
    from its schema. Every member, including `zoom`, is enabled by
    default. The single-tool options `display_number` and `enable_zoom`
    are not fields of a toolset entry, which carries only `type`,
    `configs`, and `cache_control`. Zoom is controlled via
    `configs.zoom.enabled`.
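
    A minimal sketch of a toolset entry that turns zoom off, along with a local model of which members remain. The `servedMembers` helper is hypothetical, and `sampleMembers` is only a subset of the family.

    ```typescript
    type ComputerMemberConfig = { defer_loading?: boolean | null; enabled?: boolean | null };
    type ComputerConfigs = Record<string, ComputerMemberConfig | null | undefined>;
    type ComputerToolset = {
      type: "computer_toolset_20260801";
      configs?: ComputerConfigs | null;
    };

    // A tools[] entry: no `name`, and zoom is disabled through `configs`.
    const noZoom: ComputerToolset = {
      type: "computer_toolset_20260801",
      configs: { zoom: { enabled: false } },
    };

    // Illustrative subset of the family's members.
    const sampleMembers = ["screenshot", "left_click", "zoom"];

    // Hypothetical helper: every member is enabled unless explicitly set to false.
    function servedMembers(toolset: ComputerToolset): string[] {
      const configs: ComputerConfigs = toolset.configs || {};
      return sampleMembers.filter((member) => {
        const override = configs[member];
        return !override || override.enabled !== false;
      });
    }

    const served = servedMembers(noZoom); // ["screenshot", "left_click"]
    ```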

    - `type: "computer_toolset_20260801"`

    - `cache_control: optional CacheControlEphemeral or null`

      Create a cache control breakpoint at this content block.

    - `configs: optional ComputerToolsetConfigs or null`

      Sparse per-member overrides, keyed by member name. An absent value, `null`, and `{}` are equivalent; a member's defaults apply wherever its key is absent.

      - `type: optional ComputerTypeConfig or null`

        `type`'s config overrides.

        - `defer_loading: optional boolean or null`

          Defer loading for this member. Must resolve to the same value on every enabled member of the toolset.

        - `enabled: optional boolean or null`

          Whether this member is offered to the model. The default is set per member, as described in the toolset's documentation. A member whose `enabled` resolves to `false` is withheld from the served schema.

      - `cursor_position: optional ComputerCursorPositionConfig or null`

        `cursor_position`'s config overrides.

        - `defer_loading: optional boolean or null`

          Defer loading for this member. Must resolve to the same value on every enabled member of the toolset.

        - `enabled: optional boolean or null`

          Whether this member is offered to the model. The default is set per member, as described in the toolset's documentation. A member whose `enabled` resolves to `false` is withheld from the served schema.

      - `double_click: optional ComputerDoubleClickConfig or null`

        `double_click`'s config overrides.

        - `defer_loading: optional boolean or null`

          Defer loading for this member. Must resolve to the same value on every enabled member of the toolset.

        - `enabled: optional boolean or null`

          Whether this member is offered to the model. The default is set per member, as described in the toolset's documentation. A member whose `enabled` resolves to `false` is withheld from the served schema.

      - `hold_key: optional ComputerHoldKeyConfig or null`

        `hold_key`'s config overrides.

        - `defer_loading: optional boolean or null`

          Defer loading for this member. Must resolve to the same value on every enabled member of the toolset.

        - `enabled: optional boolean or null`

          Whether this member is offered to the model. The default is set per member, as described in the toolset's documentation. A member whose `enabled` resolves to `false` is withheld from the served schema.

      - `key: optional ComputerKeyConfig or null`

        `key`'s config overrides.

        - `defer_loading: optional boolean or null`

          Defer loading for this member. Must resolve to the same value on every enabled member of the toolset.

        - `enabled: optional boolean or null`

          Whether this member is offered to the model. The default is set per member, as described in the toolset's documentation. A member whose `enabled` resolves to `false` is withheld from the served schema.

      - `left_click: optional ComputerLeftClickConfig or null`

        `left_click`'s config overrides.

        - `defer_loading: optional boolean or null`

          Defer loading for this member. Must resolve to the same value on every enabled member of the toolset.

        - `enabled: optional boolean or null`

          Whether this member is offered to the model. The default is set per member, as described in the toolset's documentation. A member whose `enabled` resolves to `false` is withheld from the served schema.

      - `left_click_drag: optional ComputerLeftClickDragConfig or null`

        `left_click_drag`'s config overrides.

        - `defer_loading: optional boolean or null`

          Defer loading for this member. Must resolve to the same value on every enabled member of the toolset.

        - `enabled: optional boolean or null`

          Whether this member is offered to the model. The default is set per member, as described in the toolset's documentation. A member whose `enabled` resolves to `false` is withheld from the served schema.

      - `left_mouse_down: optional ComputerLeftMouseDownConfig or null`

        `left_mouse_down`'s config overrides.

        - `defer_loading: optional boolean or null`

          Defer loading for this member. Must resolve to the same value on every enabled member of the toolset.

        - `enabled: optional boolean or null`

          Whether this member is offered to the model. The default is set per member, as described in the toolset's documentation. A member whose `enabled` resolves to `false` is withheld from the served schema.

      - `left_mouse_up: optional ComputerLeftMouseUpConfig or null`

        `left_mouse_up`'s config overrides.

        - `defer_loading: optional boolean or null`

          Defer loading for this member. Must resolve to the same value on every enabled member of the toolset.

        - `enabled: optional boolean or null`

          Whether this member is offered to the model. The default is set per member, as described in the toolset's documentation. A member whose `enabled` resolves to `false` is withheld from the served schema.

      - `middle_click: optional ComputerMiddleClickConfig or null`

        `middle_click`'s config overrides.

        - `defer_loading: optional boolean or null`

          Defer loading for this member. Must resolve to the same value on every enabled member of the toolset.

        - `enabled: optional boolean or null`

          Whether this member is offered to the model. The default is set per member, as described in the toolset's documentation. A member whose `enabled` resolves to `false` is withheld from the served schema.

      - `mouse_move: optional ComputerMouseMoveConfig or null`

        `mouse_move`'s config overrides.

        - `defer_loading: optional boolean or null`

          Defer loading for this member. Must resolve to the same value on every enabled member of the toolset.

        - `enabled: optional boolean or null`

          Whether this member is offered to the model. The default is set per member, as described in the toolset's documentation. A member whose `enabled` resolves to `false` is withheld from the served schema.

      - `right_click: optional ComputerRightClickConfig or null`

        `right_click`'s config overrides.

        - `defer_loading: optional boolean or null`

          Defer loading for this member. Must resolve to the same value on every enabled member of the toolset.

        - `enabled: optional boolean or null`

          Whether this member is offered to the model. The default is set per member, as described in the toolset's documentation. A member whose `enabled` resolves to `false` is withheld from the served schema.

      - `screenshot: optional ComputerScreenshotConfig or null`

        `screenshot`'s config overrides.

        - `defer_loading: optional boolean or null`

          Defer loading for this member. Must resolve to the same value on every enabled member of the toolset.

        - `enabled: optional boolean or null`

          Whether this member is offered to the model. The default is set per member, as described in the toolset's documentation. A member whose `enabled` resolves to `false` is withheld from the served schema.

      - `scroll: optional ComputerScrollConfig or null`

        `scroll`'s config overrides.

        - `defer_loading: optional boolean or null`

          Defer loading for this member. Must resolve to the same value on every enabled member of the toolset.

        - `enabled: optional boolean or null`

          Whether this member is offered to the model. The default is set per member, as described in the toolset's documentation. A member whose `enabled` resolves to `false` is withheld from the served schema.

      - `triple_click: optional ComputerTripleClickConfig or null`

        `triple_click`'s config overrides.

        - `defer_loading: optional boolean or null`

          Defer loading for this member. Must resolve to the same value on every enabled member of the toolset.

        - `enabled: optional boolean or null`

          Whether this member is offered to the model. The default is set per member, as described in the toolset's documentation. A member whose `enabled` resolves to `false` is withheld from the served schema.

      - `wait: optional ComputerWaitConfig or null`

        `wait`'s config overrides.

        - `defer_loading: optional boolean or null`

          Defer loading for this member. Must resolve to the same value on every enabled member of the toolset.

        - `enabled: optional boolean or null`

          Whether this member is offered to the model. The default is set per member, as described in the toolset's documentation. A member whose `enabled` resolves to `false` is withheld from the served schema.

      - `zoom: optional ComputerZoomConfig or null`

        `zoom`'s config overrides.

        - `defer_loading: optional boolean or null`

          Defer loading for this member. Must resolve to the same value on every enabled member of the toolset.

        - `enabled: optional boolean or null`

          Whether this member is offered to the model. The default is set per member, as described in the toolset's documentation. A member whose `enabled` resolves to `false` is withheld from the served schema.

  - `ToolTextEditor20250124 object`

    - `type: "text_editor_20250124"`

    - `name: "str_replace_editor"`

      Name of the tool.

      This is how the tool will be called by the model and in `tool_use` blocks.

    - `allowed_callers: optional array of "direct" or "code_execution_20250825" or "code_execution_20260120" or "code_execution_20260521"`

      - `"direct"`

      - `"code_execution_20250825"`

      - `"code_execution_20260120"`

      - `"code_execution_20260521"`

    - `cache_control: optional CacheControlEphemeral or null`

      Create a cache control breakpoint at this content block.

    - `defer_loading: optional boolean`

      If true, the tool is not included in the initial system prompt. It is loaded only when tool search returns it via a `tool_reference`.

    - `input_examples: optional array of map[unknown]`

    - `strict: optional boolean`

      When true, guarantees schema validation on tool names and inputs.

  - `ToolTextEditor20250429 object`

    - `type: "text_editor_20250429"`

    - `name: "str_replace_based_edit_tool"`

      Name of the tool.

      This is how the tool will be called by the model and in `tool_use` blocks.

    - `allowed_callers: optional array of "direct" or "code_execution_20250825" or "code_execution_20260120" or "code_execution_20260521"`

      - `"direct"`

      - `"code_execution_20250825"`

      - `"code_execution_20260120"`

      - `"code_execution_20260521"`

    - `cache_control: optional CacheControlEphemeral or null`

      Create a cache control breakpoint at this content block.

    - `defer_loading: optional boolean`

      If true, the tool is not included in the initial system prompt. It is loaded only when tool search returns it via a `tool_reference`.

    - `input_examples: optional array of map[unknown]`

    - `strict: optional boolean`

      When true, guarantees schema validation on tool names and inputs.

  - `ToolTextEditor20250728 object`

    - `type: "text_editor_20250728"`

    - `name: "str_replace_based_edit_tool"`

      Name of the tool.

      This is how the tool will be called by the model and in `tool_use` blocks.

    - `allowed_callers: optional array of "direct" or "code_execution_20250825" or "code_execution_20260120" or "code_execution_20260521"`

      - `"direct"`

      - `"code_execution_20250825"`

      - `"code_execution_20260120"`

      - `"code_execution_20260521"`

    - `cache_control: optional CacheControlEphemeral or null`

      Create a cache control breakpoint at this content block.

    - `defer_loading: optional boolean`

      If true, the tool is not included in the initial system prompt. It is loaded only when tool search returns it via a `tool_reference`.

    - `input_examples: optional array of map[unknown]`

    - `max_characters: optional number or null`

      Maximum number of characters to display when viewing a file. If not specified, defaults to displaying the full file.

      minimum: 1

    - `strict: optional boolean`

      When true, guarantees schema validation on tool names and inputs.
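
    Each text editor version pairs a `type` with a fixed `name`, and only `text_editor_20250728` lists `max_characters`. A minimal sketch of building a matching entry follows; the `textEditorTool` helper is hypothetical and the limit of 10000 characters is an arbitrary example.

    ```typescript
    // type -> name pairs for the three text editor versions.
    const editorNames = {
      text_editor_20250124: "str_replace_editor",
      text_editor_20250429: "str_replace_based_edit_tool",
      text_editor_20250728: "str_replace_based_edit_tool",
    };

    type EditorType = keyof typeof editorNames;
    type EditorTool = { type: EditorType; name: string; max_characters?: number };

    // Hypothetical helper that builds a tools[] entry for the chosen version.
    function textEditorTool(type: EditorType, maxCharacters?: number): EditorTool {
      const entry: EditorTool = { type: type, name: editorNames[type] };
      if (maxCharacters !== undefined) {
        // max_characters is listed only for the 20250728 version and has a minimum of 1.
        if (type !== "text_editor_20250728" || maxCharacters < 1) {
          throw new Error("invalid max_characters for " + type);
        }
        entry.max_characters = maxCharacters;
      }
      return entry;
    }

    const editor = textEditorTool("text_editor_20250728", 10000); // arbitrary limit
    ```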

  - `WebSearchTool20250305 object`

    - `type: "web_search_20250305"`

    - `name: "web_search"`

      Name of the tool.

      This is how the tool will be called by the model and in `tool_use` blocks.

    - `allowed_callers: optional array of "direct" or "code_execution_20250825" or "code_execution_20260120" or "code_execution_20260521"`

      - `"direct"`

      - `"code_execution_20250825"`

      - `"code_execution_20260120"`

      - `"code_execution_20260521"`

    - `allowed_domains: optional array of string or null`

      If provided, only these domains will be included in results. Cannot be used alongside `blocked_domains`.

    - `blocked_domains: optional array of string or null`

      If provided, these domains will never appear in results. Cannot be used alongside `allowed_domains`.

    - `cache_control: optional CacheControlEphemeral or null`

      Create a cache control breakpoint at this content block.

    - `defer_loading: optional boolean`

      If true, the tool is not included in the initial system prompt. It is loaded only when tool search returns it via a `tool_reference`.

    - `max_uses: optional number or null`

      Maximum number of times the tool can be used in the API request.

      minimum: 1

    - `strict: optional boolean`

      When true, guarantees schema validation on tool names and inputs.

    - `user_location: optional UserLocation or null`

      Parameters for the user's location. Used to provide more relevant search results.

      - `type: "approximate"`

      - `city: optional string or null`

        The city of the user.

        minLength: 1, maxLength: 255

      - `country: optional string or null`

        The two-letter [ISO country code](https://en.wikipedia.org/wiki/ISO_3166-1_alpha-2) of the user.

        minLength: 2, maxLength: 2

      - `region: optional string or null`

        The region of the user.

        minLength: 1, maxLength: 255

      - `timezone: optional string or null`

        The [IANA timezone](https://nodatime.org/TimeZones) of the user.

        minLength: 1, maxLength: 255
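
    A minimal sketch of a web search entry with a domain allowlist and an approximate location, plus a local check for three of the constraints listed here. The domain and location values are sample data, and `webSearchProblems` is a hypothetical helper rather than the API's validation.

    ```typescript
    type WebSearchTool = {
      type: "web_search_20250305";
      name: "web_search";
      allowed_domains?: string[] | null;
      blocked_domains?: string[] | null;
      max_uses?: number | null;
      user_location?: {
        type: "approximate";
        city?: string;
        country?: string;
        region?: string;
        timezone?: string;
      } | null;
    };

    // Sample values, for illustration only.
    const search: WebSearchTool = {
      type: "web_search_20250305",
      name: "web_search",
      allowed_domains: ["example.com"],
      max_uses: 3,
      user_location: {
        type: "approximate",
        city: "San Francisco",
        region: "California",
        country: "US",
        timezone: "America/Los_Angeles",
      },
    };

    // Hypothetical helper: returns a list of constraint violations.
    function webSearchProblems(entry: WebSearchTool): string[] {
      const problems: string[] = [];
      if (entry.allowed_domains && entry.blocked_domains) {
        problems.push("allowed_domains and blocked_domains cannot be combined");
      }
      if (typeof entry.max_uses === "number" && entry.max_uses < 1) {
        problems.push("max_uses must be at least 1");
      }
      const where = entry.user_location;
      if (where && where.country !== undefined && where.country.length !== 2) {
        problems.push("country must be a two-letter code");
      }
      return problems;
    }

    const searchProblems = webSearchProblems(search); // []
    ```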

  - `WebFetchTool20250910 object`

    - `type: "web_fetch_20250910"`

    - `name: "web_fetch"`

      Name of the tool.

      This is how the tool will be called by the model and in `tool_use` blocks.

    - `allowed_callers: optional array of "direct" or "code_execution_20250825" or "code_execution_20260120" or "code_execution_20260521"`

      - `"direct"`

      - `"code_execution_20250825"`

      - `"code_execution_20260120"`

      - `"code_execution_20260521"`

    - `allowed_domains: optional array of string or null`

      List of domains from which fetching is allowed.

    - `blocked_domains: optional array of string or null`

      List of domains from which fetching is blocked.

    - `cache_control: optional CacheControlEphemeral or null`

      Create a cache control breakpoint at this content block.

    - `citations: optional CitationsConfigParam or null`

      Citations configuration for fetched documents. Citations are disabled by default.

    - `defer_loading: optional boolean`

      If true, the tool is not included in the initial system prompt. It is loaded only when tool search returns it via a `tool_reference`.

    - `max_content_tokens: optional number or null`

      Maximum number of tokens of web page text content to include in the context. The limit is approximate and does not apply to binary content such as PDFs.

      minimum: 1

    - `max_uses: optional number or null`

      Maximum number of times the tool can be used in the API request.

      minimum: 1

    - `strict: optional boolean`

      When true, guarantees schema validation on tool names and inputs.

    - `url_sources: optional WebFetchURLSources or null`

      Which sources contribute to the set of URLs the tool may fetch. If omitted, every source contributes.

      - `client_tool_results: optional WebFetchURLSourceAll or WebFetchURLSourceNone or WebFetchURLSourceOnly or WebFetchURLSourceExcept`

        Which client tools' results contribute fetchable URLs: `"all"`, `"none"`, or an `only` or `except` list of client tool names from `tools[]`.

        - `WebFetchURLSourceAll object`

          The `url_sources` variant under which a source contributes in
          full: every tool result from that source, or all user input.

          - `type: "all"`

        - `WebFetchURLSourceNone object`

          The `url_sources` variant under which a source contributes nothing:
          no tool results from that source, or no user input.

          - `type: "none"`

        - `WebFetchURLSourceOnly object`

          The tool filter variant under which only the named tools' results
          contribute.

          - `type: "only"`

          - `tools: array of WebFetchURLSourceToolReference`

            - `type: "tool_reference"`

            - `name: string`

        - `WebFetchURLSourceExcept object`

          The tool filter variant under which every result contributes except
          those from the named tools.

          - `type: "except"`

          - `tools: array of WebFetchURLSourceToolReference`

            - `type: "tool_reference"`

            - `name: string`

      - `server_tool_results: optional WebFetchURLSourceAll or WebFetchURLSourceNone or WebFetchURLSourceOnly or WebFetchURLSourceExcept`

        Which server tools' results contribute fetchable URLs: `"all"`, `"none"`, or an `only` or `except` list of server tool names from `tools[]`. Only `web_search` and `web_fetch` results ever contribute.

        - `WebFetchURLSourceAll object`

          The `url_sources` variant under which a source contributes in
          full: every tool result from that source, or all user input.

        - `WebFetchURLSourceNone object`

          The `url_sources` variant under which a source contributes nothing:
          no tool results from that source, or no user input.

        - `WebFetchURLSourceOnly object`

          The tool filter variant under which only the named tools' results
          contribute.

        - `WebFetchURLSourceExcept object`

          The tool filter variant under which every result contributes except
          those from the named tools.

      - `user_input: optional WebFetchURLSourceAll or WebFetchURLSourceNone`

        Whether URLs in user messages are fetchable: `"all"` or `"none"`.

        - `WebFetchURLSourceAll object`

          The `url_sources` variant under which a source contributes in
          full: every tool result from that source, or all user input.

        - `WebFetchURLSourceNone object`

          The `url_sources` variant under which a source contributes nothing:
          no tool results from that source, or no user input.
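
      A minimal sketch of a `url_sources` value and of how the four variants filter tool results. The client tool names `lookup_docs` and `read_email` and the `contributes` helper are hypothetical.

      ```typescript
      type ToolRef = { type: "tool_reference"; name: string };
      type UrlSource =
        | { type: "all" }
        | { type: "none" }
        | { type: "only"; tools: ToolRef[] }
        | { type: "except"; tools: ToolRef[] };
      type UrlSources = {
        client_tool_results?: UrlSource;
        server_tool_results?: UrlSource;
        user_input?: { type: "all" } | { type: "none" };
      };

      const urlSources = {
        // Only the hypothetical client tool lookup_docs supplies fetchable URLs.
        client_tool_results: {
          type: "only",
          tools: [{ type: "tool_reference", name: "lookup_docs" }],
        },
        // Earlier web_fetch results are excluded, which leaves web_search results.
        server_tool_results: {
          type: "except",
          tools: [{ type: "tool_reference", name: "web_fetch" }],
        },
        // URLs in user messages are not fetchable.
        user_input: { type: "none" },
      } satisfies UrlSources;

      // Hypothetical helper: does the named tool pass this filter?
      function contributes(source: UrlSource, toolName: string): boolean {
        switch (source.type) {
          case "all":
            return true;
          case "none":
            return false;
          case "only":
            return source.tools.some((t) => t.name === toolName);
          case "except":
            return !source.tools.some((t) => t.name === toolName);
        }
      }

      const fromDocs = contributes(urlSources.client_tool_results, "lookup_docs"); // true
      const fromEmail = contributes(urlSources.client_tool_results, "read_email"); // false
      ```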

  - `WebSearchTool20260209 object`

    - `type: "web_search_20260209"`

    - `name: "web_search"`

      Name of the tool.

      This is how the tool will be called by the model and in `tool_use` blocks.

    - `allowed_callers: optional array of "direct" or "code_execution_20250825" or "code_execution_20260120" or "code_execution_20260521"`

      - `"direct"`

      - `"code_execution_20250825"`

      - `"code_execution_20260120"`

      - `"code_execution_20260521"`

    - `allowed_domains: optional array of string or null`

      If provided, only these domains will be included in results. Cannot be used alongside `blocked_domains`.

    - `blocked_domains: optional array of string or null`

      If provided, these domains will never appear in results. Cannot be used alongside `allowed_domains`.

    - `cache_control: optional CacheControlEphemeral or null`

      Create a cache control breakpoint at this content block.

    - `defer_loading: optional boolean`

      If true, the tool is not included in the initial system prompt. It is loaded only when tool search returns it via a `tool_reference`.

    - `max_uses: optional number or null`

      Maximum number of times the tool can be used in the API request.

      minimum: 1

    - `strict: optional boolean`

      When true, guarantees schema validation on tool names and inputs.

    - `user_location: optional UserLocation or null`

      Parameters for the user's location. Used to provide more relevant search results.

  - `WebFetchTool20260209 object`

    - `type: "web_fetch_20260209"`

    - `name: "web_fetch"`

      Name of the tool.

      This is how the tool will be called by the model and in `tool_use` blocks.

    - `allowed_callers: optional array of "direct" or "code_execution_20250825" or "code_execution_20260120" or "code_execution_20260521"`

      - `"direct"`

      - `"code_execution_20250825"`

      - `"code_execution_20260120"`

      - `"code_execution_20260521"`

    - `allowed_domains: optional array of string or null`

      List of domains from which fetching is allowed.

    - `blocked_domains: optional array of string or null`

      List of domains from which fetching is blocked.

    - `cache_control: optional CacheControlEphemeral or null`

      Create a cache control breakpoint at this content block.

    - `citations: optional CitationsConfigParam or null`

      Citations configuration for fetched documents. Citations are disabled by default.

    - `defer_loading: optional boolean`

      If true, the tool is not included in the initial system prompt. It is loaded only when tool search returns it via a `tool_reference`.

    - `max_content_tokens: optional number or null`

      Maximum number of tokens of web page text content to include in the context. The limit is approximate and does not apply to binary content such as PDFs.

      minimum: 1

    - `max_uses: optional number or null`

      Maximum number of times the tool can be used in the API request.

      minimum: 1

    - `strict: optional boolean`

      When true, guarantees schema validation on tool names and inputs.

    - `url_sources: optional WebFetchURLSources or null`

      Which sources contribute to the set of URLs the tool may fetch. If omitted, every source contributes.

  - `WebFetchTool20260309 object`

    Web fetch tool with a `use_cache` parameter for bypassing cached content.

    - `type: "web_fetch_20260309"`

    - `name: "web_fetch"`

      Name of the tool.

      This is how the tool will be called by the model and in `tool_use` blocks.

    - `allowed_callers: optional array of "direct" or "code_execution_20250825" or "code_execution_20260120" or "code_execution_20260521"`

      - `"direct"`

      - `"code_execution_20250825"`

      - `"code_execution_20260120"`

      - `"code_execution_20260521"`

    - `allowed_domains: optional array of string or null`

      List of domains from which fetching is allowed.

    - `blocked_domains: optional array of string or null`

      List of domains from which fetching is blocked.

    - `cache_control: optional CacheControlEphemeral or null`

      Create a cache control breakpoint at this content block.

    - `citations: optional CitationsConfigParam or null`

      Citations configuration for fetched documents. Citations are disabled by default.

    - `defer_loading: optional boolean`

      If true, the tool is not included in the initial system prompt. It is loaded only when tool search returns it via a `tool_reference`.

    - `max_content_tokens: optional number or null`

      Maximum number of tokens of web page text content to include in the context. The limit is approximate and does not apply to binary content such as PDFs.

      minimum: 1

    - `max_uses: optional number or null`

      Maximum number of times the tool can be used in the API request.

      minimum: 1

    - `strict: optional boolean`

      When true, guarantees schema validation on tool names and inputs.

    - `url_sources: optional WebFetchURLSources or null`

      Which sources contribute to the set of URLs the tool may fetch. If omitted, every source contributes.

    - `use_cache: optional boolean`

      Whether to use cached content. Set to `false` to bypass the cache and fetch fresh content. Do this only when the user explicitly requests fresh content or when fetching rapidly changing sources.
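
    A minimal sketch of applying that guidance when building the tool entry. The `webFetchTool` helper is hypothetical, and the domain and numeric limits are sample values.

    ```typescript
    // Hypothetical helper: bypass the cache only in the two recommended cases.
    function webFetchTool(userAskedForFresh: boolean, sourceChangesRapidly: boolean) {
      return {
        type: "web_fetch_20260309",
        name: "web_fetch",
        allowed_domains: ["example.com"], // sample domain
        max_uses: 5, // sample limit, minimum 1
        max_content_tokens: 20000, // sample limit, approximate, text content only
        use_cache: !(userAskedForFresh || sourceChangesRapidly),
      };
    }

    const cachedFetch = webFetchTool(false, false); // use_cache: true
    const freshFetch = webFetchTool(true, false); // use_cache: false
    ```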

  - `WebSearchTool20260318 object`

    - `type: "web_search_20260318"`

    - `name: "web_search"`

      Name of the tool.

      This is how the tool will be called by the model and in `tool_use` blocks.

    - `allowed_callers: optional array of "direct" or "code_execution_20250825" or "code_execution_20260120" or "code_execution_20260521"`

      - `"direct"`

      - `"code_execution_20250825"`

      - `"code_execution_20260120"`

      - `"code_execution_20260521"`

    - `allowed_domains: optional array of string or null`

      If provided, only these domains will be included in results. Cannot be used alongside `blocked_domains`.

    - `blocked_domains: optional array of string or null`

      If provided, these domains will never appear in results. Cannot be used alongside `allowed_domains`.

    - `cache_control: optional CacheControlEphemeral or null`

      Create a cache control breakpoint at this content block.

    - `defer_loading: optional boolean`

      If true, the tool is not included in the initial system prompt. It is loaded only when tool search returns it via a `tool_reference`.

    - `max_uses: optional number or null`

      Maximum number of times the tool can be used in the API request.

      minimum: 1

    - `response_inclusion: optional "full" or "excluded"`

      How this tool's result blocks appear in the API response when the result was consumed by a completed `code_execution` call in the same turn. `"full"` returns the complete content (default). `"excluded"` drops the nested `server_tool_use` and result block pair entirely. Results from direct calls, or from `code_execution` calls that paused before completing, are always returned in full so they can be sent back on the next turn.

      - `"full"`

      - `"excluded"`

    - `strict: optional boolean`

      When true, guarantees schema validation on tool names and inputs.

    - `user_location: optional UserLocation or null`

      Parameters for the user's location. Used to provide more relevant search results.
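
    The `response_inclusion` behavior can be sketched as a small decision function. This is a local model of the rule as described, not server code; the `Caller` labels and the `resultIsReturned` helper are hypothetical.

    ```typescript
    type Inclusion = "full" | "excluded";
    // Hypothetical labels for how the tool result was produced and consumed.
    type Caller = "direct" | "code_execution_completed" | "code_execution_paused";

    // Hypothetical helper: is the server_tool_use and result pair in the response?
    function resultIsReturned(caller: Caller, inclusion: Inclusion = "full"): boolean {
      // Direct calls and paused code_execution calls are always returned in full.
      if (caller !== "code_execution_completed") {
        return true;
      }
      return inclusion === "full";
    }

    // A tools[] entry that drops results consumed by completed code execution.
    const leanSearch: { type: string; name: string; response_inclusion: Inclusion } = {
      type: "web_search_20260318",
      name: "web_search",
      response_inclusion: "excluded",
    };

    const afterCompleted = resultIsReturned("code_execution_completed", leanSearch.response_inclusion); // false
    const afterPaused = resultIsReturned("code_execution_paused", leanSearch.response_inclusion); // true
    ```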

  - `WebFetchTool20260318 object`

    - `type: "web_fetch_20260318"`

    - `name: "web_fetch"`

      Name of the tool.

      This is how the tool will be called by the model and in `tool_use` blocks.

    - `allowed_callers: optional array of "direct" or "code_execution_20250825" or "code_execution_20260120" or "code_execution_20260521"`

      - `"direct"`

      - `"code_execution_20250825"`

      - `"code_execution_20260120"`

      - `"code_execution_20260521"`

    - `allowed_domains: optional array of string or null`

      List of domains from which fetching is allowed.

    - `blocked_domains: optional array of string or null`

      List of domains from which fetching is blocked.

    - `cache_control: optional CacheControlEphemeral or null`

      Create a cache control breakpoint at this content block.

    - `citations: optional CitationsConfigParam or null`

      Citations configuration for fetched documents. Citations are disabled by default.

    - `defer_loading: optional boolean`

      If true, the tool is not included in the initial system prompt. It is loaded only when tool search returns it through a `tool_reference`.

    - `max_content_tokens: optional number or null`

      Maximum number of tokens of web page text to include in the context. The limit is approximate and does not apply to binary content such as PDFs.

      minimum: 1

    - `max_uses: optional number or null`

      Maximum number of times the tool can be used in the API request.

      minimum: 1

    - `response_inclusion: optional "full" or "excluded"`

      How this tool's result blocks appear in the API response when a completed `code_execution` call in the same turn consumed the result. `"full"` (the default) returns the complete content. `"excluded"` drops the nested `server_tool_use` block and its result block entirely. Results from direct calls, or from `code_execution` calls that paused before completing, are always returned in full so they can be sent back on the next turn.

      - `"full"`

      - `"excluded"`

    - `strict: optional boolean`

      When true, guarantees schema validation on tool names and inputs.

    - `url_sources: optional WebFetchURLSources or null`

      Which sources contribute to the set of URLs the tool may fetch. If omitted, every source contributes.

    - `use_cache: optional boolean`

      Whether to use cached content. Set to false to bypass the cache and fetch fresh content. Do this only when the user explicitly requests fresh content or when fetching rapidly changing sources.

  - `ToolSearchToolBM25_20251119 object`

    - `type: "tool_search_tool_bm25_20251119" or "tool_search_tool_bm25"`

      - `"tool_search_tool_bm25_20251119"`

      - `"tool_search_tool_bm25"`

    - `name: "tool_search_tool_bm25"`

      Name of the tool.

      The model calls the tool by this name, and the name appears in `tool_use` blocks.

    - `allowed_callers: optional array of "direct" or "code_execution_20250825" or "code_execution_20260120" or "code_execution_20260521"`

      - `"direct"`

      - `"code_execution_20250825"`

      - `"code_execution_20260120"`

      - `"code_execution_20260521"`

    - `cache_control: optional CacheControlEphemeral or null`

      Create a cache control breakpoint at this content block.

    - `defer_loading: optional boolean`

      If true, the tool is not included in the initial system prompt. It is loaded only when tool search returns it through a `tool_reference`.

    - `strict: optional boolean`

      When true, guarantees schema validation on tool names and inputs.

  - `ToolSearchToolRegex20251119 object`

    - `type: "tool_search_tool_regex_20251119" or "tool_search_tool_regex"`

      - `"tool_search_tool_regex_20251119"`

      - `"tool_search_tool_regex"`

    - `name: "tool_search_tool_regex"`

      Name of the tool.

      The model calls the tool by this name, and the name appears in `tool_use` blocks.

    - `allowed_callers: optional array of "direct" or "code_execution_20250825" or "code_execution_20260120" or "code_execution_20260521"`

      - `"direct"`

      - `"code_execution_20250825"`

      - `"code_execution_20260120"`

      - `"code_execution_20260521"`

    - `cache_control: optional CacheControlEphemeral or null`

      Create a cache control breakpoint at this content block.

    - `defer_loading: optional boolean`

      If true, the tool is not included in the initial system prompt. It is loaded only when tool search returns it through a `tool_reference`.

    - `strict: optional boolean`

      When true, guarantees schema validation on tool names and inputs.

  - `WaitTool20261101 object`

    The tool that the model calls when it has nothing to do until a running
    tool call has a result.

    Declare it from the first request of a conversation, so that `tools` does not
    change midway. A request must declare it once `messages` holds a `tool_result`
    whose `status` is `running`, or a later result for the same call.

    The API does not wait on your behalf. After a `wait` call, send your next request
    when a result is ready, or when either the `timeout_seconds` in the `wait` call's
    input (if any) or your `max_wait_seconds` has passed. In that request, answer the
    `wait` call with a `tool_result` of its own, and send each ready result as a
    `tool_result` with the `tool_use_id` of the call that it belongs to.

    - `type: "wait_20261101"`

    - `name: "wait"`

      Name of the tool.

      The model calls the tool by this name, and the name appears in `tool_use` blocks.

    - `cache_control: optional CacheControlEphemeral or null`

      Create a cache control breakpoint at this content block.

    - `max_wait_seconds: optional number`

      The longest that one wait may last, in seconds. The model is told this limit. The API does not enforce it, so your code must end the wait.

      minimum: 1, maximum: 86400
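
Because the API does not enforce `max_wait_seconds`, your code has to end each wait. The following is a minimal sketch of one way to do that, assuming whole-second values and a one-second polling interval. The helpers `wait_limit` and `wait_for_result` are hypothetical and not part of the API.

```bash
# Hypothetical helper: print the number of seconds one wait may last.
# $1 = max_wait_seconds from your tool definition
# $2 = timeout_seconds from the wait call's input (may be omitted)
wait_limit() {
  max_wait=$1
  call_timeout=${2:-}
  # The wait ends when either limit passes, so the smaller one applies.
  if [ -n "$call_timeout" ] && [ "$call_timeout" -lt "$max_wait" ]; then
    echo "$call_timeout"
  else
    echo "$max_wait"
  fi
}

# Hypothetical helper: run a readiness check until it succeeds (status 0)
# or the limit in $1 passes (status 1). The remaining arguments are the check.
wait_for_result() {
  deadline=$(( $(date +%s) + $1 ))
  shift
  while [ "$(date +%s)" -lt "$deadline" ]; do
    if "$@"; then
      return 0
    fi
    sleep 1 # Assumed polling interval.
  done
  return 1
}
```

For example, `wait_for_result "$(wait_limit 300 60)" test -f result.json` polls for a hypothetical `result.json` for about 60 seconds. Whichever status it returns, the next step is to send the request that answers the `wait` call.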

## Returns

- `MessageTokensCount object`

  - `input_tokens: number`

    The total number of tokens across the provided list of messages, system prompt, and tools.
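
One use of `input_tokens` is to check a prompt against a budget before creating the Message. The sketch below assumes the flat response shape described here. The helpers `input_tokens` and `fits_budget` and the budget of 4000 are hypothetical.

```bash
# Hypothetical helper: read a response body on stdin and print input_tokens.
# Assumes the flat {"input_tokens": N} shape; prints nothing if it is absent.
input_tokens() {
  tr -d ' \t\r\n' | sed -n 's/.*"input_tokens":\([0-9][0-9]*\).*/\1/p'
}

# Hypothetical helper: succeed only if a count is present and at most $1.
fits_budget() {
  count=$(input_tokens)
  [ -n "$count" ] && [ "$count" -le "$1" ]
}

# 4000 is an arbitrary budget chosen for illustration.
echo '{"input_tokens": 2095}' | fits_budget 4000 && echo "fits"
```

A body without `input_tokens`, such as an error response, is treated as not fitting. A real JSON parser is safer than `sed` for anything more complex than this one field.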

## Errors

Like any method, this one can also return the general [HTTP errors](https://platform.claude.com/docs/en/api/errors?sdk=http).

Each code below is the value of `error.details.error_code` in the response body.

- `available_tools_limit_exceeded` (HTTP status 400)

  The tools available after a message exceed a limit on their number or size.

- `claude_code_key_creator_not_member` (HTTP status 400)

  The API key belongs to the Claude Code workspace, and the user who created it is no longer a member of the organization or of that workspace.

- `compaction_block_ambiguous` (HTTP status 400)

  `messages` holds more than one `compaction` block with content. Send only the block that was returned most recently in the conversation.

- `compaction_block_misplaced` (HTTP status 400)

  The `compaction` block is not the first block of the conversation, or is in a `system` message.

- `compaction_content_mismatch` (HTTP status 400)

  The `compaction` block's `content` differs from the text its `signature` recorded.

- `compaction_nothing_to_summarize` (HTTP status 400)

  `messages` holds no `user` or `assistant` content to summarize or adopt.

- `compaction_signature_invalid` (HTTP status 400)

  The `compaction` block's `signature` fails verification.

- `compaction_tool_changes_mismatch` (HTTP status 400)

  The `compaction` block's `tool_changes` differs from what was returned with the block.

- `document_text_limit_exceeded` (HTTP status 400)

  The request's PDFs hold too much text, or its cited documents and web search results could be split into too many sentences. Send less text.

- `media_processing_failed` (HTTP status 400)

  The content of one or more images or documents in the request is corrupt, is not a file type that the block accepts, or cannot be rendered. Replace or remove each block listed in `paths`, then retry. Token counting stops at the first PDF that fails, and in that case lists only that block.

- `organization_on_hold` (HTTP status 400)

  Anthropic has disabled the organization for trust and safety reasons. An organization disabled for any other reason, such as billing, does not get this code. `appeal_url`, when present, is where the organization can appeal.

- `organization_url_fetch_disabled` (HTTP status 400)

  Anthropic has turned off URL image and document sources, the `web_fetch` tool and `mcp_servers` for the organization, so the request cannot use them.

- `request_body_encoding_invalid` (HTTP status 400)

  The request body is not valid for its `Content-Encoding`.

- `request_body_encoding_unsupported` (HTTP status 400)

  The request's `Content-Encoding` is not supported.

- `request_json_values_limit_exceeded` (HTTP status 400)

  The request body holds more JSON values than the limit. Each string, number, boolean, null, array and object counts, at any depth; object keys do not. Send a request with fewer values.

- `tool_name_conflict` (HTTP status 400)

  A tool made available in `messages` uses a name already held by an available tool of another kind or from another MCP server.

- `tool_reference_unresolved` (HTTP status 400)

  A tool change or MCP tool listing references a tool or MCP server that is not defined at that position in the conversation.

- `organization_media_urls_disabled` (HTTP status 403)

  An admin of the organization has turned off URL sources in the Console, so the request cannot provide an image or document by URL.

- `request_body_too_large_after_decoding` (HTTP status 413)

  The compressed request body exceeds the request size limit once decoded.

- `enforced_spend_limit_reached` (HTTP status 429)

  The organization has crossed the monthly API usage threshold of its API tier.

- `compaction_unavailable` (HTTP status 529)

  The compaction could not be completed for a transient server reason. Retry the request.
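
A client can branch on `error.details.error_code` to decide what to do next. This is a rough sketch: the helpers `error_code` and `next_step` are hypothetical, and the grouping of codes is one reading of the descriptions above, not something the API defines.

```bash
# Hypothetical helper: read an error body on stdin and print its error_code.
# Assumes "error_code" appears once; prints nothing if it is absent.
error_code() {
  tr -d ' \t\r\n' | sed -n 's/.*"error_code":"\([a-z_]*\)".*/\1/p'
}

# Hypothetical helper: map a code to an assumed category of next step.
next_step() {
  case $1 in
    compaction_unavailable)
      echo "retry" ;;         # Transient server reason.
    organization_on_hold|claude_code_key_creator_not_member|enforced_spend_limit_reached)
      echo "check_account" ;; # Concerns the organization or key, not the body.
    "")
      echo "http_error" ;;    # No code: fall back to the HTTP status.
    *)
      echo "fix_request" ;;   # Assumed to need a change to the request.
  esac
}
```

Under this grouping, only `compaction_unavailable` is resent unchanged. Although `enforced_spend_limit_reached` uses HTTP status 429, it describes a monthly threshold, so a short backoff is unlikely to clear it.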
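
The counting rule for `request_json_values_limit_exceeded` can be reproduced locally to see how many values a body holds. A minimal sketch, assuming `jq` is installed and that the top-level object counts as one value; `count_json_values` is a hypothetical name.

```bash
# Hypothetical helper: read JSON on stdin and print how many values it holds.
# jq's `..` emits the input and every nested value, but not object keys.
# Assumption: the top-level value counts toward the limit.
count_json_values() {
  jq '[..] | length'
}
```

For example, `{"role": "user", "content": "Hello, world"}` holds three values under this rule: the object and its two strings.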

## Example

```bash
curl https://api.anthropic.com/v1/messages/count_tokens \
    -H 'Content-Type: application/json' \
    -H 'anthropic-version: 2026-10-21' \
    -H "Authorization: Bearer $ANTHROPIC_API_KEY" \
    -d '{
          "messages": [
            {
              "content": "Hello, world",
              "role": "user"
            }
          ],
          "model": "claude-opus-5-5",
          "system": [
            {
              "text": "Today'\''s date is 2024-06-01.",
              "type": "text"
            }
          ],
          "thinking": {
            "type": "adaptive"
          },
          "tools": [
            {
              "input_schema": {
                "type": "object",
                "properties": {
                  "location": {
                    "description": "The city and state, e.g. San Francisco, CA",
                    "type": "string"
                  },
                  "unit": {
                    "description": "Unit for the output - one of (celsius, fahrenheit)",
                    "type": "string"
                  }
                },
                "required": [
                  "location"
                ]
              },
              "name": "name"
            }
          ]
        }'
```

### Response (200)

```json
{
  "input_tokens": 2095
}
```
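
Most built-in tool types listed under `tools` are declared by `type` and `name` instead of an `input_schema`. The sketch below counts tokens for a request that declares two of them. The function names, the domain, and the numeric limit are hypothetical.

```bash
# Hypothetical helper: print a request body with built-in tools.
# The domain and limit are illustrative values, not defaults.
builtin_tools_body() {
  cat <<'JSON'
{
  "model": "claude-opus-5-5",
  "messages": [{"role": "user", "content": "Hello, world"}],
  "tools": [
    {
      "type": "tool_search_tool_regex_20251119",
      "name": "tool_search_tool_regex"
    },
    {
      "type": "web_fetch_20260318",
      "name": "web_fetch",
      "allowed_domains": ["example.com"],
      "max_uses": 3,
      "defer_loading": true
    }
  ]
}
JSON
}

# Hypothetical helper: send that body, read from stdin, to the endpoint.
count_builtin_tools() {
  builtin_tools_body | curl https://api.anthropic.com/v1/messages/count_tokens \
      -H 'Content-Type: application/json' \
      -H 'anthropic-version: 2026-10-21' \
      -H "Authorization: Bearer $ANTHROPIC_API_KEY" \
      --data-binary @-
}
```

Running the request once with `defer_loading` set to true and once without it is one way to see how much a deferred tool changes `input_tokens`.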

## Example (Amazon Bedrock)

```bash
curl https://bedrock-mantle.$AWS_REGION.api.aws/anthropic/v1/messages/count_tokens \
    -H 'Content-Type: application/json' \
    -H 'anthropic-version: 2026-10-21' \
    --aws-sigv4 "aws:amz:$AWS_REGION:bedrock-mantle" \
    --user "$AWS_ACCESS_KEY_ID:$AWS_SECRET_ACCESS_KEY" \
    -H "x-amz-security-token: $AWS_SESSION_TOKEN" \
    -d '{
          "messages": [
            {
              "content": "Hello, world",
              "role": "user"
            }
          ],
          "model": "anthropic.claude-opus-5-5",
          "system": [
            {
              "text": "Today'\''s date is 2024-06-01.",
              "type": "text"
            }
          ],
          "thinking": {
            "type": "adaptive"
          },
          "tools": [
            {
              "input_schema": {
                "type": "object",
                "properties": {
                  "location": {
                    "description": "The city and state, e.g. San Francisco, CA",
                    "type": "string"
                  },
                  "unit": {
                    "description": "Unit for the output - one of (celsius, fahrenheit)",
                    "type": "string"
                  }
                },
                "required": [
                  "location"
                ]
              },
              "name": "name"
            }
          ]
        }'
```
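
The `x-amz-security-token` header carries the session token of temporary AWS credentials; long-term access keys have no session token. A minimal sketch that adds the header only when `AWS_SESSION_TOKEN` is set, assuming curl 7.75.0 or later for `--aws-sigv4`. The function name `count_tokens_bedrock` is hypothetical.

```bash
# Hypothetical helper: $1 is the JSON request body.
count_tokens_bedrock() {
  body=$1
  # Reuse the positional parameters as the list of authentication arguments.
  set -- --aws-sigv4 "aws:amz:$AWS_REGION:bedrock-mantle" \
      --user "$AWS_ACCESS_KEY_ID:$AWS_SECRET_ACCESS_KEY"
  # Only temporary credentials come with a session token.
  if [ -n "${AWS_SESSION_TOKEN:-}" ]; then
    set -- "$@" -H "x-amz-security-token: $AWS_SESSION_TOKEN"
  fi
  curl "https://bedrock-mantle.$AWS_REGION.api.aws/anthropic/v1/messages/count_tokens" \
      -H 'Content-Type: application/json' \
      -H 'anthropic-version: 2026-10-21' \
      "$@" \
      -d "$body"
}
```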

## Example (Claude Platform on AWS)

```bash
curl https://aws-external-anthropic.$AWS_REGION.api.aws/v1/messages/count_tokens \
    -H 'Content-Type: application/json' \
    -H 'anthropic-version: 2026-10-21' \
    --aws-sigv4 "aws:amz:$AWS_REGION:aws-external-anthropic" \
    --user "$AWS_ACCESS_KEY_ID:$AWS_SECRET_ACCESS_KEY" \
    -H "x-amz-security-token: $AWS_SESSION_TOKEN" \
    -H "anthropic-workspace-id: $ANTHROPIC_AWS_WORKSPACE_ID" \
    -d '{
          "messages": [
            {
              "content": "Hello, world",
              "role": "user"
            }
          ],
          "model": "claude-opus-5-5",
          "system": [
            {
              "text": "Today'\''s date is 2024-06-01.",
              "type": "text"
            }
          ],
          "thinking": {
            "type": "adaptive"
          },
          "tools": [
            {
              "input_schema": {
                "type": "object",
                "properties": {
                  "location": {
                    "description": "The city and state, e.g. San Francisco, CA",
                    "type": "string"
                  },
                  "unit": {
                    "description": "Unit for the output - one of (celsius, fahrenheit)",
                    "type": "string"
                  }
                },
                "required": [
                  "location"
                ]
              },
              "name": "name"
            }
          ]
        }'
```

## Example (Google Cloud, Anthropic managed)

```bash
curl https://claude.googleapis.com/v1/projects/$ANTHROPIC_GOOGLE_CLOUD_PROJECT/locations/global/workspaces/$ANTHROPIC_GOOGLE_CLOUD_WORKSPACE_ID/invoke/v1/messages/count_tokens \
    -H 'Content-Type: application/json' \
    -H 'anthropic-version: 2026-10-21' \
    -H "Authorization: Bearer $(gcloud auth application-default print-access-token)" \
    -d '{
          "messages": [
            {
              "content": "Hello, world",
              "role": "user"
            }
          ],
          "model": "claude-opus-5-5",
          "system": [
            {
              "text": "Today'\''s date is 2024-06-01.",
              "type": "text"
            }
          ],
          "thinking": {
            "type": "adaptive"
          },
          "tools": [
            {
              "input_schema": {
                "type": "object",
                "properties": {
                  "location": {
                    "description": "The city and state, e.g. San Francisco, CA",
                    "type": "string"
                  },
                  "unit": {
                    "description": "Unit for the output - one of (celsius, fahrenheit)",
                    "type": "string"
                  }
                },
                "required": [
                  "location"
                ]
              },
              "name": "name"
            }
          ]
        }'
```

## Example (Microsoft Foundry)

```bash
curl https://$ANTHROPIC_FOUNDRY_RESOURCE.services.ai.azure.com/anthropic/v1/messages/count_tokens \
    -H 'Content-Type: application/json' \
    -H 'anthropic-version: 2026-10-21' \
    -H "api-key: $ANTHROPIC_FOUNDRY_API_KEY" \
    -d '{
          "messages": [
            {
              "content": "Hello, world",
              "role": "user"
            }
          ],
          "model": "claude-opus-5-5",
          "system": [
            {
              "text": "Today'\''s date is 2024-06-01.",
              "type": "text"
            }
          ],
          "thinking": {
            "type": "adaptive"
          },
          "tools": [
            {
              "input_schema": {
                "type": "object",
                "properties": {
                  "location": {
                    "description": "The city and state, e.g. San Francisco, CA",
                    "type": "string"
                  },
                  "unit": {
                    "description": "Unit for the output - one of (celsius, fahrenheit)",
                    "type": "string"
                  }
                },
                "required": [
                  "location"
                ]
              },
              "name": "name"
            }
          ]
        }'
```

## Example (Google Cloud, Google managed)

```bash
curl https://aiplatform.googleapis.com/v1/projects/$ANTHROPIC_VERTEX_PROJECT_ID/locations/global/publishers/anthropic/models/count-tokens:rawPredict \
    -H 'Content-Type: application/json' \
    -H "Authorization: Bearer $(gcloud auth application-default print-access-token)" \
    -d '{
          "anthropic_version": "2026-10-21",
          "model": "claude-opus-5-5",
          "messages": [
            {
              "content": "Hello, world",
              "role": "user"
            }
          ],
          "system": [
            {
              "text": "Today'\''s date is 2024-06-01.",
              "type": "text"
            }
          ],
          "thinking": {
            "type": "adaptive"
          },
          "tools": [
            {
              "input_schema": {
                "type": "object",
                "properties": {
                  "location": {
                    "description": "The city and state, e.g. San Francisco, CA",
                    "type": "string"
                  },
                  "unit": {
                    "description": "Unit for the output - one of (celsius, fahrenheit)",
                    "type": "string"
                  }
                },
                "required": [
                  "location"
                ]
              },
              "name": "name"
            }
          ]
        }'
```