---
title: Create a Message Batch
url: https://platform.claude.com/docs/en/api/messages/batches/create
---

# Create a Message Batch

**POST** `/v1/messages/batches`

Send a batch of Message creation requests.

The Message Batches API processes multiple Messages API requests at once. A Message Batch begins processing as soon as it is created and can take up to 24 hours to complete.
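
Because a batch can run for up to 24 hours, a client would typically poll for completion instead of blocking on the create call. The following is a minimal sketch of such a loop. The `wait_for_batch` helper and its `fetch_status` callback are hypothetical, the `"ended"` status value is an assumption not described on this page, and the interval and timeout are illustrative choices.

```python
import time
from typing import Callable


def wait_for_batch(
    fetch_status: Callable[[], str],  # hypothetical callback returning the batch status
    poll_seconds: float = 60.0,  # illustrative interval between checks
    timeout_seconds: float = 25 * 60 * 60,  # 24-hour window plus an hour of slack
) -> int:
    """Poll until the batch finishes and return the number of checks made."""
    deadline = time.monotonic() + timeout_seconds
    polls = 0
    while True:
        polls += 1
        # Assumption: a finished batch reports the status "ended".
        if fetch_status() == "ended":
            return polls
        if time.monotonic() >= deadline:
            raise TimeoutError("batch did not finish before the deadline")
        time.sleep(poll_seconds)
```

Passing the status lookup in as a callback keeps the loop independent of any particular HTTP client.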

Learn more about the Message Batches API in our [user guide](https://platform.claude.com/docs/en/build-with-claude/batch-processing?sdk=http).
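
As a rough sketch of the call itself, the code below sends a small batch using only the standard library. It uses the `2026-10-21` version string. The base URL, the `x-api-key` authentication header, and the `model` parameter are assumptions drawn from outside this section, `MODEL_ID` is a placeholder, and the helper names are hypothetical.

```python
import json
import urllib.request

BASE_URL = "https://api.anthropic.com"  # assumption: API host
MODEL_ID = "your-model-id"  # placeholder: replace with a real model ID


def build_create_request(requests: list, api_key: str) -> urllib.request.Request:
    """Hypothetical helper: build the POST /v1/messages/batches request."""
    return urllib.request.Request(
        f"{BASE_URL}/v1/messages/batches",
        data=json.dumps({"requests": requests}).encode("utf-8"),
        method="POST",
        headers={
            "content-type": "application/json",
            "x-api-key": api_key,  # assumption: API key authentication
            "anthropic-version": "2026-10-21",
        },
    )


def create_batch(requests: list, api_key: str) -> dict:
    """Hypothetical helper: send the request and decode the JSON response."""
    with urllib.request.urlopen(build_create_request(requests, api_key)) as resp:
        return json.load(resp)


# Two independent Message requests, each tagged with its own custom_id.
example_requests = [
    {
        "custom_id": f"greeting-{i}",
        "params": {
            "model": MODEL_ID,  # assumption: model is set per request
            "max_tokens": 256,
            "messages": [{"role": "user", "content": text}],
        },
    }
    for i, text in enumerate(["Hello, Claude", "Hello there."])
]
```

With a valid key and model ID, `create_batch(example_requests, api_key)` would submit both requests as one batch.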

## Headers

- `"anthropic-version": optional string`

  The version of the Claude API you want to use.

  Read more about [versioning and our version history](https://platform.claude.com/docs/en/api/versioning?sdk=http).

- `"anthropic-user-profile-id": optional string`

  The user profile ID to attribute the requests in this batch to. Use it when acting on behalf of a party other than your organization. The header applies to every request in the batch; an individual request whose `user_profile_id` body field conflicts with it is marked as errored.

- `"anthropic-workspace-id": optional string`

  Optional header to select the Workspace for this request. The value is a Workspace ID (for example, `wrkspc_011CZkZaBF1tNoB5wlCeusgy`).

  Only needed for credentials that can act on more than one Workspace. A credential that belongs to a specific Workspace may omit it; if sent, it must match that Workspace.
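
Since all three headers are optional and a conflicting `user_profile_id` fails only the affected request, it can help to assemble the headers and check for conflicts before sending. This is a minimal sketch: both helper names are hypothetical, and it assumes `user_profile_id` sits inside each request's `params` object.

```python
from typing import Optional


def optional_headers(
    version: Optional[str] = None,
    user_profile_id: Optional[str] = None,
    workspace_id: Optional[str] = None,
) -> dict:
    """Hypothetical helper: include only the headers that have a value."""
    candidates = {
        "anthropic-version": version,
        "anthropic-user-profile-id": user_profile_id,
        "anthropic-workspace-id": workspace_id,
    }
    return {name: value for name, value in candidates.items() if value is not None}


def conflicting_requests(requests: list, header_profile_id: str) -> list:
    """Hypothetical helper: list custom_ids whose profile differs from the header."""
    conflicts = []
    for request in requests:
        # Assumption: the body field lives at params.user_profile_id.
        body_profile_id = request["params"].get("user_profile_id")
        # A request that omits the field has nothing to conflict with.
        if body_profile_id is not None and body_profile_id != header_profile_id:
            conflicts.append(request["custom_id"])
    return conflicts
```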

## Body parameters
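
The top-level rules in this section (1 to 100,000 requests, each with a unique `custom_id` matching the documented pattern) can be checked locally, and `custom_id` is also what pairs out-of-order results with their requests. A minimal sketch follows; the helper names are hypothetical, and it assumes each result carries the `custom_id` of the request that produced it.

```python
import re

CUSTOM_ID = re.compile(r"[a-zA-Z0-9_-]{1,64}")


def build_body(requests: list) -> dict:
    """Hypothetical helper: validate the requests and wrap them in a request body."""
    if not 1 <= len(requests) <= 100_000:
        raise ValueError("a batch needs between 1 and 100,000 requests")
    seen = set()
    for request in requests:
        custom_id = request["custom_id"]
        # fullmatch anchors the pattern at both ends of the string.
        if not CUSTOM_ID.fullmatch(custom_id):
            raise ValueError(f"invalid custom_id: {custom_id!r}")
        if custom_id in seen:
            raise ValueError(f"duplicate custom_id: {custom_id!r}")
        seen.add(custom_id)
    return {"requests": requests}


def pair_results(requests: list, results: list) -> list:
    """Hypothetical helper: return (request, result) pairs in request order."""
    # Assumption: every result echoes the custom_id of its request.
    by_id = {result["custom_id"]: result for result in results}
    # A request with no matching result is paired with None.
    return [(request, by_id.get(request["custom_id"])) for request in requests]
```

Looking results up by ID avoids relying on position, which is not guaranteed to match the request order.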

- `requests: array of object`

  List of requests for prompt completion. Each is an individual request to create a Message.

  minItems: 1, maxItems: 100000

  - `custom_id: string`

    Developer-provided ID for each request in a Message Batch. Use it to match results to requests, because results may be returned out of request order.

    Must be unique for each request within the Message Batch.

    minLength: 1, maxLength: 64, pattern: ^[a-zA-Z0-9_-]{1,64}$

  - `params: object`

    Messages API creation parameters for the individual request.

    See the [Messages API reference](https://platform.claude.com/docs/en/api/messages?sdk=http) for full documentation on available parameters.

    - `max_tokens: number`

      The maximum number of tokens to generate before stopping.

      Our models may stop _before_ reaching this maximum. The limit applies to each call to the requested model. A request that uses server tools can call the model more than once, so `usage.output_tokens` can exceed `max_tokens`.

      Set to `0` to populate the [prompt cache](https://platform.claude.com/docs/en/build-with-claude/prompt-caching?sdk=http#pre-warming-the-cache) without generating a response.

      The maximum value for this parameter varies by model. See [models](https://platform.claude.com/docs/en/about-claude/models/overview?sdk=http) for details.

      minimum: 0

    - `messages: array of MessageParam`

      Input messages.

      Our models are trained to operate on alternating `user` and `assistant` conversational turns. When creating a new `Message`, you specify the prior conversational turns with the `messages` parameter, and the model then generates the next `Message` in the conversation. Consecutive `user` or `assistant` turns in your request will be combined into a single turn.

      Each input message must be an object with a `role` and `content`. You can specify a single `user`-role message, or you can include multiple `user` and `assistant` messages.

      If the final message uses the `assistant` role, the response content continues immediately from the content in that message. This technique, called prefill, constrains part of the model's response. On models that don't support prefill, creating a message that ends with a partial `assistant` response returns a 400 error. See [Prefill not supported](https://platform.claude.com/docs/en/api/errors?sdk=http#prefill-not-supported).

      Example with a single `user` message:

      ```json
      [{"role": "user", "content": "Hello, Claude"}]
      ```

      Example with multiple conversational turns:

      ```json
      [
        {"role": "user", "content": "Hello there."},
        {"role": "assistant", "content": "Hi, I'm Claude. How can I help you?"},
        {"role": "user", "content": "Can you explain LLMs in plain English?"},
      ]
      ```

      Example with a partially filled response from Claude, for models that support prefill:

      ```json
      [
        {"role": "user", "content": "What's the Greek name for Sun? (A) Sol (B) Helios (C) Sun"},
        {"role": "assistant", "content": "The best answer is ("},
      ]
      ```

      Each input message `content` may be either a single `string` or an array of content blocks, where each block has a specific `type`. Using a `string` for `content` is shorthand for an array of one content block of type `"text"`. The following input messages are equivalent:

      ```json
      {"role": "user", "content": "Hello, Claude"}
      ```

      ```json
      {"role": "user", "content": [{"type": "text", "text": "Hello, Claude"}]}
      ```

      See [input examples](https://platform.claude.com/docs/en/build-with-claude/working-with-messages?sdk=http).

      To include a [system prompt](https://platform.claude.com/docs/en/build-with-claude/prompt-engineering/claude-prompting-best-practices?sdk=http#give-claude-a-role), use the top-level `system` parameter.

      There is a limit of 100,000 messages in a single request.

      - `UserMessageParam object`

        - `content: MessageContentParam`

          - `string`

          - `array of ContentBlockParam`

            - `TextBlockParam object`

              - `type: "text"`

              - `text: string`

                minLength: 1

              - `cache_control: optional CacheControlEphemeral or null`

                Create a cache control breakpoint at this content block.

                - `type: "ephemeral"`

                - `ttl: optional "5m" or "1h"`

                  The time-to-live for the cache control breakpoint.

                  This may be one of the following values:

                  - `5m`: 5 minutes
                  - `1h`: 1 hour

                  Defaults to `5m`. See [prompt caching pricing](https://platform.claude.com/docs/en/build-with-claude/prompt-caching?sdk=http) for details.

                  - `"5m"`

                  - `"1h"`

              - `citations: optional array of TextCitationParam or null`

                - `CitationCharLocationParam object`

                  - `type: "char_location"`

                  - `cited_text: string`

                  - `document_index: number`

                    minimum: 0

                  - `document_title: string or null`

                    minLength: 1, maxLength: 500

                  - `end_char_index: number`

                  - `start_char_index: number`

                    minimum: 0

                - `CitationPageLocationParam object`

                  - `type: "page_location"`

                  - `cited_text: string`

                  - `document_index: number`

                    minimum: 0

                  - `document_title: string or null`

                    minLength: 1, maxLength: 500

                  - `end_page_number: number`

                  - `start_page_number: number`

                    minimum: 1

                - `CitationContentBlockLocationParam object`

                  - `type: "content_block_location"`

                  - `cited_text: string`

                    The full text of the cited block range, concatenated.

                    Always equals the contents of `content[start_block_index:end_block_index]` joined together. The text block is the minimal citable unit; this field is never a substring of a single block. Not counted toward output tokens, and not counted toward input tokens when sent back in subsequent turns.

                  - `document_index: number`

                    minimum: 0

                  - `document_title: string or null`

                    minLength: 1, maxLength: 500

                  - `end_block_index: number`

                    Exclusive 0-based end index of the cited block range in the source's `content` array.

                    Always greater than `start_block_index`; a single-block citation has `end_block_index = start_block_index + 1`.

                  - `start_block_index: number`

                    0-based index of the first cited block in the source's `content` array.

                    minimum: 0

                - `CitationWebSearchResultLocationParam object`

                  - `type: "web_search_result_location"`

                  - `cited_text: string`

                  - `encrypted_index: string`

                  - `title: string or null`

                    minLength: 1, maxLength: 512

                  - `url: string`

                    minLength: 1

                - `CitationSearchResultLocationParam object`

                  - `type: "search_result_location"`

                  - `cited_text: string`

                    The full text of the cited block range, concatenated.

                    Always equals the contents of `content[start_block_index:end_block_index]` joined together. The text block is the minimal citable unit; this field is never a substring of a single block. Not counted toward output tokens, and not counted toward input tokens when sent back in subsequent turns.

                  - `end_block_index: number`

                    Exclusive 0-based end index of the cited block range in the source's `content` array.

                    Always greater than `start_block_index`; a single-block citation has `end_block_index = start_block_index + 1`.

                  - `search_result_index: number`

                    0-based index of the cited search result among all `search_result` content blocks in the request, in the order they appear across messages and tool results.

                    Counted separately from `document_index`; server-side web search results are not included in this count.

                    minimum: 0

                  - `source: string`

                  - `start_block_index: number`

                    0-based index of the first cited block in the source's `content` array.

                    minimum: 0

                  - `title: string or null`

            - `ImageBlockParam object`

              - `type: "image"`

              - `source: Base64ImageSource or URLImageSource or FileImageSource`

                - `Base64ImageSource object`

                  - `type: "base64"`

                  - `data: string`

                    format: byte

                  - `media_type: "image/jpeg" or "image/png" or "image/gif" or "image/webp"`

                    - `"image/jpeg"`

                    - `"image/png"`

                    - `"image/gif"`

                    - `"image/webp"`

                - `URLImageSource object`

                  - `type: "url"`

                  - `url: string`

                - `FileImageSource object`

                  - `type: "file"`

                  - `file_id: string`

              - `cache_control: optional CacheControlEphemeral or null`

                Create a cache control breakpoint at this content block.

              - `transformations: optional ImageTransformationsParam or null`

                Configures the transformations the server applies to this image before the model observes it. Each key names a condition that triggers a transformation; its value selects which transformation is applied. Omitted keys keep their default behavior, and an empty object is equivalent to omitting the field.

                - `oversized_image: optional "downsize" or "error"`

                  What the server does when this image exceeds the model's maximum image size. `"downsize"` (the default) scales the image down to fit, silently changing the dimensions the model observes. `"error"` instead rejects the request with a 400 error that names the image's dimensions and the largest dimensions that fit, so you can scale the image yourself; with this setting, the image is never silently scaled down.

                  - `"downsize"`

                  - `"error"`

            - `DocumentBlockParam object`

              - `type: "document"`

              - `source: Base64PDFSource or PlainTextSource or ContentBlockSource or 2 more`

                - `Base64PDFSource object`

                  - `type: "base64"`

                  - `data: string`

                    format: byte

                  - `media_type: "application/pdf"`

                - `PlainTextSource object`

                  - `type: "text"`

                  - `data: string`

                  - `media_type: "text/plain"`

                - `ContentBlockSource object`

                  - `type: "content"`

                  - `content: string or array of ContentBlockSourceContent`

                    - `string`

                    - `ContentBlockSourceContent = array of ContentBlockSourceContent`

                      - `TextBlockParam object`

                      - `ImageBlockParam object`

                - `URLPDFSource object`

                  - `type: "url"`

                  - `url: string`

                - `FileDocumentSource object`

                  - `type: "file"`

                  - `file_id: string`

              - `cache_control: optional CacheControlEphemeral or null`

                Create a cache control breakpoint at this content block.

              - `citations: optional CitationsConfigParam or null`

                - `enabled: optional boolean`

              - `context: optional string or null`

                minLength: 1

              - `title: optional string or null`

                minLength: 1, maxLength: 500

            - `SearchResultBlockParam object`

              - `type: "search_result"`

              - `content: array of TextBlockParam`

                - `type: "text"`

                - `text: string`

                  minLength: 1

                - `cache_control: optional CacheControlEphemeral or null`

                  Create a cache control breakpoint at this content block.

                - `citations: optional array of TextCitationParam or null`

              - `source: string`

              - `title: string`

              - `cache_control: optional CacheControlEphemeral or null`

                Create a cache control breakpoint at this content block.

              - `citations: optional CitationsConfigParam`

            - `ThinkingBlockParam object`

              - `type: "thinking"`

              - `signature: string`

                The `signature` value of this thinking block, exactly as returned by the API in a previous response. Used to verify that the block was generated by Claude.

                Thinking blocks must be passed back unmodified and in their original order; a modified block results in a 400 `invalid_request_error`.

              - `thinking: string`

                The `thinking` text of this block as returned by the API.

            - `RedactedThinkingBlockParam object`

              - `type: "redacted_thinking"`

              - `data: string`

                The `data` value of this redacted thinking block, exactly as returned by the API in a previous response. Opaque and encrypted; pass it back unchanged.

            - `ToolUseBlockParam object`

              - `type: "tool_use"`

              - `id: string`

                pattern: ^[a-zA-Z0-9_-]+$

              - `input: map[unknown]`

              - `name: string`

                minLength: 1, maxLength: 200

              - `cache_control: optional CacheControlEphemeral or null`

                Create a cache control breakpoint at this content block.

              - `caller: optional DirectCaller or ServerToolCaller or ServerToolCaller20260120`

                - `DirectCaller object`

                  Tool invocation directly from the model.

                  - `type: "direct"`

                - `ServerToolCaller object`

                  Tool invocation generated by a server-side tool.

                  - `type: "code_execution_20250825"`

                  - `tool_id: string`

                    pattern: ^srvtoolu_[a-zA-Z0-9_]+$

                - `ServerToolCaller20260120 object`

                  - `type: "code_execution_20260120"`

                  - `tool_id: string`

                    pattern: ^srvtoolu_[a-zA-Z0-9_]+$

              - `toolset_name: optional string or null`

                For a toolset member `tool_use`, the toolset family this member belongs to.

                minLength: 1, maxLength: 64, pattern: ^[a-zA-Z0-9_-]+$

            - `ToolResultBlockParam object`

              - `type: "tool_result"`

              - `tool_use_id: string`

                pattern: ^[a-zA-Z0-9_-]+$

              - `cache_control: optional CacheControlEphemeral or null`

                Create a cache control breakpoint at this content block.

              - `content: optional string or array of TextBlockParam or ImageBlockParam or SearchResultBlockParam or 3 more`

                - `string`

                - `array of TextBlockParam or ImageBlockParam or SearchResultBlockParam or 3 more`

                  - `TextBlockParam object`

                  - `ImageBlockParam object`

                  - `SearchResultBlockParam object`

                  - `DocumentBlockParam object`

                  - `ToolReferenceBlockParam object`

                    Tool reference block that can be included in `tool_result` content.

                    - `type: "tool_reference"`

                    - `tool_name: string`

                      minLength: 1, maxLength: 256, pattern: ^[a-zA-Z0-9_-]{1,256}$

                    - `cache_control: optional CacheControlEphemeral or null`

                      Create a cache control breakpoint at this content block.

                  - `BrowserStateBlockParam object`

                    The caller's browser state after a browser toolset member call: the full inventory of open tabs, which tab is active, and any side effects (tabs opened, download state changes) the call produced.

                    At most one is allowed per `tool_result`, and only on a non-error result answering a browser toolset member `tool_use`. The server renders the model-visible text from it; the model never sees the raw fields.

                    - `type: "browser_state"`

                    - `tabs: array of BrowserStateTabEntry`

                      All tabs open in the browser after this call (the full inventory, not a delta). May be empty. Whenever non-empty, exactly one entry carries `active: true`.

                      maxItems: 100

                      - `tab_id: string`

                        The caller-assigned identifier for this tab, unique within the inventory.

                        minLength: 1, maxLength: 4096, pattern: ^[^\x00-\x1f\x7f-\x9f\u2028\u2029]*$

                      - `title: string`

                        The title of the page the tab is showing. May be empty.

                        maxLength: 4096, pattern: ^[^\x00-\x1f\x7f-\x9f\u2028\u2029]*$

                      - `url: string`

                        The URL of the page the tab is showing. May be empty.

                        maxLength: 4096, pattern: ^[^\x00-\x1f\x7f-\x9f\u2028\u2029]*$

                      - `active: optional boolean`

                        Whether this tab is the active tab after this call. Whenever `tabs` is non-empty, exactly one entry is marked `active: true`.

                    - `cache_control: optional CacheControlEphemeral or null`

                      Create a cache control breakpoint at this content block.

                    - `state_changes: optional array of BrowserStateChange or null`

                      Tabs opened and download state changes during this call. "Nothing to report" is expressed by omitting the field, never by an empty list.

                      minItems: 1, maxItems: 200

                      - `BrowserStateChangeTabOpened object`

                        A tab that this call opened and that is still open when the call ends. These entries describe what was added to the `tabs` inventory; they are not an event log.

                        Carries only the `tab_id`; the tab's `title` and `url` live on its `tabs` entry, which must include the same `tab_id`. A tab opened during a failed call gets no deferred `tab_opened`; it simply appears in the next result's `tabs` inventory.

                        - `type: "tab_opened"`

                        - `tab_id: string`

                          The `tab_id` of the opened tab, present in `tabs`.

                          minLength: 1, maxLength: 4096, pattern: ^[^\x00-\x1f\x7f-\x9f\u2028\u2029]*$

                      - `BrowserStateChangeDownloadStarted object`

                        A file download that started during this call.

                        - `type: "download_started"`

                        - `download_id: string`

                          The caller-assigned identifier for this download, stable across the state changes reporting it.

                          minLength: 1, maxLength: 4096, pattern: ^[^\x00-\x1f\x7f-\x9f\u2028\u2029]*$

                        - `url: string`

                          The final post-redirect URL the download was served from.

                          maxLength: 4096, pattern: ^[^\x00-\x1f\x7f-\x9f\u2028\u2029]*$

                      - `BrowserStateChangeDownloadCompleted object`

                        A file download that finished during this call, reported with the same `download_id` as its `download_started`. If the download finished during the call that started it, there is no prior `download_started`, because each result carries at most one state change per `download_id`.

                        - `type: "download_completed"`

                        - `download_id: string`

                          The caller-assigned identifier for this download, stable across the state changes reporting it.

                          minLength: 1, maxLength: 4096, pattern: ^[^\x00-\x1f\x7f-\x9f\u2028\u2029]*$

                        - `url: string`

                          The final post-redirect URL the download was served from.

                          maxLength: 4096, pattern: ^[^\x00-\x1f\x7f-\x9f\u2028\u2029]*$

                        - `path: optional string or null`

                          Where the executor saved the file, on the executor's filesystem. Only included when another tool in the same environment can read the file at that path.

                          maxLength: 4096, pattern: ^[^\x00-\x1f\x7f-\x9f\u2028\u2029]*$

                        - `size_bytes: optional number or null`

                          The completed download's size, in bytes.

                          minimum: 0

                      - `BrowserStateChangeDownloadFailed object`

                        A file download that failed or was cancelled during this call.

                        - `type: "download_failed"`

                        - `download_id: string`

                          The caller-assigned identifier for this download, stable across the state changes reporting it.

                          minLength: 1, maxLength: 4096, pattern: ^[^\x00-\x1f\x7f-\x9f\u2028\u2029]*$

                        - `url: string`

                          The final post-redirect URL the download was served from.

                          maxLength: 4096, pattern: ^[^\x00-\x1f\x7f-\x9f\u2028\u2029]*$

                        - `error: optional string or null`

                          The failure or cancellation detail, when known.

                          maxLength: 4096, pattern: ^[^\x00-\x1f\x7f-\x9f\u2028\u2029]*$

              - `is_error: optional boolean`

              - `status: optional "running" or "completed" or "failed"`

                The state of the tool call after this result.

                `running` keeps the call open, so that later `user` messages can send more results for it. `running` works only for a call to a custom tool that the request defines, and only when the model made that call directly, not from code execution. The request must then declare the `wait_20261101` tool.

                `completed` and `failed` end the call, and `failed` means the same as `is_error: true`.

                `status` and `is_error` cannot be sent together. Without `status`, the call ends as `failed` if `is_error` is true, and as `completed` otherwise.

                - `"running"`

                - `"completed"`

                - `"failed"`

              - `toolset_name: optional string or null`

                For a toolset member `tool_result`, the toolset family of the paired `tool_use`.

                minLength: 1, maxLength: 64, pattern: ^[a-zA-Z0-9_-]+$

            - `ServerToolUseBlockParam object`

              - `type: "server_tool_use"`

              - `id: string`

                pattern: ^srvtoolu_[a-zA-Z0-9_]+$

              - `input: map[unknown]`

              - `name: "web_search" or "web_fetch" or "code_execution" or 4 more`

                - `"web_search"`

                - `"web_fetch"`

                - `"code_execution"`

                - `"bash_code_execution"`

                - `"text_editor_code_execution"`

                - `"tool_search_tool_regex"`

                - `"tool_search_tool_bm25"`

              - `cache_control: optional CacheControlEphemeral or null`

                Create a cache control breakpoint at this content block.

              - `caller: optional DirectCaller or ServerToolCaller or ServerToolCaller20260120`

                - `DirectCaller object`

                  Tool invocation directly from the model.

                - `ServerToolCaller object`

                  Tool invocation generated by a server-side tool.

                - `ServerToolCaller20260120 object`

            - `WebSearchToolResultBlockParam object`

              - `type: "web_search_tool_result"`

              - `content: WebSearchToolResultBlockParamContent`

                - `WebSearchToolResultBlockItem = array of WebSearchResultBlockParam`

                  - `type: "web_search_result"`

                  - `encrypted_content: string`

                  - `title: string`

                  - `url: string`

                  - `page_age: optional string or null`

                - `WebSearchToolRequestErrorObject object`

                  - `type: "web_search_tool_result_error"`

                  - `error_code: WebSearchToolResultErrorCode`

                    - `"invalid_tool_input"`

                    - `"unavailable"`

                    - `"max_uses_exceeded"`

                    - `"too_many_requests"`

                    - `"query_too_long"`

                    - `"request_too_large"`

              - `tool_use_id: string`

                pattern: ^srvtoolu_[a-zA-Z0-9_]+$

              - `cache_control: optional CacheControlEphemeral or null`

                Create a cache control breakpoint at this content block.

              - `caller: optional DirectCaller or ServerToolCaller or ServerToolCaller20260120`

                - `DirectCaller object`

                  Tool invocation directly from the model.

                - `ServerToolCaller object`

                  Tool invocation generated by a server-side tool.

                - `ServerToolCaller20260120 object`

            - `WebFetchToolResultBlockParam object`

              - `type: "web_fetch_tool_result"`

              - `content: WebFetchToolResultErrorBlockParam or WebFetchBlockParam`

                - `WebFetchToolResultErrorBlockParam object`

                  - `type: "web_fetch_tool_result_error"`

                  - `error_code: WebFetchToolResultErrorCode`

                    - `"invalid_tool_input"`

                    - `"url_too_long"`

                    - `"url_not_allowed"`

                    - `"url_not_in_prior_context"`

                    - `"url_not_accessible"`

                    - `"unsupported_content_type"`

                    - `"too_many_requests"`

                    - `"max_uses_exceeded"`

                    - `"unavailable"`

                    - `"content_too_large"`

                - `WebFetchBlockParam object`

                  - `type: "web_fetch_result"`

                  - `content: DocumentBlockParam`

                  - `url: string`

                    The URL of the fetched content.

                  - `retrieved_at: optional string or null`

                    ISO 8601 timestamp of when the content was retrieved.

              - `tool_use_id: string`

                pattern: ^srvtoolu_[a-zA-Z0-9_]+$

              - `cache_control: optional CacheControlEphemeral or null`

                Create a cache control breakpoint at this content block.

              - `caller: optional DirectCaller or ServerToolCaller or ServerToolCaller20260120`

                - `DirectCaller object`

                  Tool invocation directly from the model.

                - `ServerToolCaller object`

                  Tool invocation generated by a server-side tool.

                - `ServerToolCaller20260120 object`

            - `CodeExecutionToolResultBlockParam object`

              - `type: "code_execution_tool_result"`

              - `content: CodeExecutionToolResultBlockParamContent`

                - `CodeExecutionToolResultErrorParam object`

                  - `type: "code_execution_tool_result_error"`

                  - `error_code: CodeExecutionToolResultErrorCode`

                    - `"invalid_tool_input"`

                    - `"unavailable"`

                    - `"too_many_requests"`

                    - `"execution_time_exceeded"`

                - `CodeExecutionResultBlockParam object`

                  - `type: "code_execution_result"`

                  - `content: array of CodeExecutionOutputBlockParam`

                    - `type: "code_execution_output"`

                    - `file_id: string`

                  - `return_code: number`

                  - `stderr: string`

                  - `stdout: string`

                - `EncryptedCodeExecutionResultBlockParam object`

                  The output and exit code of Python code that Claude ran with the code execution tool, with standard output in encrypted form, sent back in a later request.

                  - `type: "encrypted_code_execution_result"`

                  - `content: array of CodeExecutionOutputBlockParam`

                    - `type: "code_execution_output"`

                    - `file_id: string`

                  - `encrypted_stdout: string`

                  - `return_code: number`

                  - `stderr: string`

              - `tool_use_id: string`

                pattern: ^srvtoolu_[a-zA-Z0-9_]+$

              - `cache_control: optional CacheControlEphemeral or null`

                Create a cache control breakpoint at this content block.

            - `BashCodeExecutionToolResultBlockParam object`

              - `type: "bash_code_execution_tool_result"`

              - `content: BashCodeExecutionToolResultErrorParam or BashCodeExecutionResultBlockParam`

                - `BashCodeExecutionToolResultErrorParam object`

                  - `type: "bash_code_execution_tool_result_error"`

                  - `error_code: BashCodeExecutionToolResultErrorCode`

                    - `"invalid_tool_input"`

                    - `"unavailable"`

                    - `"too_many_requests"`

                    - `"execution_time_exceeded"`

                    - `"output_file_too_large"`

                - `BashCodeExecutionResultBlockParam object`

                  - `type: "bash_code_execution_result"`

                  - `content: array of BashCodeExecutionOutputBlockParam`

                    - `type: "bash_code_execution_output"`

                    - `file_id: string`

                  - `return_code: number`

                  - `stderr: string`

                  - `stdout: string`

              - `tool_use_id: string`

                pattern: ^srvtoolu_[a-zA-Z0-9_]+$

              - `cache_control: optional CacheControlEphemeral or null`

                Create a cache control breakpoint at this content block.
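
              A minimal sketch of this block for a command that succeeded and produced one file, using only the fields listed above. The IDs and the `stdout` text are hypothetical placeholders, not real output.

              ```json
              {
                "type": "bash_code_execution_tool_result",
                "tool_use_id": "srvtoolu_hypothetical_1",
                "content": {
                  "type": "bash_code_execution_result",
                  "content": [
                    { "type": "bash_code_execution_output", "file_id": "file_hypothetical_1" }
                  ],
                  "return_code": 0,
                  "stderr": "",
                  "stdout": "hypothetical output\n"
                }
              }
              ```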

            - `TextEditorCodeExecutionToolResultBlockParam object`

              - `type: "text_editor_code_execution_tool_result"`

              - `content: TextEditorCodeExecutionToolResultErrorParam or TextEditorCodeExecutionViewResultBlockParam or TextEditorCodeExecutionCreateResultBlockParam or TextEditorCodeExecutionStrReplaceResultBlockParam`

                - `TextEditorCodeExecutionToolResultErrorParam object`

                  - `type: "text_editor_code_execution_tool_result_error"`

                  - `error_code: TextEditorCodeExecutionToolResultErrorCode`

                    - `"invalid_tool_input"`

                    - `"unavailable"`

                    - `"too_many_requests"`

                    - `"execution_time_exceeded"`

                    - `"file_not_found"`

                  - `error_message: optional string or null`

                - `TextEditorCodeExecutionViewResultBlockParam object`

                  - `type: "text_editor_code_execution_view_result"`

                  - `content: string`

                  - `file_type: "text" or "image" or "pdf"`

                    - `"text"`

                    - `"image"`

                    - `"pdf"`

                  - `num_lines: optional number or null`

                  - `start_line: optional number or null`

                  - `total_lines: optional number or null`

                - `TextEditorCodeExecutionCreateResultBlockParam object`

                  - `type: "text_editor_code_execution_create_result"`

                  - `is_file_update: boolean`

                - `TextEditorCodeExecutionStrReplaceResultBlockParam object`

                  - `type: "text_editor_code_execution_str_replace_result"`

                  - `lines: optional array of string or null`

                  - `new_lines: optional number or null`

                  - `new_start: optional number or null`

                  - `old_lines: optional number or null`

                  - `old_start: optional number or null`

              - `tool_use_id: string`

                pattern: ^srvtoolu_[a-zA-Z0-9_]+$

              - `cache_control: optional CacheControlEphemeral or null`

                Create a cache control breakpoint at this content block.
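
              A minimal sketch of the error variant of `content`, assuming the tool was asked for a file that does not exist. The ID and the `error_message` text are hypothetical placeholders.

              ```json
              {
                "type": "text_editor_code_execution_tool_result",
                "tool_use_id": "srvtoolu_hypothetical_2",
                "content": {
                  "type": "text_editor_code_execution_tool_result_error",
                  "error_code": "file_not_found",
                  "error_message": "hypothetical error message"
                }
              }
              ```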

            - `ToolSearchToolResultBlockParam object`

              - `type: "tool_search_tool_result"`

              - `content: ToolSearchToolResultErrorParam or ToolSearchToolSearchResultBlockParam`

                - `ToolSearchToolResultErrorParam object`

                  - `type: "tool_search_tool_result_error"`

                  - `error_code: ToolSearchToolResultErrorCode`

                    - `"invalid_tool_input"`

                    - `"unavailable"`

                    - `"too_many_requests"`

                    - `"execution_time_exceeded"`

                  - `error_message: optional string or null`

                - `ToolSearchToolSearchResultBlockParam object`

                  - `type: "tool_search_tool_search_result"`

                  - `tool_references: array of ToolReferenceBlockParam`

                    - `type: "tool_reference"`

                    - `tool_name: string`

                      minLength: 1, maxLength: 256, pattern: ^[a-zA-Z0-9_-]{1,256}$

                    - `cache_control: optional CacheControlEphemeral or null`

                      Create a cache control breakpoint at this content block.

              - `tool_use_id: string`

                pattern: ^srvtoolu_[a-zA-Z0-9_]+$

              - `cache_control: optional CacheControlEphemeral or null`

                Create a cache control breakpoint at this content block.
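
              A minimal sketch of a tool search result that references a single tool by name. The ID and the tool name are hypothetical placeholders.

              ```json
              {
                "type": "tool_search_tool_result",
                "tool_use_id": "srvtoolu_hypothetical_3",
                "content": {
                  "type": "tool_search_tool_search_result",
                  "tool_references": [
                    { "type": "tool_reference", "tool_name": "hypothetical_tool" }
                  ]
                }
              }
              ```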

            - `ContainerUploadBlockParam object`

              A content block that represents a file to be uploaded to the container.
              Files uploaded via this block are available in the container's input directory.

              - `type: "container_upload"`

              - `file_id: string`

              - `cache_control: optional CacheControlEphemeral or null`

                Create a cache control breakpoint at this content block.
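
              A minimal sketch of a `user` message that pairs an instruction with a `container_upload` block, assuming the file has already been uploaded and you have its ID. The `file_id` and the prompt text are hypothetical placeholders.

              ```json
              {
                "role": "user",
                "content": [
                  { "type": "text", "text": "Hypothetical prompt: summarize the attached file." },
                  { "type": "container_upload", "file_id": "file_hypothetical_1" }
                ]
              }
              ```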

        - `role: "user"`

      - `AssistantMessageParam object`

        - `content: MessageContentParam`

        - `role: "assistant"`

      - `SystemMessageParam object`

        - `content: string or array of TextBlockParam`

          - `string`

          - `Blocks = array of TextBlockParam`

            - `type: "text"`

            - `text: string`

              minLength: 1

            - `cache_control: optional CacheControlEphemeral or null`

              Create a cache control breakpoint at this content block.

            - `citations: optional array of TextCitationParam or null`

        - `role: "system"`

    - `model: Model`

      The model that will complete your prompt.

      See [models](https://docs.anthropic.com/en/docs/models-overview) for additional details and options.

      - `"claude-opus-5-6"`

        Powerful intelligence for coding, knowledge work, and long-running agents

      - `"claude-sonnet-5-6"`

        Efficient model for coding and agents

      - `"claude-fable-5-2"`

        Built for the most ambitious work in coding, enterprise workflows, and the sciences

      - `"claude-mythos-5-2"`

        Built for the most demanding cybersecurity and life sciences research, available through verification programs

      - `"claude-haiku-5-5"`

        Fastest model for high-volume, real-time tasks

      - `"claude-sonnet-5-5"`

        Efficient model for coding and agents

      - `"claude-fable-5-1"`

        Frontier intelligence for ambitious tasks across coding, scientific discovery, and enterprise workflows

      - `"claude-opus-5-5"`

        Powerful intelligence for coding, knowledge work, and long-running agents

      - `"claude-mythos-5-1"`

        Our most capable model for cybersecurity and biology research, available through trusted access programs

      - `"claude-sonnet-5"`

        Efficient model for coding and agents

      - `"claude-fable-5"`

        Next generation of intelligence for the hardest knowledge work and coding problems

      - `"claude-mythos-5"`

        Most capable model for cybersecurity and biology research

      - `"claude-opus-5"`

        Powerful intelligence for long-running agents and coding

      - `"claude-opus-4-8"`

        Powerful intelligence for long-running agents and coding

      - `"claude-opus-4-7"`

        Powerful intelligence for long-running agents and coding

      - `"claude-opus-4-6"`

        Powerful intelligence for long-running agents and coding

      - `"claude-sonnet-4-6"`

        Best combination of speed and intelligence

      - `"claude-haiku-4-5"`

      - `"claude-haiku-4-5-20251001"`

      - `"claude-opus-4-5"`

        **Deprecated**: Will reach end-of-life on January 22, 2027. Please migrate to `claude-opus-5-5`. Visit https://docs.anthropic.com/en/docs/resources/model-deprecations for more information.

        Powerful intelligence for long-running agents and coding

      - `"claude-opus-4-5-20251101"`

        **Deprecated**: Will reach end-of-life on January 22, 2027. Please migrate to `claude-opus-5-5`. Visit https://docs.anthropic.com/en/docs/resources/model-deprecations for more information.

        Powerful intelligence for long-running agents and coding

      - `string`

    - `cache_control: optional CacheControlEphemeral or null`

      Top-level cache control automatically applies a `cache_control` marker to the last cacheable block in the request.
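
      A minimal sketch of one entry in `requests` that sets `cache_control` once at the top level of `params` instead of on a specific block. It assumes `CacheControlEphemeral` is written as `{"type": "ephemeral"}`; the `custom_id`, model choice, `max_tokens` value, and text are hypothetical.

      ```json
      {
        "custom_id": "hypothetical-request-1",
        "params": {
          "model": "claude-sonnet-5-5",
          "max_tokens": 1024,
          "cache_control": { "type": "ephemeral" },
          "messages": [
            { "role": "user", "content": "Hypothetical long document and question." }
          ]
        }
      }
      ```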

    - `container: optional MessageCreateParamsContainer or null`

      Container to reuse across requests, given as either a container identifier string or a `ContainerParams` object.

      - `ContainerParams object`

        Container parameters with skills to be loaded.

        - `id: optional string or null`

          Container ID.

        - `skills: optional array of SkillParams or null`

          List of skills to load in the container.

          maxItems: 20

          - `type: "anthropic" or "custom"`

            Type of skill: either `anthropic` (built-in) or `custom` (user-defined).

            - `"anthropic"`

            - `"custom"`

          - `skill_id: string`

            Skill ID.

            minLength: 1, maxLength: 64

          - `version: optional string`

            Skill version, or `latest` for the most recent version.

            minLength: 1, maxLength: 64

      - `string`
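
      A minimal sketch of the object form as a `params` fragment, reusing an existing container and loading one skill of each type. The container ID and both skill IDs are hypothetical placeholders.

      ```json
      {
        "container": {
          "id": "container_hypothetical_1",
          "skills": [
            { "type": "anthropic", "skill_id": "hypothetical_builtin_skill", "version": "latest" },
            { "type": "custom", "skill_id": "hypothetical_custom_skill" }
          ]
        }
      }
      ```

      If no skills are needed, the string form carries only the identifier: `"container": "container_hypothetical_1"`.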

    - `diagnostics: optional DiagnosticsParam or null`

      Request-level diagnostics. Supply `previous_message_id` to have the response include `diagnostics.cache_miss_reason` explaining any prompt-cache divergence from that prior request.

      - `previous_message_id: optional string or null`

        The `id` (`msg_...`) from this client's previous `/v1/messages` response. The server compares that request's prompt fingerprint against this one and returns `diagnostics.cache_miss_reason` when the prompt-cache prefix could not be reused. Pass `null` on the first turn to opt in without a prior message to compare.

        maxLength: 256
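
      A minimal sketch of the two cases as `params` fragments. On the first turn there is no prior message, so `null` opts in:

      ```json
      { "diagnostics": { "previous_message_id": null } }
      ```

      On a later turn, pass the `id` of the previous response (the value here is a hypothetical placeholder):

      ```json
      { "diagnostics": { "previous_message_id": "msg_hypothetical_1" } }
      ```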

    - `inference_geo: optional string or null`

      Specifies the geographic region for inference processing. If not specified, the workspace's `default_inference_geo` is used.

    - `metadata: optional Metadata`

      An object describing metadata about the request.

      - `user_id: optional string or null`

        An external identifier for the user who is associated with the request.

        This should be a UUID, hash value, or other opaque identifier. Anthropic may use this ID to help detect abuse. Do not include any identifying information such as a name, email address, or phone number.

        maxLength: 512
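
      A minimal sketch of a `params` fragment with an opaque identifier. The value is a hypothetical placeholder standing in for a UUID or hash that your system maps to a user.

      ```json
      { "metadata": { "user_id": "hypothetical-opaque-id-7f3a" } }
      ```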

    - `output_config: optional OutputConfig`

      Configuration options for the model's output, such as the output format.

      - `effort: optional "low" or "medium" or "high" or 2 more or null`

        How much effort the model should put into its response. Higher effort levels may result in more thorough analysis but take longer.

        Valid values are `low`, `medium`, `high`, `xhigh`, and `max`.

        - `"low"`

        - `"medium"`

        - `"high"`

        - `"xhigh"`

        - `"max"`

      - `format: optional JSONOutputFormat or null`

        A schema that specifies the format of Claude's output. See [structured outputs](https://platform.claude.com/docs/en/build-with-claude/structured-outputs?sdk=http).

        - `type: "json_schema"`

        - `schema: map[unknown]`

          The JSON schema that defines the output format.
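
      A minimal sketch of a `params` fragment that sets both `effort` and `format`. The schema and its property names are hypothetical, and it assumes the chosen model accepts this effort level and supports structured outputs.

      ```json
      {
        "output_config": {
          "effort": "medium",
          "format": {
            "type": "json_schema",
            "schema": {
              "type": "object",
              "properties": {
                "hypothetical_label": { "type": "string" },
                "hypothetical_score": { "type": "number" }
              },
              "required": ["hypothetical_label", "hypothetical_score"],
              "additionalProperties": false
            }
          }
        }
      }
      ```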

    - `service_tier: optional "auto" or "standard_only"`

      Determines whether to use priority capacity (if available) or standard capacity for this request.

      Anthropic offers different levels of service for your API requests. See [service tiers](https://platform.claude.com/docs/en/api/service-tiers?sdk=http) for details.

      - `"auto"`

      - `"standard_only"`

    - `speed: optional "standard" or "fast" or null`

      The inference speed mode for this request. `"fast"` enables high output-tokens-per-second inference.

      Some models require the `fast-mode-2026-02-01` beta header when `speed` is `"fast"`. See [fast mode](https://platform.claude.com/docs/en/build-with-claude/fast-mode?sdk=http) for the models that require it.

      - `"standard"`

      - `"fast"`

    - `stop_sequences: optional array of string`

      Custom text sequences that will cause the model to stop generating.

      Our models normally stop when they have naturally completed their turn, which results in a response `stop_reason` of `"end_turn"`.

      To make the model stop generating when it encounters custom strings of text, use the `stop_sequences` parameter. If the model encounters one of the custom sequences, the response `stop_reason` is `"stop_sequence"` and the response `stop_sequence` contains the matched sequence.
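
      A minimal sketch, using two hypothetical marker strings. The `params` fragment might be:

      ```json
      { "stop_sequences": ["HYPOTHETICAL_END", "HYPOTHETICAL_STOP"] }
      ```

      Assuming the model encounters the first marker, the relevant response fields would be (other fields omitted):

      ```json
      { "stop_reason": "stop_sequence", "stop_sequence": "HYPOTHETICAL_END" }
      ```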

    - `stream: optional boolean`

      Whether to incrementally stream the response using server-sent events. When `true`, SDKs return a raw event stream.

      In the TypeScript, Python and Ruby SDKs, the recommended way to stream is `messages.stream()`. It sets `stream` for you and accumulates the events into the final message. See [Streaming with SDKs](https://platform.claude.com/docs/en/build-with-claude/streaming?sdk=http#streaming-with-sdks) for an example in each language.

    - `system: optional string or array of TextBlockParam`

      System prompt.

      A system prompt is a way of providing context and instructions to Claude, such as specifying a particular goal or role. See our [guide to system prompts](https://platform.claude.com/docs/en/build-with-claude/prompt-engineering/claude-prompting-best-practices?sdk=http#give-claude-a-role).

      - `string`

      - `array of TextBlockParam`

        - `type: "text"`

        - `text: string`

          minLength: 1

        - `cache_control: optional CacheControlEphemeral or null`

          Create a cache control breakpoint at this content block.

        - `citations: optional array of TextCitationParam or null`
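
      A minimal sketch of the array form as a `params` fragment, which allows a cache breakpoint on a specific block. The text values are hypothetical, and it assumes `CacheControlEphemeral` is written as `{"type": "ephemeral"}`.

      ```json
      {
        "system": [
          { "type": "text", "text": "Hypothetical role: you are a careful code reviewer." },
          {
            "type": "text",
            "text": "Hypothetical long style guide shared by every request in the batch.",
            "cache_control": { "type": "ephemeral" }
          }
        ]
      }
      ```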

    - `thinking: optional ThinkingConfigParam`

      Configuration for Claude's thinking.

      With `{"type": "adaptive"}`, Claude decides when and how much to think. With `{"type": "enabled"}` (manual extended thinking), you set a `budget_tokens` of at least 1,024. Thinking tokens count toward your `max_tokens` limit.

      Which `type` values are accepted, and what happens when you omit `thinking`, depend on the model. See [thinking](https://platform.claude.com/docs/en/build-with-claude/thinking?sdk=http#configuring-thinking) for each model's behavior.

      - `ThinkingConfigEnabled object`

        - `type: "enabled"`

        - `budget_tokens: number`

          Determines how many tokens Claude can use for its internal reasoning process. Larger budgets can enable more thorough analysis for complex problems, improving response quality.

          Must be ≥1024 and less than `max_tokens`.

          See [extended thinking](https://platform.claude.com/docs/en/build-with-claude/extended-thinking?sdk=http) for details.

          minimum: 1024

        - `display: optional "summarized" or "omitted" or null`

          Controls how thinking content appears in the response. When set to `summarized`, thinking is returned normally. When set to `omitted`, thinking content is redacted but a signature is returned for multi-turn continuity. The default depends on the model; see [Controlling thinking display](https://platform.claude.com/docs/en/build-with-claude/thinking?sdk=http#controlling-thinking-display).

          - `"summarized"`

          - `"omitted"`

      - `ThinkingConfigDisabled object`

        - `type: "disabled"`

      - `ThinkingConfigBetweenTools object`

        - `type: "between_tools"`

      - `ThinkingConfigAdaptive object`

        - `type: "adaptive"`

        - `display: optional "summarized" or "omitted" or null`

          Controls how thinking content appears in the response. When set to `summarized`, thinking is returned normally. When set to `omitted`, thinking content is redacted but a signature is returned for multi-turn continuity. The default depends on the model; see [Controlling thinking display](https://platform.claude.com/docs/en/build-with-claude/thinking?sdk=http#controlling-thinking-display).

          - `"summarized"`

          - `"omitted"`
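
      A minimal sketch of manual extended thinking as a `params` fragment, assuming the chosen model accepts `"enabled"`. The token counts are illustrative and satisfy the constraint above (1024 ≤ 2048 < 4096):

      ```json
      {
        "max_tokens": 4096,
        "thinking": { "type": "enabled", "budget_tokens": 2048 }
      }
      ```

      With adaptive thinking there is no `budget_tokens` field. This sketch assumes the model accepts `"adaptive"` and omits thinking content from the response:

      ```json
      {
        "max_tokens": 4096,
        "thinking": { "type": "adaptive", "display": "omitted" }
      }
      ```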

    - `tool_choice: optional ToolChoice`

      How the model should use the provided tools. The model can use a specific tool, use any available tool, decide by itself, or not use tools at all.

      - `ToolChoiceAuto object`

        The model will automatically decide whether to use tools.

        - `type: "auto"`

        - `disable_parallel_tool_use: optional boolean`

          Whether to disable parallel tool use.

          Defaults to `false`. If set to `true`, the model will output at most one tool use.

      - `ToolChoiceAny object`

        The model will use any available tools.

        - `type: "any"`

        - `disable_parallel_tool_use: optional boolean`

          Whether to disable parallel tool use.

          Defaults to `false`. If set to `true`, the model will output exactly one tool use.

      - `ToolChoiceTool object`

        The model will use the tool specified by `tool_choice.name`.

        - `type: "tool"`

        - `name: string`

          The name of the tool to use.

        - `disable_parallel_tool_use: optional boolean`

          Whether to disable parallel tool use.

          Defaults to `false`. If set to `true`, the model will output exactly one tool use.

      - `ToolChoiceNone object`

        The model will not be allowed to use tools.

        - `type: "none"`
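
      A minimal sketch of a `params` fragment that forces exactly one call to a named tool. The tool name is a hypothetical placeholder and is assumed to match an entry in `tools`.

      ```json
      {
        "tool_choice": {
          "type": "tool",
          "name": "hypothetical_tool",
          "disable_parallel_tool_use": true
        }
      }
      ```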

    - `tools: optional array of ToolUnion`

      Definitions of tools that the model may use.

      If you include `tools` in your API request, the model may return `tool_use` content blocks that represent its use of those tools. You can then run those tools with the input the model generated and optionally return the results to the model in `tool_result` content blocks.

      There are two types of tools: **client tools** and **server tools**. The behavior described below applies to client tools. For [server tools](https://platform.claude.com/docs/en/agents-and-tools/tool-use/server-tools?sdk=http), see their individual documentation, as each has its own behavior (e.g., the [web search tool](https://platform.claude.com/docs/en/agents-and-tools/tool-use/web-search-tool?sdk=http)).

      Each tool definition includes:

      * `name`: Name of the tool.
      * `description`: Optional but strongly recommended description of the tool.
      * `input_schema`: [JSON schema](https://json-schema.org/draft/2020-12) for the tool `input` shape that the model will produce in `tool_use` output content blocks.

      For example, if you defined `tools` as:

      ```json
      [
        {
          "name": "get_stock_price",
          "description": "Get the current stock price for a given ticker symbol.",
          "input_schema": {
            "type": "object",
            "properties": {
              "ticker": {
                "type": "string",
                "description": "The stock ticker symbol, e.g. AAPL for Apple Inc."
              }
            },
            "required": ["ticker"]
          }
        }
      ]
      ```

      And then asked the model "What's the S&P 500 at today?", the model might produce `tool_use` content blocks in the response like this:

      ```json
      [
        {
          "type": "tool_use",
          "id": "toolu_01D7FLrfh4GYq7yT1ULFeyMV",
          "name": "get_stock_price",
          "input": { "ticker": "^GSPC" }
        }
      ]
      ```

      You might then run your `get_stock_price` tool with `{"ticker": "^GSPC"}` as input and return the following to the model in a subsequent `user` message:

      ```json
      [
        {
          "type": "tool_result",
          "tool_use_id": "toolu_01D7FLrfh4GYq7yT1ULFeyMV",
          "content": "259.75 USD"
        }
      ]
      ```

      Tools can be used for workflows that run client-side tools and functions, or more generally whenever you want the model to produce output with a particular JSON structure.

      See our [guide](https://platform.claude.com/docs/en/agents-and-tools/tool-use/overview?sdk=http) for more details.

      - `Tool object`

        - `type: optional "custom" or null`

        - `input_schema: object`

          [JSON schema](https://json-schema.org/draft/2020-12) for this tool's input.

          This defines the shape of the `input` that your tool accepts and that the model will produce.

          - `type: "object"`

          - `properties: optional map[unknown] or null`

          - `required: optional array of string or null`

        - `name: string`

          Name of the tool.

          The model uses this name to call the tool, and it identifies the tool in `tool_use` blocks.

          minLength: 1, maxLength: 128, pattern: ^[a-zA-Z0-9_-]{1,128}$

        - `allowed_callers: optional array of "direct" or "code_execution_20250825" or "code_execution_20260120" or "code_execution_20260521"`

          - `"direct"`

          - `"code_execution_20250825"`

          - `"code_execution_20260120"`

          - `"code_execution_20260521"`

        - `cache_control: optional CacheControlEphemeral or null`

          Create a cache control breakpoint at this content block.

        - `defer_loading: optional boolean`

          If `true`, the tool is not included in the initial system prompt. It is loaded only when tool search returns it via a `tool_reference`.

        - `description: optional string`

          Description of what this tool does.

          Tool descriptions should be as detailed as possible. The more information that the model has about what the tool is and how to use it, the better it will perform. You can use natural language descriptions to reinforce important aspects of the tool input JSON schema.

        - `eager_input_streaming: optional boolean or null`

          Enable eager input streaming for this tool. When `true`, tool input parameters are streamed incrementally as they are generated, and types are inferred on the fly instead of the full JSON output being buffered first. When `false`, streaming is disabled for this tool even if the fine-grained-tool-streaming beta is active. When `null` (default), the behavior is determined by the beta headers.

        - `input_examples: optional array of map[unknown]`

        - `strict: optional boolean`

          When `true`, guarantees schema validation on tool names and inputs.
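
        A minimal sketch of a custom tool definition that uses the optional `strict` and `input_examples` fields. The tool name, description, and property are hypothetical, and it assumes each entry in `input_examples` is a sample `input` that conforms to `input_schema`.

        ```json
        {
          "type": "custom",
          "name": "hypothetical_lookup",
          "description": "Hypothetical tool: look up a record by its ID.",
          "input_schema": {
            "type": "object",
            "properties": {
              "record_id": { "type": "string", "description": "ID of the record to look up." }
            },
            "required": ["record_id"],
            "additionalProperties": false
          },
          "input_examples": [{ "record_id": "hypothetical-123" }],
          "strict": true
        }
        ```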

      - `ToolBash20250124 object`

        - `type: "bash_20250124"`

        - `name: "bash"`

          Name of the tool.

          The model uses this name to call the tool, and it identifies the tool in `tool_use` blocks.

        - `allowed_callers: optional array of "direct" or "code_execution_20250825" or "code_execution_20260120" or "code_execution_20260521"`

          - `"direct"`

          - `"code_execution_20250825"`

          - `"code_execution_20260120"`

          - `"code_execution_20260521"`

        - `cache_control: optional CacheControlEphemeral or null`

          Create a cache control breakpoint at this content block.

        - `defer_loading: optional boolean`

          If `true`, the tool is not included in the initial system prompt. It is loaded only when tool search returns it via a `tool_reference`.

        - `input_examples: optional array of map[unknown]`

        - `strict: optional boolean`

          When `true`, guarantees schema validation on tool names and inputs.

      - `CodeExecutionTool20250522 object`

        - `type: "code_execution_20250522"`

        - `name: "code_execution"`

          Name of the tool.

          The model uses this name to call the tool, and it identifies the tool in `tool_use` blocks.

        - `allowed_callers: optional array of "direct" or "code_execution_20250825" or "code_execution_20260120" or "code_execution_20260521"`

          - `"direct"`

          - `"code_execution_20250825"`

          - `"code_execution_20260120"`

          - `"code_execution_20260521"`

        - `cache_control: optional CacheControlEphemeral or null`

          Create a cache control breakpoint at this content block.

        - `defer_loading: optional boolean`

          If `true`, the tool is not included in the initial system prompt. It is loaded only when tool search returns it via a `tool_reference`.

        - `strict: optional boolean`

          When `true`, guarantees schema validation on tool names and inputs.

      - `CodeExecutionTool20250825 object`

        - `type: "code_execution_20250825"`

        - `name: "code_execution"`

          Name of the tool.

          The model uses this name to call the tool, and it identifies the tool in `tool_use` blocks.

        - `allowed_callers: optional array of "direct" or "code_execution_20250825" or "code_execution_20260120" or "code_execution_20260521"`

          - `"direct"`

          - `"code_execution_20250825"`

          - `"code_execution_20260120"`

          - `"code_execution_20260521"`

        - `cache_control: optional CacheControlEphemeral or null`

          Create a cache control breakpoint at this content block.

        - `defer_loading: optional boolean`

          If `true`, the tool is not included in the initial system prompt. It is loaded only when tool search returns it via a `tool_reference`.

        - `strict: optional boolean`

          When `true`, guarantees schema validation on tool names and inputs.

      - `CodeExecutionTool20260120 object`

        A `tools` entry for the code execution tool, version `code_execution_20260120`. It adds REPL state persistence to version `code_execution_20250825`.

        REPL state persistence applies with programmatic tool calling. With it, the Python interpreter state, such as variable bindings, persists across requests that reuse the container.

        See the [code execution tool guide](https://platform.claude.com/docs/en/agents-and-tools/tool-use/code-execution-tool?sdk=http#tool-versions) to learn what each tool version adds.

        - `type: "code_execution_20260120"`

        - `name: "code_execution"`

          Name of the tool.

          The model uses this name to call the tool, and it identifies the tool in `tool_use` blocks.

        - `allowed_callers: optional array of "direct" or "code_execution_20250825" or "code_execution_20260120" or "code_execution_20260521"`

          - `"direct"`

          - `"code_execution_20250825"`

          - `"code_execution_20260120"`

          - `"code_execution_20260521"`

        - `cache_control: optional CacheControlEphemeral or null`

          Create a cache control breakpoint at this content block.

        - `defer_loading: optional boolean`

          If `true`, the tool is not included in the initial system prompt. It is loaded only when tool search returns it via a `tool_reference`.

        - `strict: optional boolean`

          When `true`, guarantees schema validation on tool names and inputs.
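
        A minimal sketch of a `tools` array for programmatic tool calling with this version. It assumes that listing `code_execution_20260120` in a custom tool's `allowed_callers` lets code running in the container call that tool; the custom tool itself is hypothetical.

        ```json
        [
          { "type": "code_execution_20260120", "name": "code_execution" },
          {
            "name": "hypothetical_query",
            "description": "Hypothetical tool: run a query and return rows as JSON.",
            "input_schema": {
              "type": "object",
              "properties": { "query": { "type": "string" } },
              "required": ["query"]
            },
            "allowed_callers": ["code_execution_20260120"]
          }
        ]
        ```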

      - `CodeExecutionTool20260521 object`

        Code execution tool with REPL state persistence.

        - `type: "code_execution_20260521"`

        - `name: "code_execution"`

          Name of the tool.

          The model uses this name to call the tool, and it identifies the tool in `tool_use` blocks.

        - `allowed_callers: optional array of "direct" or "code_execution_20250825" or "code_execution_20260120" or "code_execution_20260521"`

          - `"direct"`

          - `"code_execution_20250825"`

          - `"code_execution_20260120"`

          - `"code_execution_20260521"`

        - `cache_control: optional CacheControlEphemeral or null`

          Create a cache control breakpoint at this content block.

        - `defer_loading: optional boolean`

          If `true`, the tool is not included in the initial system prompt. It is loaded only when tool search returns it via a `tool_reference`.

        - `strict: optional boolean`

          When `true`, guarantees schema validation on tool names and inputs.

      - `BrowserToolset20260801 object`

        The browser toolset: a single `tools[]` entry (with no `name`) that declares the browser tool family. The model is served the family's tool, and any members disabled via `configs` are removed from its schema.

        - `type: "browser_toolset_20260801"`

        - `cache_control: optional CacheControlEphemeral or null`

          Create a cache control breakpoint at this content block.

        - `configs: optional BrowserToolsetConfigs or null`

          Sparse per-member overrides, keyed by member name. An absent value, `null`, and `{}` are equivalent; a member's defaults apply wherever its key is absent.
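
          A minimal sketch of a `tools[]` entry that withholds two members and leaves every other member at its default. The choice of which members to disable is illustrative.

          ```json
          {
            "type": "browser_toolset_20260801",
            "configs": {
              "file_upload": { "enabled": false },
              "javascript_exec": { "enabled": false }
            }
          }
          ```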

          - `type: optional BrowserTypeConfig or null`

            `type`'s config overrides.

            - `defer_loading: optional boolean or null`

              Defer loading for this member. Must resolve to the same value on every enabled member of the toolset.

            - `enabled: optional boolean or null`

              Whether this member is offered to the model. The default varies by member; see the toolset's documentation. A member whose `enabled` resolves to `false` is withheld from the served schema.

          - `close_tab: optional BrowserCloseTabConfig or null`

            `close_tab`'s config overrides.

            - `defer_loading: optional boolean or null`

              Defer loading for this member. Must resolve to the same value on every enabled member of the toolset.

            - `enabled: optional boolean or null`

              Whether this member is offered to the model. The default varies by member; see the toolset's documentation. A member whose `enabled` resolves to `false` is withheld from the served schema.

          - `double_click: optional BrowserDoubleClickConfig or null`

            `double_click`'s config overrides.

            - `defer_loading: optional boolean or null`

              Defer loading for this member. Must resolve to the same value on every enabled member of the toolset.

            - `enabled: optional boolean or null`

              Whether this member is offered to the model. The default varies by member; see the toolset's documentation. A member whose `enabled` resolves to `false` is withheld from the served schema.

          - `file_upload: optional BrowserFileUploadConfig or null`

            `file_upload`'s config overrides.

            - `defer_loading: optional boolean or null`

              Defer loading for this member. Must resolve to the same value on every enabled member of the toolset.

            - `enabled: optional boolean or null`

              Whether this member is offered to the model. The default varies by member; see the toolset's documentation. A member whose `enabled` resolves to `false` is withheld from the served schema.

          - `find: optional BrowserFindConfig or null`

            `find`'s config overrides.

            - `defer_loading: optional boolean or null`

              Defer loading for this member. Must resolve to the same value on every enabled member of the toolset.

            - `enabled: optional boolean or null`

              Whether this member is offered to the model. The default varies by member; see the toolset's documentation. A member whose `enabled` resolves to `false` is withheld from the served schema.

          - `form_input: optional BrowserFormInputConfig or null`

            `form_input`'s config overrides.

            - `defer_loading: optional boolean or null`

              Defer loading for this member. Must resolve to the same value on every enabled member of the toolset.

            - `enabled: optional boolean or null`

              Whether this member is offered to the model. The default varies by member; see the toolset's documentation. A member whose `enabled` resolves to `false` is withheld from the served schema.

          - `get_page_text: optional BrowserGetPageTextConfig or null`

            `get_page_text`'s config overrides.

            - `defer_loading: optional boolean or null`

              Defer loading for this member. Must resolve to the same value on every enabled member of the toolset.

            - `enabled: optional boolean or null`

              Whether this member is offered to the model. The default varies by member; see the toolset's documentation. A member whose `enabled` resolves to `false` is withheld from the served schema.

          - `hold_key: optional BrowserHoldKeyConfig or null`

            `hold_key`'s config overrides.

            - `defer_loading: optional boolean or null`

              Defer loading for this member. Must resolve to the same value on every enabled member of the toolset.

            - `enabled: optional boolean or null`

              Whether this member is offered to the model. The default varies by member; see the toolset's documentation. A member whose `enabled` resolves to `false` is withheld from the served schema.

          - `hover: optional BrowserHoverConfig or null`

            `hover`'s config overrides.

            - `defer_loading: optional boolean or null`

              Defer loading for this member. Must resolve to the same value on every enabled member of the toolset.

            - `enabled: optional boolean or null`

              Whether this member is offered to the model. The default varies by member; see the toolset's documentation. A member whose `enabled` resolves to `false` is withheld from the served schema.

          - `javascript_exec: optional BrowserJavaScriptExecConfig or null`

            `javascript_exec`'s config overrides.

            - `defer_loading: optional boolean or null`

              Defer loading for this member. Must resolve to the same value on every enabled member of the toolset.

            - `enabled: optional boolean or null`

              Whether this member is offered to the model. The default varies by member; see the toolset's documentation. A member whose `enabled` resolves to `false` is withheld from the served schema.

          - `key: optional BrowserKeyConfig or null`

            `key`'s config overrides.

            - `defer_loading: optional boolean or null`

              Defer loading for this member. Must resolve to the same value on every enabled member of the toolset.

            - `enabled: optional boolean or null`

              Whether this member is offered to the model. The default varies by member; see the toolset's documentation. A member whose `enabled` resolves to `false` is withheld from the served schema.

          - `left_click: optional BrowserLeftClickConfig or null`

            `left_click`'s config overrides.

            - `defer_loading: optional boolean or null`

              Defer loading for this member. Must resolve to the same value on every enabled member of the toolset.

            - `enabled: optional boolean or null`

              Whether this member is offered to the model. The default varies by member; see the toolset's documentation. A member whose `enabled` resolves to `false` is withheld from the served schema.

          - `left_click_drag: optional BrowserLeftClickDragConfig or null`

            `left_click_drag`'s config overrides.

            - `defer_loading: optional boolean or null`

              Defer loading for this member. Must resolve to the same value on every enabled member of the toolset.

            - `enabled: optional boolean or null`

              Whether this member is offered to the model. The default varies by member; see the toolset's documentation. A member whose `enabled` resolves to `false` is withheld from the served schema.

          - `left_mouse_down: optional BrowserLeftMouseDownConfig or null`

            `left_mouse_down`'s config overrides.

            - `defer_loading: optional boolean or null`

              Defer loading for this member. Must resolve to the same value on every enabled member of the toolset.

            - `enabled: optional boolean or null`

              Whether this member is offered to the model. The default varies by member; see the toolset's documentation. A member whose `enabled` resolves to `false` is withheld from the served schema.

          - `left_mouse_up: optional BrowserLeftMouseUpConfig or null`

            `left_mouse_up`'s config overrides.

            - `defer_loading: optional boolean or null`

              Defer loading for this member. Must resolve to the same value on every enabled member of the toolset.

            - `enabled: optional boolean or null`

              Whether this member is offered to the model. The default varies by member; see the toolset's documentation. A member whose `enabled` resolves to `false` is withheld from the served schema.

          - `list_tabs: optional BrowserListTabsConfig or null`

            `list_tabs`'s config overrides.

            - `defer_loading: optional boolean or null`

              Defer loading for this member. Must resolve to the same value on every enabled member of the toolset.

            - `enabled: optional boolean or null`

              Whether this member is offered to the model. The default varies by member; see the toolset's documentation. A member whose `enabled` resolves to `false` is withheld from the served schema.

          - `middle_click: optional BrowserMiddleClickConfig or null`

            `middle_click`'s config overrides.

            - `defer_loading: optional boolean or null`

              Defer loading for this member. Must resolve to the same value on every enabled member of the toolset.

            - `enabled: optional boolean or null`

              Whether this member is offered to the model. The default varies by member; see the toolset's documentation. A member whose `enabled` resolves to `false` is withheld from the served schema.

          - `mouse_move: optional BrowserMouseMoveConfig or null`

            `mouse_move`'s config overrides.

            - `defer_loading: optional boolean or null`

              Defer loading for this member. Must resolve to the same value on every enabled member of the toolset.

            - `enabled: optional boolean or null`

              Whether this member is offered to the model. The default varies by member; see the toolset's documentation. A member whose `enabled` resolves to `false` is withheld from the served schema.

          - `navigate: optional BrowserNavigateConfig or null`

            `navigate`'s config overrides.

            - `defer_loading: optional boolean or null`

              Defer loading for this member. Must resolve to the same value on every enabled member of the toolset.

            - `enabled: optional boolean or null`

              Whether this member is offered to the model. The default varies by member; see the toolset's documentation. A member whose `enabled` resolves to `false` is withheld from the served schema.

          - `new_tab: optional BrowserNewTabConfig or null`

            `new_tab`'s config overrides.

            - `defer_loading: optional boolean or null`

              Defer loading for this member. Must resolve to the same value on every enabled member of the toolset.

            - `enabled: optional boolean or null`

              Whether this member is offered to the model. The default varies by member; see the toolset's documentation. A member whose `enabled` resolves to `false` is withheld from the served schema.

          - `read_console: optional BrowserReadConsoleConfig or null`

            `read_console`'s config overrides.

            - `defer_loading: optional boolean or null`

              Defer loading for this member. Must resolve to the same value on every enabled member of the toolset.

            - `enabled: optional boolean or null`

              Whether this member is offered to the model. The default varies by member; see the toolset's documentation. A member whose `enabled` resolves to `false` is withheld from the served schema.

          - `read_network: optional BrowserReadNetworkConfig or null`

            `read_network`'s config overrides.

            - `defer_loading: optional boolean or null`

              Defer loading for this member. Must resolve to the same value on every enabled member of the toolset.

            - `enabled: optional boolean or null`

              Whether this member is offered to the model. The default varies by member; see the toolset's documentation. A member whose `enabled` resolves to `false` is withheld from the served schema.

          - `read_page: optional BrowserReadPageConfig or null`

            `read_page`'s config overrides.

            - `defer_loading: optional boolean or null`

              Defer loading for this member. Must resolve to the same value on every enabled member of the toolset.

            - `enabled: optional boolean or null`

              Whether this member is offered to the model. The default varies by member; see the toolset's documentation. A member whose `enabled` resolves to `false` is withheld from the served schema.

          - `right_click: optional BrowserRightClickConfig or null`

            `right_click`'s config overrides.

            - `defer_loading: optional boolean or null`

              Defer loading for this member. Must resolve to the same value on every enabled member of the toolset.

            - `enabled: optional boolean or null`

              Whether this member is offered to the model. The default varies by member; see the toolset's documentation. A member whose `enabled` resolves to `false` is withheld from the served schema.

          - `screenshot: optional BrowserScreenshotConfig or null`

            `screenshot`'s config overrides.

            - `defer_loading: optional boolean or null`

              Defer loading for this member. Must resolve to the same value on every enabled member of the toolset.

            - `enabled: optional boolean or null`

              Whether this member is offered to the model. The default varies by member; see the toolset's documentation. A member whose `enabled` resolves to `false` is withheld from the served schema.

          - `scroll: optional BrowserScrollConfig or null`

            `scroll`'s config overrides.

            - `defer_loading: optional boolean or null`

              Defer loading for this member. Must resolve to the same value on every enabled member of the toolset.

            - `enabled: optional boolean or null`

              Whether this member is offered to the model. The default varies by member; see the toolset's documentation. A member whose `enabled` resolves to `false` is withheld from the served schema.

          - `scroll_to: optional BrowserScrollToConfig or null`

            `scroll_to`'s config overrides.

            - `defer_loading: optional boolean or null`

              Defer loading for this member. Must resolve to the same value on every enabled member of the toolset.

            - `enabled: optional boolean or null`

              Whether this member is offered to the model. The default varies by member; see the toolset's documentation. A member whose `enabled` resolves to `false` is withheld from the served schema.

          - `switch_tab: optional BrowserSwitchTabConfig or null`

            `switch_tab`'s config overrides.

            - `defer_loading: optional boolean or null`

              Defer loading for this member. Must resolve to the same value on every enabled member of the toolset.

            - `enabled: optional boolean or null`

              Whether this member is offered to the model. The default varies by member; see the toolset's documentation. A member whose `enabled` resolves to `false` is withheld from the served schema.

          - `triple_click: optional BrowserTripleClickConfig or null`

            `triple_click`'s config overrides.

            - `defer_loading: optional boolean or null`

              Defer loading for this member. Must resolve to the same value on every enabled member of the toolset.

            - `enabled: optional boolean or null`

              Whether this member is offered to the model. The default varies by member; see the toolset's documentation. A member whose `enabled` resolves to `false` is withheld from the served schema.

          - `wait: optional BrowserWaitConfig or null`

            `wait`'s config overrides.

            - `defer_loading: optional boolean or null`

              Defer loading for this member. Must resolve to the same value on every enabled member of the toolset.

            - `enabled: optional boolean or null`

              Whether this member is offered to the model. The default varies by member; see the toolset's documentation. A member whose `enabled` resolves to `false` is withheld from the served schema.

          - `zoom: optional BrowserZoomConfig or null`

            `zoom`'s config overrides.

            - `defer_loading: optional boolean or null`

              Defer loading for this member. Must resolve to the same value on every enabled member of the toolset.

            - `enabled: optional boolean or null`

              Whether this member is offered to the model. The default varies by member; see the toolset's documentation. A member whose `enabled` resolves to `false` is withheld from the served schema.

      - `MemoryTool20250818 object`

        - `type: "memory_20250818"`

        - `name: "memory"`

          Name of the tool.

          The model calls the tool by this name, which also appears in `tool_use` blocks.

        - `allowed_callers: optional array of "direct" or "code_execution_20250825" or "code_execution_20260120" or "code_execution_20260521"`

          - `"direct"`

          - `"code_execution_20250825"`

          - `"code_execution_20260120"`

          - `"code_execution_20260521"`

        - `cache_control: optional CacheControlEphemeral or null`

          Create a cache control breakpoint at this content block.

        - `defer_loading: optional boolean`

          If `true`, the tool is not included in the initial system prompt. It is loaded only when tool search returns it via a `tool_reference`.

        - `input_examples: optional array of map[unknown]`

        - `strict: optional boolean`

          When `true`, guarantees schema validation on tool names and inputs.
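
        To show where this entry sits in a batch, here is a minimal sketch of a request body that declares the memory tool inside `params.tools`. The `custom_id`, model ID, `max_tokens` value, and prompt are placeholders chosen for illustration.

        ```typescript
        const batchBody = {
          requests: [
            {
              custom_id: "notes-001", // hypothetical ID, unique within the batch
              params: {
                model: "YOUR_MODEL_ID", // placeholder: substitute a real model ID
                max_tokens: 1024, // illustrative value
                messages: [{ role: "user", content: "Check your notes on this project." }],
                tools: [
                  {
                    type: "memory_20250818",
                    name: "memory",
                    // Optional: set a cache breakpoint at this tool definition.
                    cache_control: { type: "ephemeral" },
                  },
                ],
              },
            },
          ],
        };

        // JSON payload for POST /v1/messages/batches.
        const payload = JSON.stringify(batchBody);
        ```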

      - `ComputerToolset20260801 object`

        The computer toolset: a single `tools[]` entry (with no `name`)
        that declares the computer tool family. The model is served the
        family's tool, and any members disabled via `configs` are removed
        from its schema. Every member, including zoom, is enabled by
        default. A toolset entry carries only `type`, `configs`, and
        `cache_control`; the single-tool options `display_number` and
        `enable_zoom` are not among its fields. Zoom is controlled
        via `configs.zoom.enabled`.
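
        As a minimal sketch, an entry that turns zoom off and leaves every other member at its default might look like this. The variable name is hypothetical; the field names come from the description above.

        ```typescript
        // Hypothetical variable holding one tools[] entry.
        // There is no name, display_number, or enable_zoom field.
        const computerToolset = {
          type: "computer_toolset_20260801",
          configs: {
            zoom: { enabled: false }, // removes zoom from the served schema
          },
        };
        ```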

        - `type: "computer_toolset_20260801"`

        - `cache_control: optional CacheControlEphemeral or null`

          Create a cache control breakpoint at this content block.

        - `configs: optional ComputerToolsetConfigs or null`

          Sparse per-member overrides, keyed by member name. Omitting the field, `null`, and `{}` are equivalent; a member's defaults apply wherever its key is absent.

          - `type: optional ComputerTypeConfig or null`

            `type`'s config overrides.

            - `defer_loading: optional boolean or null`

              Defer loading for this member. Must resolve to the same value on every enabled member of the toolset.

            - `enabled: optional boolean or null`

              Whether this member is offered to the model. Default is per member, per the toolset's documentation. A member whose enabled resolves false is withheld from the served schema.

          - `cursor_position: optional ComputerCursorPositionConfig or null`

            `cursor_position`'s config overrides.

            - `defer_loading: optional boolean or null`

              Defer loading for this member. Must resolve to the same value on every enabled member of the toolset.

            - `enabled: optional boolean or null`

              Whether this member is offered to the model. Default is per member, per the toolset's documentation. A member whose enabled resolves false is withheld from the served schema.

          - `double_click: optional ComputerDoubleClickConfig or null`

            `double_click`'s config overrides.

            - `defer_loading: optional boolean or null`

              Defer loading for this member. Must resolve to the same value on every enabled member of the toolset.

            - `enabled: optional boolean or null`

              Whether this member is offered to the model. Default is per member, per the toolset's documentation. A member whose enabled resolves false is withheld from the served schema.

          - `hold_key: optional ComputerHoldKeyConfig or null`

            `hold_key`'s config overrides.

            - `defer_loading: optional boolean or null`

              Defer loading for this member. Must resolve to the same value on every enabled member of the toolset.

            - `enabled: optional boolean or null`

              Whether this member is offered to the model. Default is per member, per the toolset's documentation. A member whose enabled resolves false is withheld from the served schema.

          - `key: optional ComputerKeyConfig or null`

            `key`'s config overrides.

            - `defer_loading: optional boolean or null`

              Defer loading for this member. Must resolve to the same value on every enabled member of the toolset.

            - `enabled: optional boolean or null`

              Whether this member is offered to the model. Default is per member, per the toolset's documentation. A member whose enabled resolves false is withheld from the served schema.

          - `left_click: optional ComputerLeftClickConfig or null`

            `left_click`'s config overrides.

            - `defer_loading: optional boolean or null`

              Defer loading for this member. Must resolve to the same value on every enabled member of the toolset.

            - `enabled: optional boolean or null`

              Whether this member is offered to the model. Default is per member, per the toolset's documentation. A member whose enabled resolves false is withheld from the served schema.

          - `left_click_drag: optional ComputerLeftClickDragConfig or null`

            `left_click_drag`'s config overrides.

            - `defer_loading: optional boolean or null`

              Defer loading for this member. Must resolve to the same value on every enabled member of the toolset.

            - `enabled: optional boolean or null`

              Whether this member is offered to the model. Default is per member, per the toolset's documentation. A member whose enabled resolves false is withheld from the served schema.

          - `left_mouse_down: optional ComputerLeftMouseDownConfig or null`

            `left_mouse_down`'s config overrides.

            - `defer_loading: optional boolean or null`

              Defer loading for this member. Must resolve to the same value on every enabled member of the toolset.

            - `enabled: optional boolean or null`

              Whether this member is offered to the model. Default is per member, per the toolset's documentation. A member whose enabled resolves false is withheld from the served schema.

          - `left_mouse_up: optional ComputerLeftMouseUpConfig or null`

            `left_mouse_up`'s config overrides.

            - `defer_loading: optional boolean or null`

              Defer loading for this member. Must resolve to the same value on every enabled member of the toolset.

            - `enabled: optional boolean or null`

              Whether this member is offered to the model. Default is per member, per the toolset's documentation. A member whose enabled resolves false is withheld from the served schema.

          - `middle_click: optional ComputerMiddleClickConfig or null`

            `middle_click`'s config overrides.

            - `defer_loading: optional boolean or null`

              Defer loading for this member. Must resolve to the same value on every enabled member of the toolset.

            - `enabled: optional boolean or null`

              Whether this member is offered to the model. Default is per member, per the toolset's documentation. A member whose enabled resolves false is withheld from the served schema.

          - `mouse_move: optional ComputerMouseMoveConfig or null`

            `mouse_move`'s config overrides.

            - `defer_loading: optional boolean or null`

              Defer loading for this member. Must resolve to the same value on every enabled member of the toolset.

            - `enabled: optional boolean or null`

              Whether this member is offered to the model. Default is per member, per the toolset's documentation. A member whose enabled resolves false is withheld from the served schema.

          - `right_click: optional ComputerRightClickConfig or null`

            `right_click`'s config overrides.

            - `defer_loading: optional boolean or null`

              Defer loading for this member. Must resolve to the same value on every enabled member of the toolset.

            - `enabled: optional boolean or null`

              Whether this member is offered to the model. Default is per member, per the toolset's documentation. A member whose enabled resolves false is withheld from the served schema.

          - `screenshot: optional ComputerScreenshotConfig or null`

            `screenshot`'s config overrides.

            - `defer_loading: optional boolean or null`

              Defer loading for this member. Must resolve to the same value on every enabled member of the toolset.

            - `enabled: optional boolean or null`

              Whether this member is offered to the model. Default is per member, per the toolset's documentation. A member whose enabled resolves false is withheld from the served schema.

          - `scroll: optional ComputerScrollConfig or null`

            `scroll`'s config overrides.

            - `defer_loading: optional boolean or null`

              Defer loading for this member. Must resolve to the same value on every enabled member of the toolset.

            - `enabled: optional boolean or null`

              Whether this member is offered to the model. Default is per member, per the toolset's documentation. A member whose enabled resolves false is withheld from the served schema.

          - `triple_click: optional ComputerTripleClickConfig or null`

            `triple_click`'s config overrides.

            - `defer_loading: optional boolean or null`

              Defer loading for this member. Must resolve to the same value on every enabled member of the toolset.

            - `enabled: optional boolean or null`

              Whether this member is offered to the model. Default is per member, per the toolset's documentation. A member whose enabled resolves false is withheld from the served schema.

          - `wait: optional ComputerWaitConfig or null`

            `wait`'s config overrides.

            - `defer_loading: optional boolean or null`

              Defer loading for this member. Must resolve to the same value on every enabled member of the toolset.

            - `enabled: optional boolean or null`

              Whether this member is offered to the model. Default is per member, per the toolset's documentation. A member whose enabled resolves false is withheld from the served schema.

          - `zoom: optional ComputerZoomConfig or null`

            `zoom`'s config overrides.

            - `defer_loading: optional boolean or null`

              Defer loading for this member. Must resolve to the same value on every enabled member of the toolset.

            - `enabled: optional boolean or null`

              Whether this member is offered to the model. Default is per member, per the toolset's documentation. A member whose enabled resolves false is withheld from the served schema.
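
        The sparse-override rule for `configs` can be sketched as a lookup over the members listed above, each of which is enabled by default. The helper `enabledMembers` is hypothetical.

        ```typescript
        const MEMBERS = [
          "type", "cursor_position", "double_click", "hold_key", "key",
          "left_click", "left_click_drag", "left_mouse_down", "left_mouse_up",
          "middle_click", "mouse_move", "right_click", "screenshot", "scroll",
          "triple_click", "wait", "zoom",
        ] as const;

        type Member = (typeof MEMBERS)[number];
        type MemberConfig = { enabled?: boolean; defer_loading?: boolean };
        type Configs = Partial<Record<Member, MemberConfig>>;

        // Hypothetical helper: the members that stay in the served schema.
        function enabledMembers(configs?: Configs | null): Member[] {
          // Every member is enabled by default.
          return MEMBERS.filter((member) => configs?.[member]?.enabled ?? true);
        }

        // Every member except zoom and hold_key.
        const served = enabledMembers({
          zoom: { enabled: false },
          hold_key: { enabled: false },
        });
        ```

        Calling `enabledMembers()`, `enabledMembers(null)`, or `enabledMembers({})` returns the full list, mirroring the equivalence described for `configs`.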

      - `ToolTextEditor20250124 object`

        - `type: "text_editor_20250124"`

        - `name: "str_replace_editor"`

          Name of the tool.

          The model calls the tool by this name, which also appears in `tool_use` blocks.

        - `allowed_callers: optional array of "direct" or "code_execution_20250825" or "code_execution_20260120" or "code_execution_20260521"`

          - `"direct"`

          - `"code_execution_20250825"`

          - `"code_execution_20260120"`

          - `"code_execution_20260521"`

        - `cache_control: optional CacheControlEphemeral or null`

          Create a cache control breakpoint at this content block.

        - `defer_loading: optional boolean`

          If `true`, the tool is not included in the initial system prompt. It is loaded only when tool search returns it via a `tool_reference`.

        - `input_examples: optional array of map[unknown]`

        - `strict: optional boolean`

          When `true`, guarantees schema validation on tool names and inputs.

      - `ToolTextEditor20250429 object`

        - `type: "text_editor_20250429"`

        - `name: "str_replace_based_edit_tool"`

          Name of the tool.

          The model calls the tool by this name, which also appears in `tool_use` blocks.

        - `allowed_callers: optional array of "direct" or "code_execution_20250825" or "code_execution_20260120" or "code_execution_20260521"`

          - `"direct"`

          - `"code_execution_20250825"`

          - `"code_execution_20260120"`

          - `"code_execution_20260521"`

        - `cache_control: optional CacheControlEphemeral or null`

          Create a cache control breakpoint at this content block.

        - `defer_loading: optional boolean`

          If `true`, the tool is not included in the initial system prompt. It is loaded only when tool search returns it via a `tool_reference`.

        - `input_examples: optional array of map[unknown]`

        - `strict: optional boolean`

          When `true`, guarantees schema validation on tool names and inputs.

      - `ToolTextEditor20250728 object`

        - `type: "text_editor_20250728"`

        - `name: "str_replace_based_edit_tool"`

          Name of the tool.

          The model calls the tool by this name, which also appears in `tool_use` blocks.

        - `allowed_callers: optional array of "direct" or "code_execution_20250825" or "code_execution_20260120" or "code_execution_20260521"`

          - `"direct"`

          - `"code_execution_20250825"`

          - `"code_execution_20260120"`

          - `"code_execution_20260521"`

        - `cache_control: optional CacheControlEphemeral or null`

          Create a cache control breakpoint at this content block.

        - `defer_loading: optional boolean`

          If `true`, the tool is not included in the initial system prompt. It is loaded only when tool search returns it via a `tool_reference`.

        - `input_examples: optional array of map[unknown]`

        - `max_characters: optional number or null`

          Maximum number of characters to display when viewing a file. If not specified, the full file is displayed.

          minimum: 1

        - `strict: optional boolean`

          When `true`, guarantees schema validation on tool names and inputs.
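
        Each of the three text editor versions above pairs its `type` with a fixed `name`, and only `text_editor_20250728` lists `max_characters`. A minimal sketch that keeps the pairs in sync follows; the helper `textEditorTool` is hypothetical and the character limit is an illustrative value.

        ```typescript
        // type -> name pairs, as listed for each version.
        const EDITOR_NAMES = {
          text_editor_20250124: "str_replace_editor",
          text_editor_20250429: "str_replace_based_edit_tool",
          text_editor_20250728: "str_replace_based_edit_tool",
        } as const;

        type EditorType = keyof typeof EDITOR_NAMES;

        // Hypothetical helper: builds a tools[] entry with the matching name.
        function textEditorTool(type: EditorType) {
          return { type, name: EDITOR_NAMES[type] };
        }

        const editor = {
          ...textEditorTool("text_editor_20250728"),
          max_characters: 10000, // illustrative value; minimum is 1
        };
        ```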

      - `WebSearchTool20250305 object`

        - `type: "web_search_20250305"`

        - `name: "web_search"`

          Name of the tool.

          The model calls the tool by this name, which also appears in `tool_use` blocks.

        - `allowed_callers: optional array of "direct" or "code_execution_20250825" or "code_execution_20260120" or "code_execution_20260521"`

          - `"direct"`

          - `"code_execution_20250825"`

          - `"code_execution_20260120"`

          - `"code_execution_20260521"`

        - `allowed_domains: optional array of string or null`

          If provided, only these domains will be included in results. Cannot be used alongside `blocked_domains`.

        - `blocked_domains: optional array of string or null`

          If provided, these domains will never appear in results. Cannot be used alongside `allowed_domains`.

        - `cache_control: optional CacheControlEphemeral or null`

          Create a cache control breakpoint at this content block.

        - `defer_loading: optional boolean`

          If `true`, the tool is not included in the initial system prompt. It is loaded only when tool search returns it via a `tool_reference`.

        - `max_uses: optional number or null`

          Maximum number of times the tool can be used in the API request.

          minimum: 1

        - `strict: optional boolean`

          When `true`, guarantees schema validation on tool names and inputs.

        - `user_location: optional UserLocation or null`

          Parameters for the user's location. Used to provide more relevant search results.

          - `type: "approximate"`

          - `city: optional string or null`

            The city of the user.

            minLength: 1, maxLength: 255

          - `country: optional string or null`

            The two-letter [ISO country code](https://en.wikipedia.org/wiki/ISO_3166-1_alpha-2) of the user.

            minLength: 2, maxLength: 2

          - `region: optional string or null`

            The region of the user.

            minLength: 1, maxLength: 255

          - `timezone: optional string or null`

            The [IANA timezone](https://nodatime.org/TimeZones) of the user.

            minLength: 1, maxLength: 255
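
        Because `allowed_domains` and `blocked_domains` cannot be combined, a union type can reject that mistake at compile time. This is a minimal sketch covering a subset of the fields above; the type names are hypothetical (not SDK types), and the domain, usage limit, and location are illustrative values.

        ```typescript
        // Hypothetical type: at most one of the two domain lists may be set.
        type DomainFilter =
          | { allowed_domains?: string[]; blocked_domains?: never }
          | { allowed_domains?: never; blocked_domains?: string[] };

        // Hypothetical type covering a subset of the tool's fields.
        type WebSearchEntry = DomainFilter & {
          type: "web_search_20250305";
          name: "web_search";
          max_uses?: number;
          user_location?: {
            type: "approximate";
            city?: string;
            region?: string;
            country?: string; // two-letter ISO code
            timezone?: string; // IANA timezone name
          };
        };

        // Illustrative values throughout.
        const webSearch: WebSearchEntry = {
          type: "web_search_20250305",
          name: "web_search",
          max_uses: 5,
          allowed_domains: ["example.com"],
          user_location: {
            type: "approximate",
            city: "Toronto",
            region: "Ontario",
            country: "CA",
            timezone: "America/Toronto",
          },
        };
        ```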

      - `WebFetchTool20250910 object`

        - `type: "web_fetch_20250910"`

        - `name: "web_fetch"`

          Name of the tool.

          The model calls the tool by this name, which also appears in `tool_use` blocks.

        - `allowed_callers: optional array of "direct" or "code_execution_20250825" or "code_execution_20260120" or "code_execution_20260521"`

          - `"direct"`

          - `"code_execution_20250825"`

          - `"code_execution_20260120"`

          - `"code_execution_20260521"`

        - `allowed_domains: optional array of string or null`

          List of domains the tool is allowed to fetch from.

        - `blocked_domains: optional array of string or null`

          List of domains the tool is blocked from fetching from.

        - `cache_control: optional CacheControlEphemeral or null`

          Create a cache control breakpoint at this content block.

        - `citations: optional CitationsConfigParam or null`

          Citations configuration for fetched documents. Citations are disabled by default.

        - `defer_loading: optional boolean`

          If `true`, the tool is not included in the initial system prompt. It is loaded only when tool search returns it via a `tool_reference`.

        - `max_content_tokens: optional number or null`

          Maximum number of tokens of web page text content to include in the context. The limit is approximate and does not apply to binary content such as PDFs.

          minimum: 1

        - `max_uses: optional number or null`

          Maximum number of times the tool can be used in the API request.

          minimum: 1

        - `strict: optional boolean`

          When `true`, guarantees schema validation on tool names and inputs.

        - `url_sources: optional WebFetchURLSources or null`

          Which sources contribute to the set of URLs the tool may fetch. If omitted, every source contributes.
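
          As a minimal sketch, the following entry ignores URLs in user messages, accepts URLs from `web_search` results only among server tools, and accepts URLs from every client tool except one. The client tool name `read_inbox` is hypothetical, the numeric limits are illustrative, and both named tools are assumed to be declared elsewhere in `tools[]`.

          ```typescript
          const webFetch = {
            type: "web_fetch_20250910",
            name: "web_fetch",
            max_uses: 3, // illustrative value
            max_content_tokens: 20000, // illustrative value
            url_sources: {
              // URLs in user messages are not fetchable.
              user_input: { type: "none" },
              // Among server tools, only web_search results contribute.
              server_tool_results: {
                type: "only",
                tools: [{ type: "tool_reference", name: "web_search" }],
              },
              // read_inbox is a hypothetical client tool declared in tools[].
              client_tool_results: {
                type: "except",
                tools: [{ type: "tool_reference", name: "read_inbox" }],
              },
            },
          };
          ```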

          - `client_tool_results: optional WebFetchURLSourceAll or WebFetchURLSourceNone or WebFetchURLSourceOnly or WebFetchURLSourceExcept`

            Which client tools' results contribute fetchable URLs: `"all"`, `"none"`, or an `only` or `except` list of client tool names from `tools[]`.

            - `WebFetchURLSourceAll object`

              The `url_sources` variant under which a source contributes in
              full: every tool result from that source, or all user input.

              - `type: "all"`

            - `WebFetchURLSourceNone object`

              The `url_sources` variant under which a source contributes nothing:
              no tool result from that source, or no user input.

              - `type: "none"`

            - `WebFetchURLSourceOnly object`

              The tool filter variant under which only the named tools' results
              contribute.

              - `type: "only"`

              - `tools: array of WebFetchURLSourceToolReference`

                - `type: "tool_reference"`

                - `name: string`

            - `WebFetchURLSourceExcept object`

              The tool filter variant under which every result contributes
              except those from the named tools.

              - `type: "except"`

              - `tools: array of WebFetchURLSourceToolReference`

                - `type: "tool_reference"`

                - `name: string`

          - `server_tool_results: optional WebFetchURLSourceAll or WebFetchURLSourceNone or WebFetchURLSourceOnly or WebFetchURLSourceExcept`

            Which server tools' results contribute fetchable URLs: `"all"`, `"none"`, or an `"only"` or `"except"` list of server tool names from `tools[]`. Only `web_search` and `web_fetch` results ever contribute.

            - `WebFetchURLSourceAll object`

              The `url_sources` variant under which a source contributes in
              full: every tool result from that source, or all user input.

            - `WebFetchURLSourceNone object`

              The `url_sources` variant under which a source contributes nothing:
              no tool result from that source, or no user input.

            - `WebFetchURLSourceOnly object`

              The tool filter variant under which only the named tools' results
              contribute.

            - `WebFetchURLSourceExcept object`

              The tool filter variant under which every result contributes
              except those from the named tools.

          - `user_input: optional WebFetchURLSourceAll or WebFetchURLSourceNone`

            Whether URLs in user messages are fetchable: `"all"` or `"none"`.

            - `WebFetchURLSourceAll object`

              The `url_sources` variant under which a source contributes in
              full: every tool result from that source, or all user input.

            - `WebFetchURLSourceNone object`

              The `url_sources` variant under which a source contributes nothing:
              no tool result from that source, or no user input.

      - `WebSearchTool20260209 object`

        - `type: "web_search_20260209"`

        - `name: "web_search"`

          Name of the tool.

          This is how the tool will be called by the model and in `tool_use` blocks.

        - `allowed_callers: optional array of "direct" or "code_execution_20250825" or "code_execution_20260120" or "code_execution_20260521"`

          - `"direct"`

          - `"code_execution_20250825"`

          - `"code_execution_20260120"`

          - `"code_execution_20260521"`

        - `allowed_domains: optional array of string or null`

          If provided, only these domains will be included in results. Cannot be used alongside `blocked_domains`.

        - `blocked_domains: optional array of string or null`

          If provided, these domains will never appear in results. Cannot be used alongside `allowed_domains`.

        - `cache_control: optional CacheControlEphemeral or null`

          Create a cache control breakpoint at this content block.

        - `defer_loading: optional boolean`

          If `true`, the tool is not included in the initial system prompt. It is loaded only when tool search returns it via a `tool_reference`.

        - `max_uses: optional number or null`

          Maximum number of times the tool can be used in the API request.

          minimum: 1

        - `strict: optional boolean`

          When `true`, guarantees schema validation on tool names and inputs.

        - `user_location: optional UserLocation or null`

          Parameters for the user's location. Used to provide more relevant search results.

      - `WebFetchTool20260209 object`

        - `type: "web_fetch_20260209"`

        - `name: "web_fetch"`

          Name of the tool.

          This is how the tool will be called by the model and in `tool_use` blocks.

        - `allowed_callers: optional array of "direct" or "code_execution_20250825" or "code_execution_20260120" or "code_execution_20260521"`

          - `"direct"`

          - `"code_execution_20250825"`

          - `"code_execution_20260120"`

          - `"code_execution_20260521"`

        - `allowed_domains: optional array of string or null`

          List of domains the tool is allowed to fetch from.

        - `blocked_domains: optional array of string or null`

          List of domains the tool is blocked from fetching from.

        - `cache_control: optional CacheControlEphemeral or null`

          Create a cache control breakpoint at this content block.

        - `citations: optional CitationsConfigParam or null`

          Citations configuration for fetched documents. Citations are disabled by default.

        - `defer_loading: optional boolean`

          If `true`, the tool is not included in the initial system prompt. It is loaded only when tool search returns it via a `tool_reference`.

        - `max_content_tokens: optional number or null`

          Maximum number of tokens of web page text content to include in the context. The limit is approximate and does not apply to binary content such as PDFs.

          minimum: 1

        - `max_uses: optional number or null`

          Maximum number of times the tool can be used in the API request.

          minimum: 1

        - `strict: optional boolean`

          When `true`, guarantees schema validation on tool names and inputs.

        - `url_sources: optional WebFetchURLSources or null`

          Which sources contribute to the set of URLs the tool may fetch. If omitted, every source contributes.

      - `WebFetchTool20260309 object`

        Web fetch tool with a `use_cache` parameter for bypassing cached content.

        - `type: "web_fetch_20260309"`

        - `name: "web_fetch"`

          Name of the tool.

          This is how the tool will be called by the model and in `tool_use` blocks.

        - `allowed_callers: optional array of "direct" or "code_execution_20250825" or "code_execution_20260120" or "code_execution_20260521"`

          - `"direct"`

          - `"code_execution_20250825"`

          - `"code_execution_20260120"`

          - `"code_execution_20260521"`

        - `allowed_domains: optional array of string or null`

          List of domains the tool is allowed to fetch from.

        - `blocked_domains: optional array of string or null`

          List of domains the tool is blocked from fetching from.

        - `cache_control: optional CacheControlEphemeral or null`

          Create a cache control breakpoint at this content block.

        - `citations: optional CitationsConfigParam or null`

          Citations configuration for fetched documents. Citations are disabled by default.

        - `defer_loading: optional boolean`

          If `true`, the tool is not included in the initial system prompt. It is loaded only when tool search returns it via a `tool_reference`.

        - `max_content_tokens: optional number or null`

          Maximum number of tokens of web page text content to include in the context. The limit is approximate and does not apply to binary content such as PDFs.

          minimum: 1

        - `max_uses: optional number or null`

          Maximum number of times the tool can be used in the API request.

          minimum: 1

        - `strict: optional boolean`

          When `true`, guarantees schema validation on tool names and inputs.

        - `url_sources: optional WebFetchURLSources or null`

          Which sources contribute to the set of URLs the tool may fetch. If omitted, every source contributes.

        - `use_cache: optional boolean`

          Whether to use cached content. Set to `false` to bypass the cache and fetch fresh content. Do this only when the user explicitly requests fresh content or when fetching rapidly changing sources.

      - `WebSearchTool20260318 object`

        - `type: "web_search_20260318"`

        - `name: "web_search"`

          Name of the tool.

          This is how the tool will be called by the model and in `tool_use` blocks.

        - `allowed_callers: optional array of "direct" or "code_execution_20250825" or "code_execution_20260120" or "code_execution_20260521"`

          - `"direct"`

          - `"code_execution_20250825"`

          - `"code_execution_20260120"`

          - `"code_execution_20260521"`

        - `allowed_domains: optional array of string or null`

          If provided, only these domains will be included in results. Cannot be used alongside `blocked_domains`.

        - `blocked_domains: optional array of string or null`

          If provided, these domains will never appear in results. Cannot be used alongside `allowed_domains`.

        - `cache_control: optional CacheControlEphemeral or null`

          Create a cache control breakpoint at this content block.

        - `defer_loading: optional boolean`

          If `true`, the tool is not included in the initial system prompt. It is loaded only when tool search returns it via a `tool_reference`.

        - `max_uses: optional number or null`

          Maximum number of times the tool can be used in the API request.

          minimum: 1

        - `response_inclusion: optional "full" or "excluded"`

          How this tool's result blocks appear in the API response when the result was consumed by a completed `code_execution` call in the same turn. `"full"` (the default) returns the complete content. `"excluded"` drops the nested `server_tool_use` and result block pair entirely. Results from direct calls, or from `code_execution` calls that paused before completing, are always returned in full so they can be sent back on the next turn.

          - `"full"`

          - `"excluded"`

        - `strict: optional boolean`

          When `true`, guarantees schema validation on tool names and inputs.

        - `user_location: optional UserLocation or null`

          Parameters for the user's location. Used to provide more relevant search results.

      - `WebFetchTool20260318 object`

        - `type: "web_fetch_20260318"`

        - `name: "web_fetch"`

          Name of the tool.

          This is how the tool will be called by the model and in `tool_use` blocks.

        - `allowed_callers: optional array of "direct" or "code_execution_20250825" or "code_execution_20260120" or "code_execution_20260521"`

          - `"direct"`

          - `"code_execution_20250825"`

          - `"code_execution_20260120"`

          - `"code_execution_20260521"`

        - `allowed_domains: optional array of string or null`

          List of domains the tool is allowed to fetch from.

        - `blocked_domains: optional array of string or null`

          List of domains the tool is blocked from fetching from.

        - `cache_control: optional CacheControlEphemeral or null`

          Create a cache control breakpoint at this content block.

        - `citations: optional CitationsConfigParam or null`

          Citations configuration for fetched documents. Citations are disabled by default.

        - `defer_loading: optional boolean`

          If `true`, the tool is not included in the initial system prompt. It is loaded only when tool search returns it via a `tool_reference`.

        - `max_content_tokens: optional number or null`

          Maximum number of tokens of web page text content to include in the context. The limit is approximate and does not apply to binary content such as PDFs.

          minimum: 1

        - `max_uses: optional number or null`

          Maximum number of times the tool can be used in the API request.

          minimum: 1

        - `response_inclusion: optional "full" or "excluded"`

          How this tool's result blocks appear in the API response when the result was consumed by a completed `code_execution` call in the same turn. `"full"` (the default) returns the complete content. `"excluded"` drops the nested `server_tool_use` and result block pair entirely. Results from direct calls, or from `code_execution` calls that paused before completing, are always returned in full so they can be sent back on the next turn.

          - `"full"`

          - `"excluded"`

        - `strict: optional boolean`

          When `true`, guarantees schema validation on tool names and inputs.

        - `url_sources: optional WebFetchURLSources or null`

          Which sources contribute to the set of URLs the tool may fetch. If omitted, every source contributes.

        - `use_cache: optional boolean`

          Whether to use cached content. Set to `false` to bypass the cache and fetch fresh content. Do this only when the user explicitly requests fresh content or when fetching rapidly changing sources.

      - `ToolSearchToolBM25_20251119 object`

        - `type: "tool_search_tool_bm25_20251119" or "tool_search_tool_bm25"`

          - `"tool_search_tool_bm25_20251119"`

          - `"tool_search_tool_bm25"`

        - `name: "tool_search_tool_bm25"`

          Name of the tool.

          This is how the tool will be called by the model and in `tool_use` blocks.

        - `allowed_callers: optional array of "direct" or "code_execution_20250825" or "code_execution_20260120" or "code_execution_20260521"`

          - `"direct"`

          - `"code_execution_20250825"`

          - `"code_execution_20260120"`

          - `"code_execution_20260521"`

        - `cache_control: optional CacheControlEphemeral or null`

          Create a cache control breakpoint at this content block.

        - `defer_loading: optional boolean`

          If `true`, the tool is not included in the initial system prompt. It is loaded only when tool search returns it via a `tool_reference`.

        - `strict: optional boolean`

          When `true`, guarantees schema validation on tool names and inputs.

      - `ToolSearchToolRegex20251119 object`

        - `type: "tool_search_tool_regex_20251119" or "tool_search_tool_regex"`

          - `"tool_search_tool_regex_20251119"`

          - `"tool_search_tool_regex"`

        - `name: "tool_search_tool_regex"`

          Name of the tool.

          This is how the tool will be called by the model and in `tool_use` blocks.

        - `allowed_callers: optional array of "direct" or "code_execution_20250825" or "code_execution_20260120" or "code_execution_20260521"`

          - `"direct"`

          - `"code_execution_20250825"`

          - `"code_execution_20260120"`

          - `"code_execution_20260521"`

        - `cache_control: optional CacheControlEphemeral or null`

          Create a cache control breakpoint at this content block.

        - `defer_loading: optional boolean`

          If `true`, the tool is not included in the initial system prompt. It is loaded only when tool search returns it via a `tool_reference`.

        - `strict: optional boolean`

          When `true`, guarantees schema validation on tool names and inputs.

      - `WaitTool20261101 object`

        The tool that the model calls when it has nothing to do until a running
        tool call has a result.

        Declare it from the first request of a conversation, so that `tools` does not
        change midway. A request must declare it once `messages` holds a `tool_result`
        whose `status` is `running`, or a later result for the same call.

        The API does not wait. After a `wait` call, send your next request when a
        result is ready, when the `timeout_seconds` in the `wait` call's input (if any)
        has passed, or when your `max_wait_seconds` has passed. In that request, answer
        the `wait` call with a `tool_result` of its own, and send each ready result as a
        `tool_result` with the `tool_use_id` of the call that it belongs to.

        - `type: "wait_20261101"`

        - `name: "wait"`

          Name of the tool.

          This is how the tool will be called by the model and in `tool_use` blocks.

        - `cache_control: optional CacheControlEphemeral or null`

          Create a cache control breakpoint at this content block.

        - `max_wait_seconds: optional number`

          Maximum duration of a single wait, in seconds. The model is told this limit. The API does not enforce it, so your code must end the wait.

          minimum: 1, maximum: 86400
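
The web search and web fetch parameters above can be combined in one batch request. This minimal sketch lets `web_fetch` open only URLs that came back from `web_search`, by turning off the other two `url_sources`. The `custom_id`, prompt, domain, and numeric limits are placeholder values chosen for illustration.

```bash
# Build a batch body with one request that declares a search tool and a fetch tool.
# Placeholders: custom_id, prompt text, example.com, and all numeric limits.
body=$(cat <<'EOF'
{
  "requests": [
    {
      "custom_id": "research-1",
      "params": {
        "model": "claude-opus-5-5",
        "max_tokens": 1024,
        "messages": [
          {"role": "user", "content": "Summarize recent posts on example.com"}
        ],
        "tools": [
          {
            "type": "web_search_20260318",
            "name": "web_search",
            "allowed_domains": ["example.com"],
            "max_uses": 3
          },
          {
            "type": "web_fetch_20260318",
            "name": "web_fetch",
            "max_uses": 5,
            "max_content_tokens": 20000,
            "url_sources": {
              "user_input": {"type": "none"},
              "client_tool_results": {"type": "none"},
              "server_tool_results": {
                "type": "only",
                "tools": [{"type": "tool_reference", "name": "web_search"}]
              }
            }
          }
        ]
      }
    }
  ]
}
EOF
)

# Print the body; it can be passed to curl with -d "$body".
printf '%s\n' "$body"
```

The search tool sets `allowed_domains` and leaves out `blocked_domains`, because the two cannot be used together on that tool.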
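
`defer_loading` works together with a tool search tool. The sketch below shows one possible `tools` array: the search tool loads normally, and `web_fetch` stays out of the initial system prompt until tool search returns it. Pairing these two particular tools is an assumption made for illustration.

```bash
# A tools array for params.tools. Assumption: this tool pairing is illustrative only.
# The search tool omits defer_loading, so it is available from the start.
# web_fetch is deferred and loads only when tool search returns a tool_reference to it.
tools=$(cat <<'EOF'
[
  {
    "type": "tool_search_tool_regex_20251119",
    "name": "tool_search_tool_regex"
  },
  {
    "type": "web_fetch_20260318",
    "name": "web_fetch",
    "defer_loading": true
  }
]
EOF
)

printf '%s\n' "$tools"
```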
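
Because the API does not enforce the wait limit, the client has to end each `wait` itself. A minimal sketch of that logic follows, assuming whole-second limits and a result that arrives as a file. The helper functions, the `toolu_*_example` IDs, and the text sent back for the `wait` call are hypothetical.

```bash
# Hypothetical helper: print the shorter of the two limits, in whole seconds.
# $1 = your max_wait_seconds, $2 = timeout_seconds from the wait call (may be empty).
wait_limit() {
  if [ -n "${2:-}" ] && [ "$2" -lt "$1" ]; then echo "$2"; else echo "$1"; fi
}

# Hypothetical helper: poll until file $1 exists or about $2 seconds pass.
# Succeeds only if the file exists.
wait_for_result() {
  elapsed=0
  while [ ! -e "$1" ] && [ "$elapsed" -lt "$2" ]; do
    sleep 1
    elapsed=$((elapsed + 1))
  done
  [ -e "$1" ]
}

# Hypothetical helper: print one tool_result block. It does not JSON-escape $2.
tool_result() {
  printf '{"type":"tool_result","tool_use_id":"%s","content":"%s"}' "$1" "$2"
}

# Simulate a tool call that has already finished.
result_file=$(mktemp)
printf 'build finished' > "$result_file"

limit=$(wait_limit 600 30)
if wait_for_result "$result_file" "$limit"; then
  # Answer the wait call, then attach the ready result under its own tool_use_id.
  content="[$(tool_result toolu_wait_example 'result ready'),$(tool_result toolu_job_example "$(cat "$result_file")")]"
else
  # Nothing is ready yet, but the wait call still needs its own tool_result.
  content="[$(tool_result toolu_wait_example 'timed out')]"
fi
rm -f "$result_file"

printf '%s\n' "$content"
```

The printed array would go in the `content` of the user message in the next request.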

## Returns

- `MessageBatch object`

  - `type: "message_batch"`

    Object type.

    For Message Batches, this is always `"message_batch"`.

    default: message_batch

  - `id: string`

    Unique object identifier.

    The format and length of IDs may change over time.

  - `archived_at: string or null`

    RFC 3339 datetime string representing the time at which the Message Batch was archived and its results became unavailable.

    format: date-time

  - `cancel_initiated_at: string or null`

    RFC 3339 datetime string representing the time at which cancellation was initiated for the Message Batch. Specified only if cancellation was initiated.

    format: date-time

  - `created_at: string`

    RFC 3339 datetime string representing the time at which the Message Batch was created.

    format: date-time

  - `ended_at: string or null`

    RFC 3339 datetime string representing the time at which processing for the Message Batch ended. Specified only once processing ends.

    Processing ends when every request in a Message Batch has succeeded, errored, been canceled, or expired.

    format: date-time

  - `expires_at: string`

    RFC 3339 datetime string representing the time at which the Message Batch will expire and end processing, which is 24 hours after creation.

    format: date-time

  - `processing_status: "in_progress" or "canceling" or "ended"`

    Processing status of the Message Batch.

    - `"in_progress"`

    - `"canceling"`

    - `"ended"`

  - `request_counts: MessageBatchRequestCounts`

    Tallies requests within the Message Batch, categorized by their status.

    Requests start as `processing` and move to one of the other statuses only once processing of the entire batch ends. The sum of all values always matches the total number of requests in the batch.

    - `canceled: number`

      Number of requests in the Message Batch that have been canceled.

      This is zero until processing of the entire Message Batch has ended.

      default: 0

    - `errored: number`

      Number of requests in the Message Batch that encountered an error.

      This is zero until processing of the entire Message Batch has ended.

      default: 0

    - `expired: number`

      Number of requests in the Message Batch that have expired.

      This is zero until processing of the entire Message Batch has ended.

      default: 0

    - `processing: number`

      Number of requests in the Message Batch that are processing.

      default: 0

    - `succeeded: number`

      Number of requests in the Message Batch that have completed successfully.

      This is zero until processing of the entire Message Batch has ended.

      default: 0

  - `results_url: string or null`

    URL to a `.jsonl` file containing the results of the Message Batch requests. Specified only once processing ends.

    Results in the file are not guaranteed to be in the same order as requests. Use the `custom_id` field to match results to requests.
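
Since results can arrive out of order, look each one up by `custom_id` rather than by position. This sketch restores request order. It assumes compact JSON with one object per line; the sample lines, including the trimmed `result` field, and the `result_for` helper are hypothetical.

```bash
# Hypothetical, trimmed results file, deliberately out of request order.
results='{"custom_id":"my-custom-id-2","result":{"type":"errored"}}
{"custom_id":"my-custom-id-1","result":{"type":"succeeded"}}'

# Hypothetical helper: print the line whose custom_id equals $1.
# The closing quote in the pattern keeps "id-1" from matching "id-10".
result_for() {
  printf '%s\n' "$results" | grep -F "\"custom_id\":\"$1\""
}

# Walk the IDs in the order the requests were submitted.
ordered=$(for id in my-custom-id-1 my-custom-id-2; do result_for "$id"; done)
printf '%s\n' "$ordered"
```

Text matching keeps the sketch dependency-free; a JSON parser is more robust for real result files.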

## Errors

Any method can also return the general [HTTP errors](https://platform.claude.com/docs/en/api/errors?sdk=http).

Each code below is the value of `error.details.error_code` in the response body.

- `claude_code_key_creator_not_member` (HTTP status 400)

  The API key belongs to the Claude Code workspace, and the user who created it is no longer a member of the organization or of that workspace.

- `cmek_key_disabled` (HTTP status 400)

  The workspace's customer-managed encryption key is disabled or revoked. Re-enable the key, then retry.

- `organization_on_hold` (HTTP status 400)

  Anthropic has disabled the organization for trust and safety reasons. An organization disabled for any other reason, such as billing, does not get this code. `appeal_url`, when present, is where the organization can appeal.

- `workspace_human_review_disabled` (HTTP status 400)

  The request's Workspace has Human Review turned off, and this operation is not available there. Use a Workspace with Human Review on.

- `linked_billing_required` (HTTP status 403)

  The organization can only send requests that are billed to a customer through Linked billing. This request doesn't bill a user profile, or it bills one that's linked to the organization itself. Set `billing_policy.bill_to` to `"user_profile"` and name the customer's user profile in the `anthropic-user-profile-id` header.

- `enforced_spend_limit_reached` (HTTP status 429)

  The organization has crossed the monthly API usage threshold of its API tier.
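
Several of these codes share an HTTP status, so a client may want to branch on `error_code` instead. The sketch below assumes a trimmed response body. The `suggest_action` helper is hypothetical, and its messages for `claude_code_key_creator_not_member` and `enforced_spend_limit_reached` are suggestions rather than documented remedies.

```bash
# Hypothetical, trimmed error body; a real response carries more fields.
error_body='{"error":{"details":{"error_code":"cmek_key_disabled"}}}'

# Hypothetical helper: map an error_code to a short next step.
suggest_action() {
  case "$1" in
    # Assumption: suggested remedy, not stated in the error description.
    claude_code_key_creator_not_member) echo "Use a key created by a current member." ;;
    cmek_key_disabled)                  echo "Re-enable the key, then retry." ;;
    organization_on_hold)               echo "Appeal at appeal_url, when present." ;;
    workspace_human_review_disabled)    echo "Use a Workspace with Human Review on." ;;
    linked_billing_required)            echo "Bill the customer user profile." ;;
    # Assumption: a monthly threshold is unlikely to clear on an immediate retry.
    enforced_spend_limit_reached)       echo "Stop retrying and review usage." ;;
    *)                                  echo "Handle as a general HTTP error." ;;
  esac
}

# Extract the error_code string; prints nothing if the field is absent.
code=$(printf '%s\n' "$error_body" | sed -n 's/.*"error_code": *"\([^"]*\)".*/\1/p')
suggest_action "$code"
```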

## Example

```bash
curl https://api.anthropic.com/v1/messages/batches \
    -H 'Content-Type: application/json' \
    -H 'anthropic-version: 2026-10-21' \
    -H "Authorization: Bearer $ANTHROPIC_API_KEY" \
    -d '{
          "requests": [
            {
              "custom_id": "my-custom-id-1",
              "params": {
                "max_tokens": 1024,
                "messages": [
                  {
                    "content": "Hello, world",
                    "role": "user"
                  }
                ],
                "model": "claude-opus-5-5"
              }
            }
          ]
        }'
```

### Response (200)

```json
{
  "id": "msgbatch_013Zva2CMHLNnXjNJJKqJ2EF",
  "archived_at": "2024-08-20T18:37:24.100435Z",
  "cancel_initiated_at": "2024-08-20T18:37:24.100435Z",
  "created_at": "2024-08-20T18:37:24.100435Z",
  "ended_at": "2024-08-20T18:37:24.100435Z",
  "expires_at": "2024-08-20T18:37:24.100435Z",
  "processing_status": "in_progress",
  "request_counts": {
    "canceled": 10,
    "errored": 30,
    "expired": 10,
    "processing": 100,
    "succeeded": 50
  },
  "results_url": "https://api.anthropic.com/v1/messages/batches/msgbatch_013Zva2CMHLNnXjNJJKqJ2EF/results",
  "type": "message_batch"
}
```
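
`results_url` is specified only once processing ends, so check `processing_status` before trying to download results. A minimal sketch, using a trimmed `MessageBatch` object; the `string_field` and `next_step` helpers are hypothetical.

```bash
# Trimmed MessageBatch object for a batch that is still processing.
response='{"id":"msgbatch_013Zva2CMHLNnXjNJJKqJ2EF","processing_status":"in_progress","results_url":null}'

# Hypothetical helper: print string field $1 from JSON text $2.
# Prints nothing when the field is null or missing.
string_field() {
  printf '%s\n' "$2" | sed -n "s/.*\"$1\": *\"\([^\"]*\)\".*/\1/p"
}

# Hypothetical helper: decide what to do with the batch object in $1.
next_step() {
  batch_status=$(string_field processing_status "$1")
  url=$(string_field results_url "$1")
  if [ "$batch_status" = "ended" ] && [ -n "$url" ]; then
    echo "download $url"
  else
    echo "check $(string_field id "$1") again later"
  fi
}

next_step "$response"
```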

## Example (Claude Platform on AWS)

```bash
curl "https://aws-external-anthropic.$AWS_REGION.api.aws/v1/messages/batches" \
    -H 'Content-Type: application/json' \
    -H 'anthropic-version: 2026-10-21' \
    --aws-sigv4 "aws:amz:$AWS_REGION:aws-external-anthropic" \
    --user "$AWS_ACCESS_KEY_ID:$AWS_SECRET_ACCESS_KEY" \
    -H "x-amz-security-token: $AWS_SESSION_TOKEN" \
    -H "anthropic-workspace-id: $ANTHROPIC_AWS_WORKSPACE_ID" \
    -d '{
          "requests": [
            {
              "custom_id": "my-custom-id-1",
              "params": {
                "max_tokens": 1024,
                "messages": [
                  {
                    "content": "Hello, world",
                    "role": "user"
                  }
                ],
                "model": "claude-opus-5-5"
              }
            }
          ]
        }'
```

## Example (Google Cloud, Anthropic managed)

```bash
curl "https://claude.googleapis.com/v1/projects/$ANTHROPIC_GOOGLE_CLOUD_PROJECT/locations/global/workspaces/$ANTHROPIC_GOOGLE_CLOUD_WORKSPACE_ID/invoke/v1/messages/batches" \
    -H 'Content-Type: application/json' \
    -H 'anthropic-version: 2026-10-21' \
    -H "Authorization: Bearer $(gcloud auth application-default print-access-token)" \
    -d '{
          "requests": [
            {
              "custom_id": "my-custom-id-1",
              "params": {
                "max_tokens": 1024,
                "messages": [
                  {
                    "content": "Hello, world",
                    "role": "user"
                  }
                ],
                "model": "claude-opus-5-5"
              }
            }
          ]
        }'
```