---
title: Delete a Message Batch
url: https://platform.claude.com/docs/en/api/messages/batches/delete
---

# Delete a Message Batch

**DELETE** `/v1/messages/batches/{message_batch_id}`

Delete a Message Batch.

A Message Batch can be deleted only after it has finished processing. To delete an in-progress batch, you must first cancel it.

Learn more about the Message Batches API in our [user guide](https://platform.claude.com/docs/en/build-with-claude/batch-processing?sdk=http).
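
The cancel-then-delete sequence can be sketched as below. This is a minimal sketch, assuming details that this page does not define: a `POST .../{message_batch_id}/cancel` endpoint, a `GET .../{message_batch_id}` endpoint, and a `processing_status` field that reads `"ended"` once processing has finished. The function names, the `POLL_SECONDS` variable, and the 60-attempt limit are hypothetical.

```bash
# Hypothetical helper: batch_api METHOD PATH_SUFFIX
batch_api() {
  curl -sS --fail -X "$1" \
      "https://api.anthropic.com/v1/messages/batches/$2" \
      -H 'anthropic-version: 2026-10-21' \
      -H "Authorization: Bearer $ANTHROPIC_API_KEY"
}

# Assumption: retrieving a batch returns processing_status "ended" when done.
batch_has_ended() {
  batch_api GET "$1" | grep -E '"processing_status" *: *"ended"' > /dev/null
}

# Hypothetical helper: cancel the batch if needed, wait for it to end, delete it.
cancel_and_delete_batch() {
  local attempts=0
  if ! batch_has_ended "$1"; then
    # Assumption: the cancel endpoint is POST {message_batch_id}/cancel.
    batch_api POST "$1/cancel" > /dev/null || return 1
    until batch_has_ended "$1"; do
      attempts=$((attempts + 1))
      if [ "$attempts" -ge 60 ]; then
        return 1  # Give up rather than poll forever.
      fi
      sleep "${POLL_SECONDS:-5}"
    done
  fi
  batch_api DELETE "$1"
}
```

Call it as `cancel_and_delete_batch "$MESSAGE_BATCH_ID"`. The sketch polls after canceling because it assumes cancellation may not take effect immediately, and a batch that is still processing cannot be deleted.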

## Path parameters

- `message_batch_id: string`

  ID of the Message Batch to delete.

## Headers

- `"anthropic-version": optional string`

  The version of the Claude API you want to use.

  Read more in our [versioning and version history](https://platform.claude.com/docs/en/api/versioning?sdk=http) documentation.

- `"anthropic-workspace-id": optional string`

  Selects the Workspace for this request. The value is a Workspace ID (for example, `wrkspc_011CZkZaBF1tNoB5wlCeusgy`).

  Needed only for credentials that can act on more than one Workspace. A credential that belongs to a specific Workspace may omit the header; if the header is sent, its value must match that Workspace.
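
A script that runs with both kinds of credential can send the Workspace header only when an ID is configured. This is a minimal sketch; the `delete_batch` function is a hypothetical name.

```bash
# Hypothetical helper: delete_batch MESSAGE_BATCH_ID
delete_batch() {
  local batch_id="$1"
  # Reuse the positional parameters as the curl argument list.
  set -- -X DELETE \
      -H 'anthropic-version: 2026-10-21' \
      -H "Authorization: Bearer $ANTHROPIC_API_KEY"
  # Skip the header if ANTHROPIC_WORKSPACE_ID is unset or empty.
  if [ -n "${ANTHROPIC_WORKSPACE_ID:-}" ]; then
    set -- "$@" -H "anthropic-workspace-id: $ANTHROPIC_WORKSPACE_ID"
  fi
  curl "https://api.anthropic.com/v1/messages/batches/$batch_id" "$@"
}
```

Leave `ANTHROPIC_WORKSPACE_ID` unset for a credential that belongs to a single Workspace, so the request cannot carry a mismatched ID.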

## Returns

- `DeletedMessageBatch object`

  - `type: "message_batch_deleted"`

    Deleted object type.

    For Message Batches, this is always `"message_batch_deleted"`.

    default: `message_batch_deleted`

  - `message_batch_id: string`

    ID of the Message Batch.

  - `id: string`

    **Deprecated**: Use `message_batch_id` instead; `id` always has the same value.

    ID of the Message Batch.
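
To confirm a deletion, a client can check `type` and then read `message_batch_id` rather than the deprecated `id`. This is a minimal sketch, assuming the response is a flat JSON object with unescaped string values; both function names are hypothetical, and the `sed` extraction is a simple stand-in for a real JSON parser.

```bash
# Hypothetical helper: print the string value of field $1 from JSON on stdin.
# Assumption: flat object, string values without escaped quotes.
json_string_field() {
  sed -n "s/.*\"$1\" *: *\"\([^\"]*\)\".*/\1/p"
}

# Hypothetical helper: print the deleted batch ID, or fail on any other body.
deleted_batch_id() {
  local body
  body=$(cat)
  if [ "$(printf '%s\n' "$body" | json_string_field type)" != "message_batch_deleted" ]; then
    return 1
  fi
  # Read message_batch_id, since id is deprecated.
  printf '%s\n' "$body" | json_string_field message_batch_id
}
```

Pipe the response body into `deleted_batch_id`. Where `jq` is available, `jq -r '.message_batch_id'` extracts the ID more robustly.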

## Errors

Each code below is the value of `error.details.error_code` in the response body. In addition to these codes, any method can return the general [HTTP errors](https://platform.claude.com/docs/en/api/errors?sdk=http).

- `claude_code_key_creator_not_member` (HTTP status 400)

  The API key belongs to the Claude Code workspace, and the user who created it is no longer a member of the organization or of that workspace.

- `organization_on_hold` (HTTP status 400)

  Anthropic has disabled the organization for trust and safety reasons. An organization disabled for any other reason, such as billing, does not get this code. `appeal_url`, when present, is where the organization can appeal.
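
Both codes share HTTP status 400, so a client has to inspect `error_code` to tell them apart. The following is a minimal sketch, assuming `error_code` and `appeal_url` each appear at most once in the body as unescaped strings (this page does not state where `appeal_url` is nested). The function name and messages are hypothetical.

```bash
# Hypothetical helper: read an error body on stdin and print a short explanation.
explain_delete_error() {
  local body code appeal_url
  body=$(cat)
  # Assumption: each key appears at most once, so a plain text match is enough.
  code=$(printf '%s\n' "$body" | sed -n 's/.*"error_code" *: *"\([^"]*\)".*/\1/p')
  case "$code" in
    claude_code_key_creator_not_member)
      echo "The key creator is no longer a member of the organization or workspace."
      ;;
    organization_on_hold)
      # appeal_url is optional, so print it only when present.
      appeal_url=$(printf '%s\n' "$body" | sed -n 's/.*"appeal_url" *: *"\([^"]*\)".*/\1/p')
      echo "The organization is on hold.${appeal_url:+ Appeal at: $appeal_url}"
      ;;
    *)
      echo "Unrecognized error; see the general HTTP errors."
      ;;
  esac
}
```

The default branch covers general HTTP errors that carry neither code.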

## Example

```bash
curl "https://api.anthropic.com/v1/messages/batches/$MESSAGE_BATCH_ID" \
    -X DELETE \
    -H 'anthropic-version: 2026-10-21' \
    -H "Authorization: Bearer $ANTHROPIC_API_KEY"
```

### Response (200)

```json
{
  "id": "msgbatch_013Zva2CMHLNnXjNJJKqJ2EF",
  "message_batch_id": "msgbatch_013Zva2CMHLNnXjNJJKqJ2EF",
  "type": "message_batch_deleted"
}
```

## Example (Claude Platform on AWS)

```bash
curl "https://aws-external-anthropic.$AWS_REGION.api.aws/v1/messages/batches/$MESSAGE_BATCH_ID" \
    -X DELETE \
    -H 'anthropic-version: 2026-10-21' \
    --aws-sigv4 "aws:amz:$AWS_REGION:aws-external-anthropic" \
    --user "$AWS_ACCESS_KEY_ID:$AWS_SECRET_ACCESS_KEY" \
    -H "x-amz-security-token: $AWS_SESSION_TOKEN" \
    -H "anthropic-workspace-id: $ANTHROPIC_AWS_WORKSPACE_ID"
```

## Example (Google Cloud, Anthropic managed)

```bash
curl "https://claude.googleapis.com/v1/projects/$ANTHROPIC_GOOGLE_CLOUD_PROJECT/locations/global/workspaces/$ANTHROPIC_GOOGLE_CLOUD_WORKSPACE_ID/invoke/v1/messages/batches/$MESSAGE_BATCH_ID" \
    -X DELETE \
    -H 'anthropic-version: 2026-10-21' \
    -H "Authorization: Bearer $(gcloud auth application-default print-access-token)"
```