---
title: List Message Batches
url: https://platform.claude.com/docs/en/api/messages/batches/list
---

# List Message Batches

**GET** `/v1/messages/batches`

List all Message Batches within a Workspace. Most recently created batches are returned first.

Learn more about the Message Batches API in our [user guide](https://platform.claude.com/docs/en/build-with-claude/batch-processing?sdk=http).

## Query parameters

- `after_id: optional string`

  ID of the object to use as a cursor for pagination. When provided, returns the page of results immediately after this object.

- `before_id: optional string`

  ID of the object to use as a cursor for pagination. When provided, returns the page of results immediately before this object.

- `limit: optional number`

  Number of items to return per page.

  Defaults to `20`. Ranges from `1` to `1000`.

  default: 20, minimum: 1, maximum: 1000
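
A minimal sketch of how these parameters combine into a request URL. The helper name `batches_url` is hypothetical, and the sketch assumes that IDs are URL-safe and that you send at most one cursor per request.

```bash
# Hypothetical helper: print the list URL for a page size and an optional cursor.
# Usage: batches_url [LIMIT] [after_id|before_id CURSOR]
batches_url() {
  local limit="${1:-20}"
  local url

  # Reject anything that is not an integer from 1 to 1000.
  case $limit in
    *[!0-9]*) echo "limit must be an integer" >&2; return 1 ;;
  esac
  if [ "$limit" -lt 1 ] || [ "$limit" -gt 1000 ]; then
    echo "limit must be between 1 and 1000" >&2
    return 1
  fi

  url="https://api.anthropic.com/v1/messages/batches?limit=$limit"

  # Assumption: the cursor needs no percent-encoding.
  case ${2:-} in
    '') ;;
    after_id | before_id) url="$url&$2=${3:?cursor is required}" ;;
    *) echo "cursor name must be after_id or before_id" >&2; return 1 ;;
  esac

  printf '%s\n' "$url"
}

batches_url 50 after_id msgbatch_013Zva2CMHLNnXjNJJKqJ2EF
```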

## Headers

- `"anthropic-version": optional string`

  The version of the Claude API you want to use.

  Read more about [versioning and our version history](https://platform.claude.com/docs/en/api/versioning?sdk=http).

- `"anthropic-workspace-id": optional string`

  Optional header to select the Workspace for this request. The value is a Workspace ID (for example, `wrkspc_011CZkZaBF1tNoB5wlCeusgy`).

  Only needed for credentials that can act on more than one Workspace. A credential that belongs to a specific Workspace may omit it; if sent, it must match that Workspace.
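
One way to handle the optional Workspace header is to send it only when a Workspace ID is supplied. This is a sketch: the function name `list_batches` is hypothetical, and the version and authorization headers are copied from the request example on this page.

```bash
# Hypothetical helper: list batches, optionally scoped to a Workspace.
# Usage: list_batches [WORKSPACE_ID]
list_batches() {
  local workspace_id="${1:-}"

  # Reuse the positional parameters as the list of curl arguments.
  set -- -H 'anthropic-version: 2026-10-21' \
         -H "Authorization: Bearer $ANTHROPIC_API_KEY"

  # Add the Workspace header only when an ID was passed in.
  if [ -n "$workspace_id" ]; then
    set -- "$@" -H "anthropic-workspace-id: $workspace_id"
  fi

  curl -sS "$@" https://api.anthropic.com/v1/messages/batches
}
```

Call `list_batches` with a Workspace-specific credential, or `list_batches wrkspc_011CZkZaBF1tNoB5wlCeusgy` with a credential that can act on more than one Workspace.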

## Returns

- `data: array of MessageBatch`

  - `type: "message_batch"`

    Object type.

    For Message Batches, this is always `"message_batch"`.

    default: message_batch

  - `id: string`

    Unique object identifier.

    The format and length of IDs may change over time.

  - `archived_at: string or null`

    RFC 3339 datetime string representing the time at which the Message Batch was archived and its results became unavailable.

    format: date-time

  - `cancel_initiated_at: string or null`

    RFC 3339 datetime string representing the time at which cancellation was initiated for the Message Batch. Specified only if cancellation was initiated.

    format: date-time

  - `created_at: string`

    RFC 3339 datetime string representing the time at which the Message Batch was created.

    format: date-time

  - `ended_at: string or null`

    RFC 3339 datetime string representing the time at which processing for the Message Batch ended. Specified only once processing ends.

    Processing ends when every request in the Message Batch has succeeded, errored, been canceled, or expired.

    format: date-time

  - `expires_at: string`

    RFC 3339 datetime string representing the time at which the Message Batch will expire and end processing, which is 24 hours after creation.

    format: date-time

  - `processing_status: "in_progress" or "canceling" or "ended"`

    Processing status of the Message Batch.

    - `"in_progress"`

    - `"canceling"`

    - `"ended"`

  - `request_counts: MessageBatchRequestCounts`

    Tallies requests within the Message Batch, categorized by their status.

    Requests start as `processing` and move to one of the other statuses only once processing of the entire batch ends. The sum of all values always matches the total number of requests in the batch.

    - `canceled: number`

      Number of requests in the Message Batch that have been canceled.

      This is zero until processing of the entire Message Batch has ended.

      default: 0

    - `errored: number`

      Number of requests in the Message Batch that encountered an error.

      This is zero until processing of the entire Message Batch has ended.

      default: 0

    - `expired: number`

      Number of requests in the Message Batch that have expired.

      This is zero until processing of the entire Message Batch has ended.

      default: 0

    - `processing: number`

      Number of requests in the Message Batch that are still processing.

      default: 0

    - `succeeded: number`

      Number of requests in the Message Batch that have completed successfully.

      This is zero until processing of the entire Message Batch has ended.

      default: 0

  - `results_url: string or null`

    URL to a `.jsonl` file containing the results of the Message Batch requests. Specified only once processing ends.

    Results in the file are not guaranteed to be in the same order as requests. Use the `custom_id` field to match results to requests.

- `first_id: string or null`

  First ID in the `data` list. Can be used as the `before_id` for the previous page.

- `has_more: boolean`

  Indicates whether there are more results in the requested page direction.

- `last_id: string or null`

  Last ID in the `data` list. Can be used as the `after_id` for the next page.
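
To walk the full list, pass each page's `last_id` as the next request's `after_id` until `has_more` is `false`. A minimal sketch follows. The function name `list_all_batch_ids` and the page size of `100` are illustrative choices, and the text matching assumes the response has the shape described above.

```bash
# Hypothetical helper: print the ID of every batch, one per line.
list_all_batch_ids() {
  local base='https://api.anthropic.com/v1/messages/batches?limit=100'
  local url="$base"
  local page cursor

  while :; do
    # --fail makes curl exit non-zero on HTTP status 400 and above.
    page=$(curl -sS --fail "$url" \
      -H 'anthropic-version: 2026-10-21' \
      -H "Authorization: Bearer $ANTHROPIC_API_KEY") || return 1

    # The leading quote keeps "first_id" and "last_id" from matching.
    printf '%s\n' "$page" | grep -o '"id": *"[^"]*"' | cut -d'"' -f4

    # Stop when there are no more results in this direction.
    printf '%s\n' "$page" | grep -q '"has_more": *true' || return 0

    # Assumption: "last_id" appears once per page and is URL-safe.
    cursor=$(printf '%s\n' "$page" | grep -o '"last_id": *"[^"]*"' | cut -d'"' -f4)
    [ -n "$cursor" ] || return 0
    url="$base&after_id=$cursor"
  done
}
```

Because the most recently created batches come first, following `after_id` should move toward older batches. The sketch uses `grep` and `cut` to avoid extra dependencies; a JSON parser such as `jq` is the more robust choice.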

## Errors

Each code below is the value of `error.details.error_code` in the response body.

In addition to these codes, any method can return the general [HTTP errors](https://platform.claude.com/docs/en/api/errors?sdk=http).

- `claude_code_key_creator_not_member` (HTTP status 400)

  The API key belongs to the Claude Code workspace, and the user who created it is no longer a member of the organization or of that workspace.

- `organization_on_hold` (HTTP status 400)

  Anthropic has disabled the organization for trust and safety reasons. An organization disabled for any other reason, such as billing, does not get this code. `appeal_url`, when present, is where the organization can appeal.
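
Both codes share HTTP status 400, so a client has to read `error_code` to tell them apart. A minimal sketch, in which the helpers `json_string` and `explain_error` and the sample body are hypothetical. The location of `appeal_url` in the body is not specified here, so the sketch matches the key wherever it appears.

```bash
# Hypothetical helper: print the string value of KEY found in BODY, if any.
# Assumption: the key occurs at most once and its value has no escaped quotes.
json_string() {
  printf '%s\n' "$2" | sed -n "s/.*\"$1\": *\"\([^\"]*\)\".*/\1/p"
}

# Hypothetical helper: map an error response body to a short message.
explain_error() {
  local code appeal
  code=$(json_string error_code "$1")
  case $code in
    claude_code_key_creator_not_member)
      echo "Key creator is no longer a member of the organization or workspace."
      ;;
    organization_on_hold)
      appeal=$(json_string appeal_url "$1")
      # Mention the appeal URL only when the response included one.
      echo "Organization is on hold.${appeal:+ Appeal at $appeal}"
      ;;
    *)
      echo "Unrecognized code; handle as a general HTTP error."
      ;;
  esac
}

# Hypothetical, abbreviated error body.
explain_error '{"error": {"details": {"error_code": "organization_on_hold"}}}'
# prints: Organization is on hold.
```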

## Example

```bash
curl https://api.anthropic.com/v1/messages/batches \
    -H 'anthropic-version: 2026-10-21' \
    -H "Authorization: Bearer $ANTHROPIC_API_KEY"
```

### Response (200)

```json
{
  "data": [
    {
      "id": "msgbatch_013Zva2CMHLNnXjNJJKqJ2EF",
      "archived_at": "2024-08-20T18:37:24.100435Z",
      "cancel_initiated_at": "2024-08-20T18:37:24.100435Z",
      "created_at": "2024-08-20T18:37:24.100435Z",
      "ended_at": "2024-08-20T18:37:24.100435Z",
      "expires_at": "2024-08-20T18:37:24.100435Z",
      "processing_status": "in_progress",
      "request_counts": {
        "canceled": 10,
        "errored": 30,
        "expired": 10,
        "processing": 100,
        "succeeded": 50
      },
      "results_url": "https://api.anthropic.com/v1/messages/batches/msgbatch_013Zva2CMHLNnXjNJJKqJ2EF/results",
      "type": "message_batch"
    }
  ],
  "first_id": "first_id",
  "has_more": true,
  "last_id": "last_id"
}
```
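
Two common steps when reading a batch object are totaling `request_counts` and looking up a result by `custom_id` instead of by position. The helpers `total_requests` and `result_for` and the sample counts in this sketch are hypothetical. It assumes the input describes a single batch and that `results_url` accepts the same headers as the list request.

```bash
# Hypothetical helper: sum the five request_counts values of ONE batch.
total_requests() {
  local total=0 key n
  for key in canceled errored expired processing succeeded; do
    n=$(printf '%s\n' "$1" | sed -n "s/.*\"$key\": *\([0-9][0-9]*\).*/\1/p")
    total=$((total + ${n:-0})) # a missing key counts as the default, 0
  done
  echo "$total"
}

# Hypothetical helper: print the .jsonl line whose custom_id matches.
# Usage: result_for RESULTS_URL CUSTOM_ID
# Assumption: results_url uses the same headers as the list request.
result_for() {
  curl -sS --fail "$1" \
    -H 'anthropic-version: 2026-10-21' \
    -H "Authorization: Bearer $ANTHROPIC_API_KEY" |
    grep -F -e "\"custom_id\":\"$2\"" -e "\"custom_id\": \"$2\""
}

# Hypothetical counts for the same batch before and after processing ends.
total_requests '{"canceled":0,"errored":0,"expired":0,"processing":200,"succeeded":0}'    # prints 200
total_requests '{"canceled":10,"errored":30,"expired":10,"processing":0,"succeeded":150}' # prints 200
```

The total stays the same in both cases because requests only move between statuses. Call `result_for` only once `processing_status` is `"ended"` and `results_url` is set.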

## Example (Claude Platform on AWS)

```bash
curl "https://aws-external-anthropic.$AWS_REGION.api.aws/v1/messages/batches" \
    -H 'anthropic-version: 2026-10-21' \
    --aws-sigv4 "aws:amz:$AWS_REGION:aws-external-anthropic" \
    --user "$AWS_ACCESS_KEY_ID:$AWS_SECRET_ACCESS_KEY" \
    -H "x-amz-security-token: $AWS_SESSION_TOKEN" \
    -H "anthropic-workspace-id: $ANTHROPIC_AWS_WORKSPACE_ID"
```
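
AWS issues a session token only with temporary credentials, so a script may want to send `x-amz-security-token` conditionally. A minimal sketch, assuming curl 7.75.0 or later for `--aws-sigv4` and that this endpoint accepts the `limit` parameter described above. The function name `list_batches_aws` is hypothetical.

```bash
# Hypothetical helper: list batches on AWS with an optional page size.
# Usage: list_batches_aws [LIMIT]
list_batches_aws() {
  local limit="${1:-20}"

  # Reuse the positional parameters as the list of curl arguments.
  set -- -H 'anthropic-version: 2026-10-21' \
         --aws-sigv4 "aws:amz:$AWS_REGION:aws-external-anthropic" \
         --user "$AWS_ACCESS_KEY_ID:$AWS_SECRET_ACCESS_KEY" \
         -H "anthropic-workspace-id: $ANTHROPIC_AWS_WORKSPACE_ID"

  # Send the session token only when one is set in the environment.
  if [ -n "${AWS_SESSION_TOKEN:-}" ]; then
    set -- "$@" -H "x-amz-security-token: $AWS_SESSION_TOKEN"
  fi

  # Assumption: the AWS endpoint accepts the same query parameters.
  curl -sS "$@" \
    "https://aws-external-anthropic.$AWS_REGION.api.aws/v1/messages/batches?limit=$limit"
}
```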

## Example (Google Cloud, Anthropic managed)

```bash
curl "https://claude.googleapis.com/v1/projects/$ANTHROPIC_GOOGLE_CLOUD_PROJECT/locations/global/workspaces/$ANTHROPIC_GOOGLE_CLOUD_WORKSPACE_ID/invoke/v1/messages/batches" \
    -H 'anthropic-version: 2026-10-21' \
    -H "Authorization: Bearer $(gcloud auth application-default print-access-token)"
```
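
Here the Workspace ID is part of the URL path instead of a header. A minimal sketch of requesting a specific page, assuming this endpoint accepts the `limit` and `after_id` parameters described above. The function name `list_batches_gcp` is hypothetical.

```bash
# Hypothetical helper: fetch one page of batches on Google Cloud.
# Usage: list_batches_gcp [LIMIT] [AFTER_ID]
list_batches_gcp() {
  local limit="${1:-20}" after_id="${2:-}"
  local url token

  url="https://claude.googleapis.com/v1/projects/$ANTHROPIC_GOOGLE_CLOUD_PROJECT"
  url="$url/locations/global/workspaces/$ANTHROPIC_GOOGLE_CLOUD_WORKSPACE_ID"
  # Assumption: same query parameters as the main endpoint, URL-safe cursor.
  url="$url/invoke/v1/messages/batches?limit=$limit${after_id:+&after_id=$after_id}"

  # Access tokens are short-lived, so request one per call and stop on failure.
  token=$(gcloud auth application-default print-access-token) || return 1

  curl -sS "$url" \
    -H 'anthropic-version: 2026-10-21' \
    -H "Authorization: Bearer $token"
}
```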