---
title: Retrieve a Message Batch
url: https://platform.claude.com/docs/en/api/messages/batches/retrieve
---

# Retrieve a Message Batch

**GET** `/v1/messages/batches/{message_batch_id}`

This endpoint is idempotent, so you can call it repeatedly to poll for Message Batch completion. To access the results of a Message Batch, make a request to the URL in the `results_url` field of the response.

Learn more about the Message Batches API in our [user guide](https://platform.claude.com/docs/en/build-with-claude/batch-processing?sdk=http).
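
A minimal polling sketch: it retrieves the batch until `processing_status` is `"ended"`, then prints `results_url`. The helper names (`fetch_batch`, `json_string`, `wait_for_batch`) and the 60-second default interval are assumptions for illustration, and the `sed` extraction is a simplified stand-in for a real JSON parser.

```bash
# Hypothetical helper: retrieve the Message Batch object as JSON.
fetch_batch() {
  curl --silent --show-error --fail \
      "https://api.anthropic.com/v1/messages/batches/$1" \
      -H 'anthropic-version: 2026-10-21' \
      -H "Authorization: Bearer $ANTHROPIC_API_KEY"
}

# Hypothetical helper: print the string value of field $1 from JSON on stdin.
# Prints nothing when the value is null. Assumes no escaped quotes in the value.
json_string() {
  sed -n "s/.*\"$1\"[[:space:]]*:[[:space:]]*\"\([^\"]*\)\".*/\1/p" | head -n 1
}

# Hypothetical helper: poll until processing ends, then print results_url.
wait_for_batch() {
  local batch_id="$1"
  local interval="${2:-60}"  # assumed default, in seconds
  local body
  while true; do
    body="$(fetch_batch "$batch_id")" || return 1  # stop on any request failure
    if [ "$(printf '%s\n' "$body" | json_string processing_status)" = "ended" ]; then
      printf '%s\n' "$body" | json_string results_url
      return 0
    fi
    sleep "$interval"
  done
}
```

For example, `wait_for_batch "$MESSAGE_BATCH_ID" 30` polls every 30 seconds. A batch in the `"canceling"` state keeps the loop running, since `results_url` is specified only once processing ends.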

## Path parameters

- `message_batch_id: string`

  ID of the Message Batch.

## Headers

- `"anthropic-version": optional string`

  The version of the Claude API you want to use.

  Read more about [versioning and our version history](https://platform.claude.com/docs/en/api/versioning?sdk=http).

- `"anthropic-workspace-id": optional string`

  Optional header to select the Workspace for this request. The value is a Workspace ID (for example, `wrkspc_011CZkZaBF1tNoB5wlCeusgy`).

  Only needed for credentials that can act on more than one Workspace. A credential that belongs to a specific Workspace may omit it; if sent, it must match that Workspace.
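
One way to send `anthropic-workspace-id` only when a Workspace has been chosen is sketched here. The `batch_headers` helper and the `ANTHROPIC_WORKSPACE_ID` variable are hypothetical names introduced for illustration.

```bash
# Hypothetical helper: print one request header per line.
batch_headers() {
  printf '%s\n' 'anthropic-version: 2026-10-21'
  printf '%s\n' "Authorization: Bearer $ANTHROPIC_API_KEY"
  # ANTHROPIC_WORKSPACE_ID is an assumed variable name; skip the header if unset or empty.
  if [ -n "${ANTHROPIC_WORKSPACE_ID:-}" ]; then
    printf '%s\n' "anthropic-workspace-id: $ANTHROPIC_WORKSPACE_ID"
  fi
}
```

With curl 7.55.0 or later, `batch_headers | curl -H @- "https://api.anthropic.com/v1/messages/batches/$MESSAGE_BATCH_ID"` reads these headers from standard input.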

## Returns

- `MessageBatch object`

  - `type: "message_batch"`

    Object type.

    For Message Batches, this is always `"message_batch"`.

    default: message_batch

  - `id: string`

    Unique object identifier.

    The format and length of IDs may change over time.

  - `archived_at: string or null`

    RFC 3339 datetime string representing the time at which the Message Batch was archived and its results became unavailable.

    format: date-time

  - `cancel_initiated_at: string or null`

    RFC 3339 datetime string representing the time at which cancellation was initiated for the Message Batch. Specified only if cancellation was initiated.

    format: date-time

  - `created_at: string`

    RFC 3339 datetime string representing the time at which the Message Batch was created.

    format: date-time

  - `ended_at: string or null`

    RFC 3339 datetime string representing the time at which processing for the Message Batch ended. Specified only once processing ends.

    Processing ends when every request in the Message Batch has succeeded, errored, been canceled, or expired.

    format: date-time

  - `expires_at: string`

    RFC 3339 datetime string representing the time at which the Message Batch will expire and end processing, which is 24 hours after creation.

    format: date-time

  - `processing_status: "in_progress" or "canceling" or "ended"`

    Processing status of the Message Batch.

    - `"in_progress"`

    - `"canceling"`

    - `"ended"`

  - `request_counts: MessageBatchRequestCounts`

    Tallies requests within the Message Batch, categorized by their status.

    Requests start as `processing` and move to one of the other statuses only once processing of the entire batch ends. The sum of all values always matches the total number of requests in the batch.

    - `canceled: number`

      Number of requests in the Message Batch that have been canceled.

      This is zero until processing of the entire Message Batch has ended.

      default: 0

    - `errored: number`

      Number of requests in the Message Batch that encountered an error.

      This is zero until processing of the entire Message Batch has ended.

      default: 0

    - `expired: number`

      Number of requests in the Message Batch that have expired.

      This is zero until processing of the entire Message Batch has ended.

      default: 0

    - `processing: number`

      Number of requests in the Message Batch that are processing.

      default: 0

    - `succeeded: number`

      Number of requests in the Message Batch that have completed successfully.

      This is zero until processing of the entire Message Batch has ended.

      default: 0

  - `results_url: string or null`

    URL to a `.jsonl` file containing the results of the Message Batch requests. Specified only once processing ends.

    Results in the file are not guaranteed to be in the same order as requests. Use the `custom_id` field to match results to requests.
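
Because result order is not guaranteed, a lookup by `custom_id` can be sketched as follows. It assumes each line of the `.jsonl` file carries one `custom_id` key and that IDs contain no regular-expression metacharacters. The `result_for` helper, the sample IDs, and the `placeholder` field are hypothetical and do not describe the actual result format.

```bash
# Hypothetical helper: print the line of file $2 whose custom_id equals $1.
result_for() {
  grep -E "\"custom_id\"[[:space:]]*:[[:space:]]*\"$1\"" "$2"
}

# Made-up results, deliberately out of request order.
results="$(mktemp)"
cat > "$results" <<'EOF'
{"custom_id": "req-2", "placeholder": "b"}
{"custom_id": "req-1", "placeholder": "a"}
EOF

# Print the results in the original request order: req-1 first, then req-2.
for id in req-1 req-2; do
  result_for "$id" "$results"
done

rm -f "$results"
```

This rescans the file for every ID, so for large batches a JSON parser that builds a map keyed by `custom_id` in one pass is likely a better fit.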

## Errors

Each code below is the value of `error.details.error_code` in the response body.

Like any method, this one can also return the general [HTTP errors](https://platform.claude.com/docs/en/api/errors?sdk=http).

- `claude_code_key_creator_not_member` (HTTP status 400)

  The API key belongs to the Claude Code workspace, and the user who created it is no longer a member of the organization or of that workspace.

- `organization_on_hold` (HTTP status 400)

  Anthropic has disabled the organization for trust and safety reasons. An organization disabled for any other reason, such as billing, does not get this code. `appeal_url`, when present, is where the organization can appeal.
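
Both codes share HTTP status 400, so a client has to read `error_code` to tell them apart. In this minimal sketch, the `explain_error` helper and its messages are hypothetical, the sample body is trimmed to the `error.details.error_code` path, and `sed` stands in for a JSON parser.

```bash
# Hypothetical helper: read an error body on stdin and print a short summary.
explain_error() {
  local code
  # Assumes "error_code" appears only once in the body.
  code="$(sed -n 's/.*"error_code"[[:space:]]*:[[:space:]]*"\([^"]*\)".*/\1/p' | head -n 1)"
  case "$code" in
    claude_code_key_creator_not_member)
      echo "key creator is no longer a member" ;;
    organization_on_hold)
      echo "organization disabled; check for appeal_url" ;;
    *)
      echo "unrecognized error" ;;  # includes bodies with no error_code
  esac
}

# Trimmed sample body; prints "organization disabled; check for appeal_url".
echo '{"error": {"details": {"error_code": "organization_on_hold"}}}' | explain_error
```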

## Example

```bash
# Requires MESSAGE_BATCH_ID and ANTHROPIC_API_KEY to be set.
curl "https://api.anthropic.com/v1/messages/batches/$MESSAGE_BATCH_ID" \
    -H 'anthropic-version: 2026-10-21' \
    -H "Authorization: Bearer $ANTHROPIC_API_KEY"
```

### Response (200)

```json
{
  "id": "msgbatch_013Zva2CMHLNnXjNJJKqJ2EF",
  "archived_at": "2024-08-20T18:37:24.100435Z",
  "cancel_initiated_at": "2024-08-20T18:37:24.100435Z",
  "created_at": "2024-08-20T18:37:24.100435Z",
  "ended_at": "2024-08-20T18:37:24.100435Z",
  "expires_at": "2024-08-20T18:37:24.100435Z",
  "processing_status": "in_progress",
  "request_counts": {
    "canceled": 10,
    "errored": 30,
    "expired": 10,
    "processing": 100,
    "succeeded": 50
  },
  "results_url": "https://api.anthropic.com/v1/messages/batches/msgbatch_013Zva2CMHLNnXjNJJKqJ2EF/results",
  "type": "message_batch"
}
```
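
Since the `request_counts` values always sum to the number of requests in the batch, the batch size can be read from any response. A minimal sketch, in which the `total_requests` helper and the sample counts are made up for illustration and `sed` stands in for a JSON parser:

```bash
# Hypothetical helper: sum the five request_counts values from JSON on stdin.
total_requests() {
  local body key n total=0
  body="$(cat)"
  for key in canceled errored expired processing succeeded; do
    n="$(printf '%s\n' "$body" \
      | sed -n "s/.*\"$key\"[[:space:]]*:[[:space:]]*\([0-9][0-9]*\).*/\1/p" \
      | head -n 1)"
    total=$((total + ${n:-0}))  # a missing count defaults to 0
  done
  echo "$total"
}

# Made-up counts while processing: every request is still "processing". Prints 200.
echo '{"canceled": 0, "errored": 0, "expired": 0, "processing": 200, "succeeded": 0}' \
  | total_requests

# Made-up counts for the same batch after it ends. Prints 200.
echo '{"canceled": 10, "errored": 30, "expired": 10, "processing": 0, "succeeded": 150}' \
  | total_requests
```

The counts move out of `processing` only once the entire batch ends, so they do not work as a progress indicator while polling.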

## Example (Claude Platform on AWS)

```bash
# Signs the request with AWS SigV4; --aws-sigv4 requires curl 7.75.0 or later.
curl "https://aws-external-anthropic.$AWS_REGION.api.aws/v1/messages/batches/$MESSAGE_BATCH_ID" \
    -H 'anthropic-version: 2026-10-21' \
    --aws-sigv4 "aws:amz:$AWS_REGION:aws-external-anthropic" \
    --user "$AWS_ACCESS_KEY_ID:$AWS_SECRET_ACCESS_KEY" \
    -H "x-amz-security-token: $AWS_SESSION_TOKEN" \
    -H "anthropic-workspace-id: $ANTHROPIC_AWS_WORKSPACE_ID"
```

## Example (Google Cloud, Anthropic managed)

```bash
# Authenticates with an access token from gcloud Application Default Credentials.
curl "https://claude.googleapis.com/v1/projects/$ANTHROPIC_GOOGLE_CLOUD_PROJECT/locations/global/workspaces/$ANTHROPIC_GOOGLE_CLOUD_WORKSPACE_ID/invoke/v1/messages/batches/$MESSAGE_BATCH_ID" \
    -H 'anthropic-version: 2026-10-21' \
    -H "Authorization: Bearer $(gcloud auth application-default print-access-token)"
```